---
title: Claude Managed Agents overview
url: https://platform.claude.com/docs/en/managed-agents/overview
description: Pre-built, configurable agent harness that runs in managed infrastructure. Best for long-running tasks and asynchronous work.
featureMetadata:
  topic:
    title: Managed Agents
    url: https://platform.claude.com/docs/en/managed-agents/overview
  status: beta
  betaHeader: managed-agents-2026-04-01
  zdr:
    eligibility: not-eligible
    note: Not eligible for ZDR, except for self-hosted Managed Agents under Legacy ZDR. Sessions are stateful resources; transcripts persist until you delete them.
  supportedModels:
    - claude-fable-5-2
    - claude-mythos-5-2
    - claude-fable-5-1
    - claude-mythos-5-1
    - claude-fable-5
    - claude-mythos-5
    - claude-mythos-preview
    - claude-opus-5-6
    - claude-opus-5-5
    - claude-opus-5
    - claude-sonnet-5-6
    - claude-sonnet-5-5
    - claude-sonnet-5
    - claude-haiku-5-5
    - claude-haiku-4-5-20251001
    - claude-opus-4-8
    - claude-opus-4-7
    - claude-opus-4-6
    - claude-sonnet-4-6
    - claude-opus-4-5-20251101
  supportedPlatforms:
    Claude API: beta
    Amazon Bedrock: beta
    Claude Platform on AWS: beta
    Claude Models on Google Cloud (Anthropic managed): beta
---

Anthropic offers two ways to build with Claude, each suited to different use cases:

|  | Messages API | Claude Managed Agents |
| ----- | ----- | ----- |
| **What it is** | Direct model prompting access | Pre-built, configurable agent harness that runs in managed infrastructure |
| **Best for** | Custom agent loops and fine-grained control | Long-running tasks and asynchronous work |

Claude Managed Agents provides the harness and infrastructure for running Claude as an autonomous agent. Instead of building your own agent loop, tool execution layer, and runtime, you get a fully managed environment where Claude can securely read files, run commands and code, and browse the web. The harness includes built-in prompt caching, compaction, and other performance optimizations that keep agent outputs efficient and high quality. To build your own agent loop with direct model access instead, see [Using the Messages API](https://platform.claude.com/docs/en/build-with-claude/working-with-messages).
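
To show what the harness takes off your hands, here is a minimal sketch of a generic agent loop: call the model, run any tool it requests, feed the result back, and repeat until it finishes. The message shapes, `run_agent_loop`, `scripted_model`, and the `word_count` tool are hypothetical. They are not Messages API payloads or the harness's actual implementation.

```python
from typing import Callable

# Hypothetical shapes, not real API payloads.
Message = dict[str, str]
Model = Callable[[list[Message]], Message]
Tool = Callable[[str], str]


def run_agent_loop(
    model: Model, tools: dict[str, Tool], task: str, max_turns: int = 10
) -> str:
    """Alternate model calls and tool calls until the model gives a final answer."""
    history: list[Message] = [{"type": "user", "text": task}]
    for _ in range(max_turns):
        reply = model(history)
        history.append(reply)
        if reply["type"] == "final":
            return reply["text"]
        # Any other reply is treated as a tool call: run it and record the result.
        result = tools[reply["tool"]](reply["input"])
        history.append({"type": "tool_result", "text": result})
    raise RuntimeError("agent did not finish within max_turns")


def scripted_model(history: list[Message]) -> Message:
    """Hypothetical stand-in for a model: request one tool call, then answer."""
    last = history[-1]
    if last["type"] == "user":
        return {"type": "tool_call", "tool": "word_count", "input": last["text"]}
    return {"type": "final", "text": f"{last['text']} words"}


demo_tools = {"word_count": lambda text: str(len(text.split()))}
print(run_agent_loop(scripted_model, demo_tools, "count these four words"))  # 4 words
```

A production loop also needs sandboxing, error handling, and context management, which this sketch omits.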

<Note>
  Claude Managed Agents is also available on [Amazon Bedrock](https://platform.claude.com/docs/en/managed-agents/amazon-bedrock), [Claude Platform on AWS](https://platform.claude.com/docs/en/build-with-claude/claude-platform-on-aws#claude-managed-agents), and [Claude Models on Google Cloud (Anthropic managed)](https://platform.claude.com/docs/en/build-with-claude/claude-models-on-google-cloud/anthropic-managed#claude-managed-agents). On these platforms, some features and session behavior differ from the Claude API. Each linked page describes the differences.
</Note>

<CardGroup cols={3}>
  <Card title="Quickstart" icon="play" href="https://platform.claude.com/docs/en/managed-agents/quickstart">
    Create your first agent session
  </Card>

  <Card title="Start a session" icon="code-brackets" href="https://platform.claude.com/docs/en/managed-agents/sessions">
    Create a session and send your first event
  </Card>

  <Card title="Reference" icon="book" href="https://platform.claude.com/docs/en/managed-agents/reference">
    Event types, rate limits, CLI flags, and other lookup tables
  </Card>
</CardGroup>

## Core concepts

Claude Managed Agents is built around four concepts:

| Concept | Description |
| ----- | ----- |
| **Agent** | The model, system prompt, tools, MCP servers, and skills |
| **Environment** | Configuration for where sessions run: an Anthropic-managed cloud sandbox, or a self-hosted sandbox on your own infrastructure |
| **Session** | A running agent instance within an environment, performing a specific task and generating outputs |
| **Events** | Messages exchanged between your application and the agent (user turns, tool results, status updates) |
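
The following sketch models how the four concepts relate: an agent and an environment are reusable definitions, while each session points to them and accumulates its own events. The class names, field names, and IDs are hypothetical illustrations, not the API's resource schema.

```python
from dataclasses import dataclass, field

# Hypothetical data model: field names are assumptions, not the API schema.


@dataclass(frozen=True)
class Agent:
    id: str
    model: str
    system_prompt: str
    tools: tuple[str, ...] = ()
    mcp_servers: tuple[str, ...] = ()
    skills: tuple[str, ...] = ()


@dataclass(frozen=True)
class Environment:
    id: str
    self_hosted: bool = False  # False means an Anthropic-managed cloud sandbox


@dataclass(frozen=True)
class Event:
    kind: str  # for example, a user turn, tool result, or status update
    body: str


@dataclass
class Session:
    agent_id: str
    environment_id: str
    events: list[Event] = field(default_factory=list)  # separate list per session


agent = Agent("agent-1", "claude-sonnet-4-6", "You review code.", tools=("bash",))
environment = Environment("env-1")

# Two sessions reuse the same agent and environment but keep separate histories.
first = Session(agent.id, environment.id)
second = Session(agent.id, environment.id)
first.events.append(Event("user_turn", "Review the latest commit."))
print(len(first.events), len(second.events))  # 1 0
```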

## How it works

<Steps>
  <Step title="Create an agent">
    Define the model, system prompt, tools, MCP servers, and skills. Create the agent once and reference it by ID across sessions.
  </Step>

  <Step title="Create an environment">
    [Configure where the agent runs](https://platform.claude.com/docs/en/managed-agents/choosing-an-environment): a cloud sandbox, or a [self-hosted sandbox](https://platform.claude.com/docs/en/managed-agents/self-hosted-sandboxes) on your own infrastructure.
  </Step>

  <Step title="Start a session">
    Launch a session that references your agent and environment configuration.
  </Step>

  <Step title="Send events and stream responses">
    Send user messages as events. Claude runs tools autonomously and streams results back over server-sent events (SSE). The Managed Agents service stores the event history, and you can fetch it in full.
  </Step>

  <Step title="Steer or interrupt">
    Send additional user events to guide the agent while it runs, or interrupt it to change direction.
  </Step>
</Steps>
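
The streaming step above uses SSE, a line-based format in which a blank line ends each event. Here is a minimal sketch of a generic SSE parser that handles only the `event` and `data` fields. The function `parse_sse`, the event names, and the JSON payloads in the sample are hypothetical, not the service's actual event types.

```python
import json
from typing import Iterable, Iterator


def parse_sse(lines: Iterable[str]) -> Iterator[tuple[str, str]]:
    """Yield (event name, data) pairs from SSE lines, ignoring `id` and `retry`."""
    event = ""
    data: list[str] = []
    for raw in lines:
        line = raw.rstrip("\r\n")
        if not line:
            # A blank line dispatches the buffered event, if it has any data.
            if data:
                yield event or "message", "\n".join(data)
            event, data = "", []
        elif not line.startswith(":"):  # lines that start with ":" are comments
            name, _, value = line.partition(":")
            value = value.removeprefix(" ")  # drop at most one leading space
            if name == "event":
                event = value
            elif name == "data":
                data.append(value)


# Hypothetical stream: these event names and payloads are made up.
sample = (
    ": keep-alive comment\n"
    "event: example.status\n"
    'data: {"state": "running"}\n'
    "\n"
    "event: example.output\n"
    'data: {"text": "done"}\n'
    "\n"
)

for event_name, payload in parse_sse(sample.splitlines()):
    print(event_name, json.loads(payload))
```

Because the parser is a generator, your application sees each event as soon as it is complete, so it can decide mid-run whether to steer or interrupt the agent.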

## When to use Claude Managed Agents

Claude Managed Agents is best for workloads that need:

* **Long-running execution:** Tasks that run for minutes or hours with multiple tool calls
* **Cloud infrastructure:** Secure sandboxes with preinstalled packages and network access
* **Self-hosted execution:** Sandboxes on infrastructure you control for compliance or data-residency requirements
* **Self-hosted service:** The whole Managed Agents service on your own infrastructure, with [self-hosted Claude Managed Agents](https://platform.claude.com/docs/en/managed-agents/self-hosted)
* **Minimal infrastructure:** No need to build your own agent loop, sandbox, or tool execution layer
* **Stateful sessions:** Persistent filesystems and conversation history across multiple interactions
* **Scheduled execution:** Recurring agent runs on a cron schedule through [scheduled deployments](https://platform.claude.com/docs/en/managed-agents/scheduled-deployments)

## Supported tools

Claude Managed Agents gives Claude access to built-in tools and to external tools through MCP servers:

* **Bash:** Run shell commands in the sandbox
* **File operations:** Read, write, edit, glob, and grep files in the sandbox
* **Web search and fetch:** Search the web and retrieve content from URLs, optionally restricted to an allowlist or blocklist of domains
* **MCP servers:** Connect to external tool providers

See [Tools](https://platform.claude.com/docs/en/managed-agents/tools) for the full list and configuration options.
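
The two domain restrictions for web search and fetch have opposite defaults: an allowlist denies anything it doesn't name, and a blocklist permits anything it doesn't name. The following sketch illustrates that difference. The `is_permitted` helper is hypothetical, and both the subdomain matching and the rule against combining the two lists follow the documented behavior of `allowed_domains` and `blocked_domains`.

```python
from typing import Iterable, Optional
from urllib.parse import urlsplit


def matches(host: str, domains: Iterable[str]) -> bool:
    # An entry covers the domain itself and all of its subdomains.
    return any(host == domain or host.endswith("." + domain) for domain in domains)


def is_permitted(
    url: str,
    allowlist: Optional[Iterable[str]] = None,
    blocklist: Optional[Iterable[str]] = None,
) -> bool:
    """Hypothetical check of a URL against lowercase domain entries."""
    if allowlist is not None and blocklist is not None:
        # The two lists cannot be combined.
        raise ValueError("pass an allowlist or a blocklist, not both")
    host = (urlsplit(url).hostname or "").rstrip(".")  # hostname is lowercased
    if not host:
        return False
    if allowlist is not None:
        return matches(host, allowlist)  # deny by default
    return not matches(host, blocklist or ())  # permit by default


print(is_permitted("https://docs.example.com/a", allowlist=["example.com"]))  # True
print(is_permitted("https://notexample.com/", allowlist=["example.com"]))  # False
print(is_permitted("https://example.org/", blocklist=["example.com"]))  # True
```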

## Beta access

Claude Managed Agents is in beta, and you can use it with cloud or self-hosted sandboxes without applying to join the beta. To get started, you need:

1. Credentials for the Claude API (see [Authentication](https://platform.claude.com/docs/en/manage-claude/authentication)) or for a [cloud platform that offers Managed Agents](https://platform.claude.com/docs/en/managed-agents/overview#feature-availability).
2. A [beta header](https://platform.claude.com/docs/en/api/beta-headers#endpoint-specific-headers) on each request to a Managed Agents endpoint.
3. For cloud or self-hosted sandboxes, an organization without [HIPAA readiness](https://platform.claude.com/docs/en/manage-claude/api-and-data-retention#hipaa-readiness) enabled.

The SDK and the [`ant` CLI](https://platform.claude.com/docs/en/cli-sdks-libraries/cli/quickstart) set the beta header for you. In raw HTTP requests, send `anthropic-beta: managed-agents-2026-04-01`. If the page for the feature you’re calling gives different header instructions, follow those instead.
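
Here is a minimal sketch of attaching the beta header to a raw HTTP request. It builds the request without sending it. The beta header and the `/v1/agents` path come from this page. The base URL, the `x-api-key` and `anthropic-version` headers, the `ANTHROPIC_API_KEY` variable, and the `GET` method follow the Claude API documentation, and cloud platforms authenticate differently. The `build_request` helper is hypothetical.

```python
import os
import urllib.request

BASE_URL = "https://api.anthropic.com"  # Claude API base URL
BETA_HEADER = "managed-agents-2026-04-01"


def build_request(path: str, api_key: str, method: str = "GET") -> urllib.request.Request:
    """Hypothetical helper: build (but don't send) a request with the beta header."""
    return urllib.request.Request(
        BASE_URL + path,
        method=method,
        headers={
            "x-api-key": api_key,  # API key authentication
            "anthropic-version": "2026-10-21",  # API version header
            "anthropic-beta": BETA_HEADER,
        },
    )


request = build_request("/v1/agents", os.environ.get("ANTHROPIC_API_KEY", ""))
print(request.get_method(), request.full_url)  # GET https://api.anthropic.com/v1/agents
```

Building every request through one helper keeps the header from being dropped on individual calls.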

Within the beta, [MCP tunnels](https://platform.claude.com/docs/en/agents-and-tools/mcp-tunnels/overview) and [dreaming](https://platform.claude.com/docs/en/managed-agents/dreams) are in a more limited research preview. To enable them, [request access to the research preview](https://claude.com/form/claude-managed-agents).

Claude Managed Agents is stateful by design: sessions are long-running, resume cleanly after pauses, and store conversation history, sandbox state, and outputs server-side. Because of this, Managed Agents is not currently eligible for [Zero Data Retention](https://platform.claude.com/docs/en/manage-claude/api-and-data-retention#zero-data-retention-zdr-scope) or HIPAA Business Associate Agreement (BAA) coverage. For Zero Data Retention, the exception is self-hosted Claude Managed Agents, where you store that data yourself. For details, see [How long data is kept](https://platform.claude.com/docs/en/managed-agents/self-hosted-data-and-access#how-long-data-is-kept).

You retain control over stored data: at any time through the API, you can [delete sessions](https://platform.claude.com/docs/en/managed-agents/session-operations#deleting-a-session) and, separately, delete any [files](https://platform.claude.com/docs/en/build-with-claude/files#delete-a-file) you uploaded. For eligibility across all features, see [API and data retention](https://platform.claude.com/docs/en/manage-claude/api-and-data-retention#feature-eligibility).
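
Because sessions and uploaded files are deleted separately, a full cleanup has to cover both. The following sketch assumes you track the IDs of each. The `delete_stored_data` helper and the IDs are hypothetical, and `delete_session` and `delete_file` are placeholders for the real delete calls described on the linked pages.

```python
from typing import Callable, Iterable


def delete_stored_data(
    session_ids: Iterable[str],
    file_ids: Iterable[str],
    delete_session: Callable[[str], None],  # placeholder for the real API call
    delete_file: Callable[[str], None],  # placeholder for the real API call
) -> list[str]:
    """Hypothetical helper: delete sessions, then files. Return the IDs that failed."""
    failed: list[str] = []
    for ids, delete in ((session_ids, delete_session), (file_ids, delete_file)):
        for resource_id in ids:
            try:
                delete(resource_id)
            except Exception:
                # Keep going so that one failure doesn't leave the rest undeleted.
                failed.append(resource_id)
    return failed


# In-memory sets stand in for server-side resources.
sessions = {"session-1"}
files = {"file-1", "file-2"}
failures = delete_stored_data(sorted(sessions), sorted(files), sessions.remove, files.remove)
print(failures, len(sessions), len(files))  # [] 0 0
```

Returning the failed IDs lets you retry or log them instead of assuming that every deletion succeeded.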

See [Rate limits](https://platform.claude.com/docs/en/managed-agents/reference#rate-limits) and [Branding guidelines](https://platform.claude.com/docs/en/managed-agents/reference#branding-guidelines) in the reference.

## Availability

Claude Managed Agents is in beta on every model.

### API support

#### Claude API, [Amazon Bedrock](https://platform.claude.com/docs/en/build-with-claude/claude-in-amazon-bedrock), [Claude Platform on AWS](https://platform.claude.com/docs/en/build-with-claude/claude-platform-on-aws), [Claude Models on Google Cloud (Anthropic managed)](https://platform.claude.com/docs/en/build-with-claude/claude-models-on-google-cloud/anthropic-managed)

| Status | Models |
| ----- | ----- |
| Beta | [All models](https://platform.claude.com/docs/en/models/overview) |

### Required beta headers

[Beta headers overview](https://platform.claude.com/docs/en/api/beta-headers)

Beta headers let you access experimental features and new model capabilities before they become part of the standard API.

* `managed-agents-2026-04-01`

### Data handling

[Data handling overview](https://platform.claude.com/docs/en/manage-claude/api-and-data-retention#feature-eligibility)

| Item | Zero data retention | HIPAA |
| ----- | ----- | ----- |
| Status | Not eligible | Not eligible |
| Details | Not eligible for ZDR, except for self-hosted Managed Agents under Legacy ZDR. Sessions are stateful resources; transcripts persist until you delete them. [Learn more](https://platform.claude.com/docs/en/managed-agents/self-hosted-data-and-access#how-long-data-is-kept) | Not eligible for HIPAA. Applies to all Managed Agents sub-features. |

Applicable endpoints:

* `/v1/agents`
* `/v1/sessions`
* `/v1/environments`