---
title: Get started with Claude Managed Agents
url: https://platform.claude.com/docs/en/managed-agents/quickstart
description: Create your first autonomous agent.
featureMetadata:
  topic:
    title: Managed Agents
    url: https://platform.claude.com/docs/en/managed-agents/overview
  status: beta
  betaHeader: managed-agents-2026-04-01
  zdr:
    eligibility: not-eligible
    note: Not eligible for ZDR, except for self-hosted Managed Agents under Legacy ZDR. Sessions are stateful resources; transcripts persist until you delete them.
  supportedModels:
    - claude-fable-5-2
    - claude-mythos-5-2
    - claude-fable-5-1
    - claude-mythos-5-1
    - claude-fable-5
    - claude-mythos-5
    - claude-mythos-preview
    - claude-opus-5-6
    - claude-opus-5-5
    - claude-opus-5
    - claude-sonnet-5-6
    - claude-sonnet-5-5
    - claude-sonnet-5
    - claude-haiku-5-5
    - claude-haiku-4-5-20251001
    - claude-opus-4-8
    - claude-opus-4-7
    - claude-opus-4-6
    - claude-sonnet-4-6
    - claude-opus-4-5-20251101
  supportedPlatforms:
    Claude API: beta
    Amazon Bedrock: beta
    Claude Platform on AWS: beta
    Claude Models on Google Cloud (Anthropic managed): beta
---

This guide walks you through creating an agent, setting up an environment, starting a session, and streaming agent responses.

To have Claude Code set up your agent for you, run this command in Claude Code:

```text
/claude-api managed-agents-onboard
```

## Core concepts

| Concept | Description |
| ----- | ----- |
| **Agent** | The model, system prompt, tools, MCP servers, and skills |
| **Environment** | Configuration for where sessions run: an Anthropic-managed cloud sandbox, or a self-hosted sandbox on your own infrastructure |
| **Session** | A running agent instance within an environment, performing a specific task and generating outputs |
| **Events** | Messages exchanged between your application and the agent (user turns, tool results, status updates) |
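
The following minimal sketch shows how these concepts relate: a session points at an agent and an environment by ID and accumulates its own events. The classes, field choices, and IDs are hypothetical stand-ins for illustration, not SDK types.

```python
from dataclasses import dataclass, field


# Hypothetical local types for illustration only; these are not SDK classes.
@dataclass(frozen=True)
class Agent:
    id: str
    model: str
    system: str


@dataclass(frozen=True)
class Environment:
    id: str
    config: dict  # its "type" is "cloud" in this guide


@dataclass
class Session:
    agent: str           # ID of the agent to run
    environment_id: str  # ID of the environment to run it in
    events: list = field(default_factory=list)  # separate list per session


# Placeholder IDs; the API returns the real ones.
agent = Agent("agent-placeholder", "claude-opus-5-6", "You are a helpful coding assistant.")
environment = Environment("env-placeholder", {"type": "cloud"})

# One agent and one environment can back several sessions.
first = Session(agent.id, environment.id)
second = Session(agent.id, environment.id)

# A user event, shaped like the one this guide sends.
first.events.append(
    {
        "type": "user.message",
        "content": [{"type": "text", "text": "Write a short Python script."}],
    }
)

print(len(first.events), len(second.events))  # 1 0
```

In this model, you create the agent and environment once and reuse them, while each session holds the state for one task.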

## Before you begin

The examples use the Claude API. If you use one of the following cloud platforms, follow its setup steps instead and adapt this page’s examples:

* **Claude Models on Google Cloud (Anthropic managed):** Follow the [setup steps on Claude Models on Google Cloud (Anthropic managed)](https://platform.claude.com/docs/en/build-with-claude/claude-models-on-google-cloud/anthropic-managed#before-making-api-calls), then see [Making requests on Claude Models on Google Cloud (Anthropic managed)](https://platform.claude.com/docs/en/build-with-claude/claude-models-on-google-cloud/anthropic-managed#making-requests).
* **Claude Platform on AWS:** Follow the [setup steps on Claude Platform on AWS](https://platform.claude.com/docs/en/build-with-claude/claude-platform-on-aws#before-making-api-calls), then see [Making requests on Claude Platform on AWS](https://platform.claude.com/docs/en/build-with-claude/claude-platform-on-aws#making-requests).

<Steps continues>
  <Step title="Create a Claude Console account">
    [Sign up](https://platform.claude.com/) for a Claude Console account, or sign in to the one you have.
  </Step>

  <Step title="Choose how to authenticate">
    Signing in with the CLI is recommended for local development.

    For code that runs in CI or on a server with an identity provider, set up [Workload Identity Federation](https://platform.claude.com/docs/en/manage-claude/workload-identity-federation) instead. For other ways to authenticate, see [Authentication](https://platform.claude.com/docs/en/manage-claude/authentication).

    Follow the steps for one of the following options.
  </Step>
</Steps>

**CLI**

<Steps continued>
  <Step title="Install the CLI" stepNumber={3}>
    <Tabs noDeepLinks>
      <Tab title="curl (macOS, Linux, WSL)">
        ```bash
        curl -fsSL https://platform.claude.com/install/ant.sh | sh
        ```
      </Tab>

      <Tab title="Homebrew (macOS)">
        ```bash
        brew install anthropics/tap/ant
        ```
      </Tab>

      <Tab title="go install">
        You can also install the CLI from source with `go install`, which requires Go 1.26.11 or later.

        ```bash
        go install github.com/anthropics/anthropic-cli/v2/cmd/ant@latest
        ```

        `go install` places the binary in `$(go env GOPATH)/bin`. Add that directory to your `PATH` if it isn’t already there:

        ```bash
        export PATH="$PATH:$(go env GOPATH)/bin"
        ```
      </Tab>
    </Tabs>

    On Windows, you can install the CLI inside [Windows Subsystem for Linux (WSL)](https://learn.microsoft.com/windows/wsl/install) with the curl command. If you sign in with the CLI inside WSL, also run your code there so that it finds your sign-in.
  </Step>

  <Step title="Sign in" stepNumber={4}>
    ```bash CLI
    ant auth login
    ```

    Your browser opens. The first time you sign in, select an organization if you belong to more than one, and then a workspace.

    After you sign in, the SDK and the CLI use your credentials automatically unless `ANTHROPIC_API_KEY` is set (see [Which credential is used](https://platform.claude.com/docs/en/manage-claude/authentication#which-credential-is-used)).
  </Step>
</Steps>
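
Two things can keep the CLI sign-in from taking effect: `ant` isn’t on your `PATH`, or `ANTHROPIC_API_KEY` is set and takes precedence. This minimal sketch checks for both. The `preflight` helper and its messages are hypothetical, and it doesn’t confirm that your sign-in is valid.

```python
import os
import shutil


def preflight(env):
    """Hypothetical helper: list setup problems that affect CLI sign-in."""
    warnings = []
    # Search only the PATH from the given environment for the ant binary.
    if shutil.which("ant", path=env.get("PATH", "")) is None:
        warnings.append("ant is not on PATH")
    # A set API key is used instead of the CLI sign-in credentials.
    if "ANTHROPIC_API_KEY" in env:
        warnings.append("ANTHROPIC_API_KEY is set and overrides the CLI sign-in")
    return warnings


for warning in preflight(os.environ):
    print(f"Warning: {warning}")
```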

**API key**

<Steps continued>
  <Step title="Create an API key" stepNumber={3}>
    Create an API key by following the steps in [Get your Claude API key](https://platform.claude.com/docs/en/get-api-key#create-an-api-key).
  </Step>

  <Step title="Set the environment variable" stepNumber={4}>
    Set the key as an environment variable for your current shell session:

    ```bash
    export ANTHROPIC_API_KEY="sk-ant-..."
    ```

    The SDK and the CLI read `ANTHROPIC_API_KEY` automatically. To set it for every new shell or on Windows, see [API key](https://platform.claude.com/docs/en/cli-sdks-libraries/cli/authentication#api-key) on the CLI authentication options page.
  </Step>
</Steps>
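
In this guide’s cURL examples, the two options differ only in the authentication header sent with each request. This minimal sketch builds the headers used by the cURL examples in this guide, preferring the API key when it is set. The helper names are hypothetical, and the SDK’s own credential lookup may consider more sources than the two shown here.

```python
import os
import subprocess


def cli_access_token():
    """Hypothetical helper: read the access token from the CLI sign-in."""
    result = subprocess.run(
        ["ant", "auth", "print-credentials", "--access-token"],
        check=True,
        capture_output=True,
        text=True,
    )
    return result.stdout.strip()


def request_headers(env=os.environ, get_token=cli_access_token):
    """Hypothetical helper: headers matching this guide's cURL examples."""
    headers = {
        "anthropic-version": "2026-10-21",
        "anthropic-beta": "managed-agents-2026-04-01",
        "content-type": "application/json",
    }
    api_key = env.get("ANTHROPIC_API_KEY")
    if api_key:
        headers["x-api-key"] = api_key  # the API key takes precedence
    else:
        headers["Authorization"] = f"Bearer {get_token()}"  # CLI sign-in
    return headers


# Print header names only, so no secret ends up in the terminal.
print(sorted(request_headers({"ANTHROPIC_API_KEY": "sk-ant-..."})))
# ['anthropic-beta', 'anthropic-version', 'content-type', 'x-api-key']
```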

To run the CLI examples with an API key, you still need the CLI. Install it as described in the **Install the CLI** step under **CLI**.

## Install the SDK

<Tabs>
  <Tab title="Python">
    ```bash
    pip install anthropic
    ```
  </Tab>

  <Tab title="TypeScript">
    ```bash
    npm install @anthropic-ai/sdk
    ```
  </Tab>

  <Tab title="Java">
    <Tabs>
      <Tab title="Gradle">
        ```kotlin
        implementation("com.anthropic:anthropic-java:3.27.0")
        ```
      </Tab>

      <Tab title="Maven">
        ```xml
        <dependency>
            <groupId>com.anthropic</groupId>
            <artifactId>anthropic-java</artifactId>
            <version>3.27.0</version>
        </dependency>
        ```
      </Tab>
    </Tabs>
  </Tab>

  <Tab title="Go">
    ```bash
    go get github.com/anthropics/anthropic-sdk-go/v2
    ```
  </Tab>

  <Tab title="C#">
    ```bash
    dotnet add package Anthropic
    ```
  </Tab>

  <Tab title="Ruby">
    ```bash
    bundle add anthropic
    ```
  </Tab>

  <Tab title="PHP">
    ```bash
    composer require "anthropic-ai/sdk" "guzzlehttp/guzzle:^7"
    ```
  </Tab>

  <Tab title="Rust">
    ```bash
    cargo add anthropic
    cargo add tokio --features macros,rt-multi-thread
    ```
  </Tab>
</Tabs>
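
If you use Python, you can confirm that the SDK is installed for the interpreter that will run the examples. This minimal sketch reads the installed package metadata; the `installed_version` helper is hypothetical.

```python
import sys
from importlib.metadata import PackageNotFoundError, version


def installed_version(package):
    """Hypothetical helper: return the installed version, or None if missing."""
    try:
        return version(package)
    except PackageNotFoundError:
        return None


found = installed_version("anthropic")
if found:
    print(f"anthropic {found} is available to {sys.executable}")
else:
    # pip may have installed the package for a different interpreter.
    print(f"Run: {sys.executable} -m pip install anthropic")
```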

## Create your first session

<Steps>
  <Step title="Create an agent">
    Create an agent that defines the model, system prompt, and available tools.

    <CodeGroup defaultLanguage="CLI">
      **CLI sign-in**

      <CodeGroupItem>
        ```bash cURL
        curl -sS --fail-with-body https://api.anthropic.com/v1/agents \
          -H "Authorization: Bearer $(ant auth print-credentials --access-token)" \
          -H "anthropic-version: 2026-10-21" \
          -H "anthropic-beta: managed-agents-2026-04-01" \
          -H "content-type: application/json" \
          -d '{
            "name": "Coding Assistant",
            "model": "claude-opus-5-6",
            "system": "You are a helpful coding assistant. Write clean, well-documented code.",
            "tools": [
              {
                "type": "agent_toolset_20260401",
                "configs": [
                  {"name": "web_search", "enabled": false},
                  {"name": "web_fetch", "enabled": false}
                ]
              }
            ]
          }'
        ```

        Save the returned agent ID in a shell variable named `AGENT_ID`. You’ll reference it in every session you create.
      </CodeGroupItem>

      **API key**

      <CodeGroupItem>
        ```bash cURL
        curl -sS --fail-with-body https://api.anthropic.com/v1/agents \
          -H "x-api-key: $ANTHROPIC_API_KEY" \
          -H "anthropic-version: 2026-10-21" \
          -H "anthropic-beta: managed-agents-2026-04-01" \
          -H "content-type: application/json" \
          -d '{
            "name": "Coding Assistant",
            "model": "claude-opus-5-6",
            "system": "You are a helpful coding assistant. Write clean, well-documented code.",
            "tools": [
              {
                "type": "agent_toolset_20260401",
                "configs": [
                  {"name": "web_search", "enabled": false},
                  {"name": "web_fetch", "enabled": false}
                ]
              }
            ]
          }'
        ```

        Save the returned agent ID in a shell variable named `AGENT_ID`. You’ll reference it in every session you create.
      </CodeGroupItem>

      <CodeGroupItem>
        ```bash CLI
        ant apply coding-assistant.md
        ```

        <File filename="coding-assistant.md">
          ```markdown
          ---
          name: Coding Assistant
          model: claude-opus-5-6
          tools:
            - type: agent_toolset_20260401
              configs:
                - name: web_search
                  enabled: false
                - name: web_fetch
                  enabled: false
          ---

          You are a helpful coding assistant. Write clean, well-documented code.
          ```
        </File>

        [`ant apply`](https://platform.claude.com/docs/en/cli-sdks-libraries/cli/apply) prints the agent’s ID and records it in `claude-lock.json`. Save the ID in a shell variable named `AGENT_ID`. You’ll reference it in every session you create.
      </CodeGroupItem>

      <CodeGroupItem>
        ```python Python
        from anthropic import Anthropic

        client = Anthropic()

        agent = client.beta.agents.create(
            name="Coding Assistant",
            model="claude-opus-5-6",
            system="You are a helpful coding assistant. Write clean, well-documented code.",
            tools=[
                {
                    "type": "agent_toolset_20260401",
                    "configs": [
                        {"name": "web_search", "enabled": False},
                        {"name": "web_fetch", "enabled": False},
                    ],
                },
            ],
        )

        print(f"Agent ID: {agent.id}, version: {agent.version}")
        ```

        Save the returned `agent.id`. You’ll reference it in every session you create.
      </CodeGroupItem>

      <CodeGroupItem>
        ```typescript TypeScript
        import Anthropic from "@anthropic-ai/sdk";

        const client = new Anthropic();

        const agent = await client.beta.agents.create({
          name: "Coding Assistant",
          model: "claude-opus-5-6",
          system: "You are a helpful coding assistant. Write clean, well-documented code.",
          tools: [
            {
              type: "agent_toolset_20260401",
              configs: [
                { name: "web_search", enabled: false },
                { name: "web_fetch", enabled: false }
              ]
            }
          ]
        });

        console.log(`Agent ID: ${agent.id}, version: ${agent.version}`);
        ```

        Save the returned `agent.id`. You’ll reference it in every session you create.
      </CodeGroupItem>

      <CodeGroupItem>
        ```csharp C#
        using Anthropic;
        using Anthropic.Models.Beta.Agents;
        using Anthropic.Models.Beta.Environments;
        using Anthropic.Models.Beta.Sessions;
        using Anthropic.Models.Beta.Sessions.Events;

        var client = new AnthropicClient();

        var agent = await client.Beta.Agents.Create(new()
        {
            Name = "Coding Assistant",
            Model = BetaManagedAgentsModel.ClaudeOpus5_6,
            System = "You are a helpful coding assistant. Write clean, well-documented code.",
            Tools =
            [
                new BetaManagedAgentsAgentToolset20260401Params
                {
                    Configs =
                    [
                        new BetaManagedAgentsWebSearchToolConfigParams { Enabled = false },
                        new BetaManagedAgentsWebFetchToolConfigParams { Enabled = false },
                    ],
                },
            ],
        });

        Console.WriteLine($"Agent ID: {agent.ID}, version: {agent.Version}");
        ```

        Save the returned `agent.ID`. You’ll reference it in every session you create.
      </CodeGroupItem>

      <CodeGroupItem>
        ```go Go
        package main

        import (
        	"context"
        	"fmt"

        	"github.com/anthropics/anthropic-sdk-go/v2"
        )

        func main() {
        	client := anthropic.NewClient()
        	ctx := context.Background()

        	agent, err := client.Beta.Agents.New(ctx, anthropic.BetaAgentNewParams{
        		Name: "Coding Assistant",
        		Model: anthropic.BetaManagedAgentsModelConfigParams{
        			ID: anthropic.BetaManagedAgentsModelClaudeOpus5_6,
        		},
        		System: anthropic.String("You are a helpful coding assistant. Write clean, well-documented code."),
        		Tools: []anthropic.BetaAgentNewParamsToolUnion{{
        			OfAgentToolset20260401: &anthropic.BetaManagedAgentsAgentToolset20260401Params{
        				Configs: []anthropic.BetaManagedAgentsAgentToolConfigParamsUnion{
        					{OfWebSearch: &anthropic.BetaManagedAgentsWebSearchToolConfigParams{
        						Enabled: anthropic.Bool(false),
        					}},
        					{OfWebFetch: &anthropic.BetaManagedAgentsWebFetchToolConfigParams{
        						Enabled: anthropic.Bool(false),
        					}},
        				},
        			},
        		}},
        	})
        	if err != nil {
        		panic(err)
        	}

        	fmt.Printf("Agent ID: %s, version: %d\n", agent.ID, agent.Version)
        ```

        Save the returned `agent.ID`. You’ll reference it in every session you create. This snippet leaves `main` open because the Go snippets in the following steps continue inside it.
      </CodeGroupItem>

      <CodeGroupItem>
        ```java Java
        import com.anthropic.client.okhttp.AnthropicOkHttpClient;
        import com.anthropic.models.beta.agents.AgentCreateParams;
        import com.anthropic.models.beta.agents.BetaManagedAgentsAgentToolset20260401Params;
        import com.anthropic.models.beta.agents.BetaManagedAgentsModel;
        import com.anthropic.models.beta.agents.BetaManagedAgentsWebFetchToolConfigParams;
        import com.anthropic.models.beta.agents.BetaManagedAgentsWebSearchToolConfigParams;
        import com.anthropic.models.beta.environments.BetaCloudConfigParams;
        import com.anthropic.models.beta.environments.BetaLimitedNetworkParams;
        import com.anthropic.models.beta.environments.EnvironmentCreateParams;
        import com.anthropic.models.beta.sessions.SessionCreateParams;
        import com.anthropic.models.beta.sessions.events.BetaManagedAgentsUserMessageEventParams;
        import com.anthropic.models.beta.sessions.events.EventSendParams;

        void main() {
            var client = AnthropicOkHttpClient.fromEnv();

            var agent = client.beta().agents().create(AgentCreateParams.builder()
                .name("Coding Assistant")
                .model(BetaManagedAgentsModel.CLAUDE_OPUS_5_6)
                .system("You are a helpful coding assistant. Write clean, well-documented code.")
                .addTool(BetaManagedAgentsAgentToolset20260401Params.builder()
                    .addConfig(BetaManagedAgentsWebSearchToolConfigParams.builder()
                        .enabled(false)
                        .build())
                    .addConfig(BetaManagedAgentsWebFetchToolConfigParams.builder()
                        .enabled(false)
                        .build())
                    .build())
                .build());

            IO.println("Agent ID: " + agent.id() + ", version: " + agent.version());
        ```

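        Save the returned `agent.id()`. You’ll reference it in every session you create. This snippet leaves `main` open because the Java snippets in the following steps continue inside it.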
      </CodeGroupItem>

      <CodeGroupItem>
        ```php PHP
        <?php

        // Load the packages installed with Composer.
        require __DIR__ . '/vendor/autoload.php';

        use Anthropic\Beta\Agents\BetaManagedAgentsAgentToolset20260401Params;
        use Anthropic\Beta\Agents\BetaManagedAgentsModel;
        use Anthropic\Beta\Agents\BetaManagedAgentsWebFetchToolConfigParams;
        use Anthropic\Beta\Agents\BetaManagedAgentsWebSearchToolConfigParams;
        use Anthropic\Client;

        $client = new Client();

        $agent = $client->beta->agents->create(
            name: 'Coding Assistant',
            model: BetaManagedAgentsModel::CLAUDE_OPUS_5_6,
            system: 'You are a helpful coding assistant. Write clean, well-documented code.',
            tools: [
                BetaManagedAgentsAgentToolset20260401Params::with(
                    configs: [
                        BetaManagedAgentsWebSearchToolConfigParams::with(enabled: false),
                        BetaManagedAgentsWebFetchToolConfigParams::with(enabled: false),
                    ],
                ),
            ],
        );

        echo "Agent ID: {$agent->id}, version: {$agent->version}\n";
        ```

        Save the returned `$agent->id`. You’ll reference it in every session you create.
      </CodeGroupItem>

      <CodeGroupItem>
        ```ruby Ruby
        require "anthropic"

        client = Anthropic::Client.new

        agent = client.beta.agents.create(
          name: "Coding Assistant",
          model: Anthropic::Beta::BetaManagedAgentsModel::CLAUDE_OPUS_5_6,
          system_: "You are a helpful coding assistant. Write clean, well-documented code.",
          tools: [
            {
              type: "agent_toolset_20260401",
              configs: [
                {name: "web_search", enabled: false},
                {name: "web_fetch", enabled: false}
              ]
            }
          ]
        )

        puts "Agent ID: #{agent.id}, version: #{agent.version}"
        ```

        Save the returned `agent.id`. You’ll reference it in every session you create.
      </CodeGroupItem>

      <CodeGroupItem>
        ```rust Rust
        use anthropic::{
            Client,
            types::beta::{
                agents::{
                    AgentCreateParams, BetaManagedAgentsAgentToolset20260401Params, BetaManagedAgentsModel,
                    BetaManagedAgentsWebFetchToolConfigParams, BetaManagedAgentsWebSearchToolConfigParams,
                },
                environments::{BetaCloudConfigParams, BetaLimitedNetworkParams, EnvironmentCreateParams},
                sessions::{
                    SessionCreateParams,
                    events::{
                        BetaManagedAgentsAgentMessageContentBlock as Block, BetaManagedAgentsEventParams,
                        BetaManagedAgentsStreamSessionEvents as Event, EventSendParams,
                    },
                },
            },
        };

        #[tokio::main]
        async fn main() -> anthropic::Result<()> {
            let client = Client::from_env()?;

            let toolset = BetaManagedAgentsAgentToolset20260401Params::new()
                .add_config(BetaManagedAgentsWebSearchToolConfigParams::new().enabled(false))
                .add_config(BetaManagedAgentsWebFetchToolConfigParams::new().enabled(false));
            let params = AgentCreateParams::builder()
                .name("Coding Assistant")
                .model(BetaManagedAgentsModel::ClaudeOpus5_6)
                .system("You are a helpful coding assistant. Write clean, well-documented code.")
                .add_tool(toolset)
                .build();
            let agent = client.beta().agents().create(params).await?;

            println!("Agent ID: {}, version: {}", agent.id, agent.version);
        ```

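        Save the returned `agent.id`. You’ll reference it in every session you create. This snippet leaves `main` open because the Rust snippets in the following steps continue inside it.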
      </CodeGroupItem>

      <CodeGroupItem>
        ```hcl Terraform
        terraform {
          required_providers {
            anthropic = {
              source = "anthropics/anthropic"
            }
          }
        }

        provider "anthropic" {
          organization_id = "00000000-0000-0000-0000-000000000000" # Replace with your organization ID
        }

        resource "anthropic_beta_agent" "coding_assistant" {
          name   = "Coding Assistant"
          model  = { id = "claude-opus-5-6" }
          system = "You are a helpful coding assistant. Write clean, well-documented code."
          tools = [
            {
              agent_toolset_20260401 = {
                configs = [
                  { web_search = { enabled = false } },
                  { web_fetch = { enabled = false } },
                ]
              }
            },
          ]
        }

        output "agent_id" {
          value = anthropic_beta_agent.coding_assistant.id
        }

        output "agent_version" {
          value = anthropic_beta_agent.coding_assistant.version
        }
        ```

        `terraform apply` prints the agent’s ID as the `agent_id` output. You’ll reference it in every session you create.
      </CodeGroupItem>
    </CodeGroup>
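
If you use cURL, one way to save the ID is to read it from the JSON response and turn it into an `export` command. This minimal sketch assumes the ID is a top-level `id` field, as `agent.id` in the SDK examples suggests. The `export_line` helper and the sample response are hypothetical.

```python
import json
import shlex


def export_line(variable, response_body):
    """Hypothetical helper: build a shell export command from a create response."""
    # Assumption: the response has a top-level "id" field.
    resource_id = json.loads(response_body)["id"]
    # Quote the value so it is safe to paste into a POSIX shell.
    return f"export {variable}={shlex.quote(resource_id)}"


# Placeholder response, not real API output.
sample_response = '{"id": "agent_placeholder", "version": 1}'

print(export_line("AGENT_ID", sample_response))  # export AGENT_ID=agent_placeholder
```

Under the same assumption, the helper also works for the environment response with `ENVIRONMENT_ID`.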

    The `agent_toolset_20260401` tool type enables the prebuilt agent tools (bash, file operations, web search, and more). This example disables web search and web fetch because the task in this guide, writing a short Python script, doesn’t use the web. Give an agent [only the tools it needs](https://platform.claude.com/docs/en/managed-agents/secure-deployment#give-the-agent-the-smallest-tool-set). See [Tools](https://platform.claude.com/docs/en/managed-agents/tools) for the complete list and per-tool configuration options.
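
Because the toolset enables the prebuilt tools and `configs` turns individual ones off, you can build the `tools` entry from the list of tools an agent doesn’t need. This minimal sketch uses only the tool names shown in this guide; the `toolset` helper is hypothetical.

```python
import json


def toolset(disabled):
    """Hypothetical helper: the prebuilt toolset with the named tools turned off."""
    return {
        "type": "agent_toolset_20260401",
        "configs": [{"name": name, "enabled": False} for name in disabled],
    }


# Matches this guide's agent: no web search and no web fetch.
offline_tools = [toolset(["web_search", "web_fetch"])]

# A variant that leaves web fetch enabled but turns off web search.
fetch_only_tools = [toolset(["web_search"])]

print(json.dumps(offline_tools, indent=2))
```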
  </Step>

  <Step title="Create an environment">
    An environment defines the sandbox where your agent runs. This one uses `limited` [networking](https://platform.claude.com/docs/en/managed-agents/environments#networking) with package managers allowed, so code running in the sandbox can reach public [package registries and code hosts](https://platform.claude.com/docs/en/managed-agents/environments#package-manager-hosts).

    With `limited` networking, the [`allowed_hosts` list](https://platform.claude.com/docs/en/managed-agents/environments#networking) (`allowedHosts` in Java and PHP, `AllowedHosts` in C# and Go) also applies to web search and web fetch, even though those tools run outside the sandbox. With no hosts listed, as in this environment, they return no pages or search results. If your own agent uses these tools, add the hosts it needs to that list.

    <CodeGroup defaultLanguage="CLI">
      **CLI sign-in**

      <CodeGroupItem>
        ```bash cURL
        curl -sS --fail-with-body https://api.anthropic.com/v1/environments \
          -H "Authorization: Bearer $(ant auth print-credentials --access-token)" \
          -H "anthropic-version: 2026-10-21" \
          -H "anthropic-beta: managed-agents-2026-04-01" \
          -H "content-type: application/json" \
          -d '{
            "name": "quickstart-env",
            "config": {
              "type": "cloud",
              "networking": {"type": "limited", "allow_package_managers": true}
            }
          }'
        ```

        Save the returned environment ID in a shell variable named `ENVIRONMENT_ID`.
      </CodeGroupItem>

      **API key**

      <CodeGroupItem>
        ```bash cURL
        curl -sS --fail-with-body https://api.anthropic.com/v1/environments \
          -H "x-api-key: $ANTHROPIC_API_KEY" \
          -H "anthropic-version: 2026-10-21" \
          -H "anthropic-beta: managed-agents-2026-04-01" \
          -H "content-type: application/json" \
          -d '{
            "name": "quickstart-env",
            "config": {
              "type": "cloud",
              "networking": {"type": "limited", "allow_package_managers": true}
            }
          }'
        ```

        Save the returned environment ID in a shell variable named `ENVIRONMENT_ID`.
      </CodeGroupItem>

      <CodeGroupItem>
        ```bash CLI
        ant apply environment.yaml
        ```

        <File filename="environment.yaml">
          ```yaml
          # yaml-language-server: $schema=https://platform.claude.com/schemas/ant/beta/environment.json
          name: quickstart-env
          config:
            type: cloud
            networking:
              type: limited
              allow_package_managers: true
          ```
        </File>

        [`ant apply`](https://platform.claude.com/docs/en/cli-sdks-libraries/cli/apply) also records the environment’s ID in `claude-lock.json`. Save the ID in a shell variable named `ENVIRONMENT_ID`. To create the agent and the environment with one command, pass both files: `ant apply coding-assistant.md environment.yaml`.
      </CodeGroupItem>

      <CodeGroupItem>
        ```python Python
        environment = client.beta.environments.create(
            name="quickstart-env",
            config={
                "type": "cloud",
                "networking": {"type": "limited", "allow_package_managers": True},
            },
        )

        print(f"Environment ID: {environment.id}")
        ```

        Save the returned `environment.id` too.
      </CodeGroupItem>

      <CodeGroupItem>
        ```typescript TypeScript
        const environment = await client.beta.environments.create({
          name: "quickstart-env",
          config: {
            type: "cloud",
            networking: { type: "limited", allow_package_managers: true }
          }
        });

        console.log(`Environment ID: ${environment.id}`);
        ```

        Save the returned `environment.id` too.
      </CodeGroupItem>

      <CodeGroupItem>
        ```csharp C#
        var environment = await client.Beta.Environments.Create(new()
        {
            Name = "quickstart-env",
            Config = new BetaCloudConfigParams
            {
                Networking = new BetaLimitedNetworkParams { AllowPackageManagers = true },
            },
        });

        Console.WriteLine($"Environment ID: {environment.ID}");
        ```

        Save the returned `environment.ID` too.
      </CodeGroupItem>

      <CodeGroupItem>
        ```go Go
        environment, err := client.Beta.Environments.New(ctx, anthropic.BetaEnvironmentNewParams{
        	Name: "quickstart-env",
        	Config: anthropic.BetaEnvironmentNewParamsConfigUnion{
        		OfCloud: &anthropic.BetaCloudConfigParams{
        			Networking: anthropic.BetaCloudConfigParamsNetworkingUnion{
        				OfLimited: &anthropic.BetaLimitedNetworkParams{
        					AllowPackageManagers: anthropic.Bool(true),
        				},
        			},
        		},
        	},
        })
        if err != nil {
        	panic(err)
        }

        fmt.Printf("Environment ID: %s\n", environment.ID)
        ```

        Save the returned `environment.ID` too.
      </CodeGroupItem>

      <CodeGroupItem>
        ```java Java
        var environment = client.beta().environments().create(EnvironmentCreateParams.builder()
            .name("quickstart-env")
            .config(BetaCloudConfigParams.builder()
                .networking(BetaLimitedNetworkParams.builder()
                    .allowPackageManagers(true)
                    .build())
                .build())
            .build());

        IO.println("Environment ID: " + environment.id());
        ```

        Save the returned `environment.id()` too.
      </CodeGroupItem>

      <CodeGroupItem>
        ```php PHP
        $environment = $client->beta->environments->create(
            name: 'quickstart-env',
            config: [
                'type' => 'cloud',
                'networking' => ['type' => 'limited', 'allow_package_managers' => true],
            ],
        );

        echo "Environment ID: {$environment->id}\n";
        ```

        Save the returned `$environment->id` too.
      </CodeGroupItem>

      <CodeGroupItem>
        ```ruby Ruby
        environment = client.beta.environments.create(
          name: "quickstart-env",
          config: {type: "cloud", networking: {type: "limited", allow_package_managers: true}}
        )

        puts "Environment ID: #{environment.id}"
        ```

        Save the returned `environment.id` too.
      </CodeGroupItem>

      <CodeGroupItem>
        ```rust Rust
        let networking = BetaLimitedNetworkParams::new().allow_package_managers(true);
        let params = EnvironmentCreateParams::new("quickstart-env")
            .config(BetaCloudConfigParams::new().networking(networking));
        let environment = client.beta().environments().create(params).await?;

        println!("Environment ID: {}", environment.id);
        ```

        Save the returned `environment.id` too.
      </CodeGroupItem>

      <CodeGroupItem>
        ```hcl Terraform
        resource "anthropic_beta_environment" "quickstart_env" {
          name = "quickstart-env"
          config = {
            cloud = {
              networking = {
                limited = {
                  allow_package_managers = true
                }
              }
            }
          }
        }

        output "environment_id" {
          value = anthropic_beta_environment.quickstart_env.id
        }
        ```

        `terraform apply` prints the environment’s ID as the `environment_id` output.
      </CodeGroupItem>
    </CodeGroup>
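
For an agent that uses web search or web fetch, the environment config also needs `allowed_hosts`. This minimal sketch assumes the list sits inside `networking` next to `allow_package_managers` and holds plain hostnames; check the networking reference for the exact format. The `limited_config` helper and the example host are hypothetical.

```python
import json


def limited_config(allowed_hosts=()):
    """Hypothetical helper: cloud config with limited networking."""
    networking = {"type": "limited", "allow_package_managers": True}
    if allowed_hosts:
        # Assumption: allowed_hosts is a list of hostnames inside "networking".
        networking["allowed_hosts"] = list(allowed_hosts)
    return {"type": "cloud", "networking": networking}


# Same config as this guide: web search and web fetch return nothing.
quickstart_config = limited_config()

# Example host for an agent that needs to read the Python documentation.
docs_config = limited_config(["docs.python.org"])

print(json.dumps(docs_config, indent=2))
```

You would pass the result as `config` when creating the environment.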

    <Tip>
      This quickstart uses a cloud environment. To decide whether to run tools on your own infrastructure with a [self-hosted sandbox](https://platform.claude.com/docs/en/managed-agents/self-hosted-sandboxes) instead, see [Choosing an agent environment](https://platform.claude.com/docs/en/managed-agents/choosing-an-environment).
    </Tip>
  </Step>

  <Step title="Start a session">
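    Create a session that references your agent and environment. The cURL and CLI examples read the two IDs from the `AGENT_ID` and `ENVIRONMENT_ID` shell variables, so set those first.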
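
If `AGENT_ID` or `ENVIRONMENT_ID` is unset, the shell expands it to an empty string and the request goes out without an ID. This minimal sketch checks the values first, then builds the same request as the API key cURL example without sending it. The `session_request` helper and the placeholder values are hypothetical.

```python
import json
import urllib.request


def session_request(env):
    """Hypothetical helper: build (but don't send) the create-session request."""
    required = ("ANTHROPIC_API_KEY", "AGENT_ID", "ENVIRONMENT_ID")
    missing = [name for name in required if not env.get(name)]
    if missing:
        raise ValueError(f"Set these variables first: {', '.join(missing)}")

    # json.dumps handles the quoting that the cURL example does by hand.
    body = json.dumps({
        "agent": env["AGENT_ID"],
        "environment_id": env["ENVIRONMENT_ID"],
        "title": "Quickstart session",
    }).encode("utf-8")

    return urllib.request.Request(
        "https://api.anthropic.com/v1/sessions",
        data=body,
        headers={
            "x-api-key": env["ANTHROPIC_API_KEY"],
            "anthropic-version": "2026-10-21",
            "anthropic-beta": "managed-agents-2026-04-01",
            "content-type": "application/json",
        },
        method="POST",
    )


# Placeholder values; pass os.environ to use your real ones.
request = session_request({
    "ANTHROPIC_API_KEY": "sk-ant-...",
    "AGENT_ID": "agent_placeholder",
    "ENVIRONMENT_ID": "env_placeholder",
})
print(request.get_method(), request.full_url)
# POST https://api.anthropic.com/v1/sessions
```

With real values, `urllib.request.urlopen(request)` would send the request.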

    <CodeGroup>
      **CLI sign-in**

      ```bash cURL
      curl -sS --fail-with-body https://api.anthropic.com/v1/sessions \
        -H "Authorization: Bearer $(ant auth print-credentials --access-token)" \
        -H "anthropic-version: 2026-10-21" \
        -H "anthropic-beta: managed-agents-2026-04-01" \
        -H "content-type: application/json" \
        -d '{
          "agent": "'"$AGENT_ID"'",
          "environment_id": "'"$ENVIRONMENT_ID"'",
          "title": "Quickstart session"
        }'
      ```

      **API key**

      ```bash cURL
      curl -sS --fail-with-body https://api.anthropic.com/v1/sessions \
        -H "x-api-key: $ANTHROPIC_API_KEY" \
        -H "anthropic-version: 2026-10-21" \
        -H "anthropic-beta: managed-agents-2026-04-01" \
        -H "content-type: application/json" \
        -d '{
          "agent": "'"$AGENT_ID"'",
          "environment_id": "'"$ENVIRONMENT_ID"'",
          "title": "Quickstart session"
        }'
      ```

      ```bash CLI
      ant beta:sessions create \
        --agent "$AGENT_ID" \
        --environment-id "$ENVIRONMENT_ID" \
        --title "Quickstart session"
      ```

      ```python Python
      session = client.beta.sessions.create(
          agent=agent.id,
          environment_id=environment.id,
          title="Quickstart session",
      )

      print(f"Session ID: {session.id}")
      ```

      ```typescript TypeScript
      const session = await client.beta.sessions.create({
        agent: agent.id,
        environment_id: environment.id,
        title: "Quickstart session"
      });

      console.log(`Session ID: ${session.id}`);
      ```

      ```csharp C#
      var session = await client.Beta.Sessions.Create(new()
      {
          Agent = agent.ID,
          EnvironmentID = environment.ID,
          Title = "Quickstart session",
      });

      Console.WriteLine($"Session ID: {session.ID}");
      ```

      ```go Go
      session, err := client.Beta.Sessions.New(ctx, anthropic.BetaSessionNewParams{
      	Agent:         anthropic.BetaSessionNewParamsAgentUnion{OfString: anthropic.String(agent.ID)},
      	EnvironmentID: environment.ID,
      	Title:         anthropic.String("Quickstart session"),
      })
      if err != nil {
      	panic(err)
      }

      fmt.Printf("Session ID: %s\n", session.ID)
      ```

      ```java Java
      var session = client.beta().sessions().create(SessionCreateParams.builder()
          .agent(agent.id())
          .environmentId(environment.id())
          .title("Quickstart session")
          .build());

      IO.println("Session ID: " + session.id());
      ```

      ```php PHP
      $session = $client->beta->sessions->create(
          agent: $agent->id,
          environmentID: $environment->id,
          title: 'Quickstart session',
      );

      echo "Session ID: {$session->id}\n";
      ```

      ```ruby Ruby
      session = client.beta.sessions.create(
        agent: agent.id,
        environment_id: environment.id,
        title: "Quickstart session"
      )

      puts "Session ID: #{session.id}"
      ```

      ```rust Rust
      let params = SessionCreateParams::builder()
          .agent(&agent.id)
          .environment_id(&environment.id)
          .title("Quickstart session")
          .build();
      let session = client.beta().sessions().create(params).await?;

      println!("Session ID: {}", session.id);
      ```
    </CodeGroup>
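
If you call the HTTP API without an SDK, a JSON encoder avoids the shell quoting in the cURL examples. The following is a minimal sketch of the API key request using only the Python standard library. The helper names are hypothetical, and it assumes the response is a JSON object with an `id` field, matching `session.id` in the SDK examples.

```python
import json
import urllib.request

API_URL = "https://api.anthropic.com/v1/sessions"


def build_session_request(api_key, agent_id, environment_id, title):
    """Hypothetical helper: build the same POST request as the cURL example."""
    body = {"agent": agent_id, "environment_id": environment_id, "title": title}
    return urllib.request.Request(
        API_URL,
        # json.dumps escapes quotes and other special characters in the values
        data=json.dumps(body).encode("utf-8"),
        headers={
            "x-api-key": api_key,
            "anthropic-version": "2026-10-21",
            "anthropic-beta": "managed-agents-2026-04-01",
            "content-type": "application/json",
        },
        method="POST",
    )


def create_session(request):
    """Hypothetical helper: send the request and return the new session's ID."""
    with urllib.request.urlopen(request) as response:
        # Assumption: the response body has an "id" field
        return json.load(response)["id"]
```

Keeping request construction separate from sending lets you inspect the headers and body before making a network call.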
  </Step>

  <Step title="Send a message and stream the response">
    Open a stream, send a user event, then process events as they arrive. Opening the stream first means you are already listening when the agent starts to respond:

    <CodeGroup exclude="shell">
      <CodeGroupItem language="cURL">
        This workflow needs more logic than a single shell command. Use the [Anthropic SDK](https://platform.claude.com/docs/en/cli-sdks-libraries/overview) to run it.
      </CodeGroupItem>

      <CodeGroupItem language="CLI">
        This workflow needs more logic than a single shell command. Use the [Anthropic SDK](https://platform.claude.com/docs/en/cli-sdks-libraries/overview) to run it.
      </CodeGroupItem>

      ```python Python
      with client.beta.sessions.events.stream(session.id) as stream:
          # Send the user message after the stream opens
          client.beta.sessions.events.send(
              session.id,
              events=[
                  {
                      "type": "user.message",
                      "content": [
                          {
                              "type": "text",
                              "text": "Create a Python script that generates the first 20 Fibonacci numbers and saves them to fibonacci.txt",
                          },
                      ],
                  },
              ],
          )

          # Process streaming events
          for event in stream:
              match event.type:
                  case "agent.message":
                      for block in event.content:
                          if block.type == "text":
                              print(block.text, end="")
                  case "agent.tool_use":
                      print(f"\n[Using tool: {event.name}]")
                  case "session.status_idle":
                      print("\n\nAgent finished.")
                      break
      ```

      ```typescript TypeScript
      const stream = await client.beta.sessions.events.stream(session.id);

      // Send the user message after the stream opens
      await client.beta.sessions.events.send(session.id, {
        events: [
          {
            type: "user.message",
            content: [
              {
                type: "text",
                text: "Create a Python script that generates the first 20 Fibonacci numbers and saves them to fibonacci.txt"
              }
            ]
          }
        ]
      });

      // Process streaming events
      loop: for await (const event of stream) {
        switch (event.type) {
          case "agent.message":
            for (const block of event.content) {
              if (block.type === "text") {
                process.stdout.write(block.text);
              }
            }
            break;
          case "agent.tool_use":
            console.log(`\n[Using tool: ${event.name}]`);
            break;
          case "session.status_idle":
            console.log("\n\nAgent finished.");
            break loop;
        }
      }
      ```

      ```csharp C#
      var stream = client.Beta.Sessions.Events.StreamStreaming(session.ID);

      // Send the user message after the stream opens
      await client.Beta.Sessions.Events.Send(session.ID, new()
      {
          Events =
          [
              new BetaManagedAgentsUserMessageEventParams
              {
                  Content =
                  [
                      new BetaManagedAgentsTextBlock
                      {
                          Text = "Create a Python script that generates the first 20 Fibonacci numbers and saves them to fibonacci.txt",
                      },
                  ],
              },
          ],
      });

      // Process streaming events
      await foreach (var streamEvent in stream)
      {
          if (streamEvent.Value is BetaManagedAgentsAgentMessageEvent message)
          {
              foreach (var block in message.Content)
              {
                  if (block.Value is BetaManagedAgentsTextBlock textBlock)
                  {
                      Console.Write(textBlock.Text);
                  }
              }
          }
          else if (streamEvent.Value is BetaManagedAgentsAgentToolUseEvent toolUse)
          {
              Console.WriteLine($"\n[Using tool: {toolUse.Name}]");
          }
          else if (streamEvent.Value is BetaManagedAgentsSessionStatusIdleEvent)
          {
              Console.WriteLine("\n\nAgent finished.");
              break;
          }
      }
      ```

      ```go Go
      	stream := client.Beta.Sessions.Events.StreamEvents(ctx, session.ID, anthropic.BetaSessionEventStreamParams{})
      	defer stream.Close()

      	// Send the user message after the stream opens
      	_, err = client.Beta.Sessions.Events.Send(ctx, session.ID, anthropic.BetaSessionEventSendParams{
      		Events: []anthropic.BetaManagedAgentsEventParamsUnion{{
      			OfUserMessage: &anthropic.BetaManagedAgentsUserMessageEventParams{
      				Content: []anthropic.BetaManagedAgentsUserMessageEventParamsContentUnion{{
      					OfText: &anthropic.BetaManagedAgentsTextBlockParam{
      						Text: "Create a Python script that generates the first 20 Fibonacci numbers and saves them to fibonacci.txt",
      					},
      				}},
      			},
      		}},
      	})
      	if err != nil {
      		panic(err)
      	}

      	// Process streaming events
      loop:
      	for stream.Next() {
      		switch event := stream.Current().AsAny().(type) {
      		case anthropic.BetaManagedAgentsAgentMessageEvent:
      			for _, block := range event.Content {
      				if block.Type == "text" {
      					fmt.Print(block.Text)
      				}
      			}
      		case anthropic.BetaManagedAgentsAgentToolUseEvent:
      			fmt.Printf("\n[Using tool: %s]\n", event.Name)
      		case anthropic.BetaManagedAgentsSessionStatusIdleEvent:
      			fmt.Print("\n\nAgent finished.\n")
      			break loop
      		}
      	}
      	if err := stream.Err(); err != nil {
      		panic(err)
      	}
      ```

      ```java Java
      try (var stream = client.beta().sessions().events().streamStreaming(session.id())) {
          // Send the user message after the stream opens
          client.beta().sessions().events().send(session.id(), EventSendParams.builder()
              .addEvent(BetaManagedAgentsUserMessageEventParams.builder()
                  .addTextContent("Create a Python script that generates the first 20 Fibonacci numbers and saves them to fibonacci.txt")
                  .build())
              .build());

          // Process streaming events
          loop:
          for (var event : stream) {
              switch (event.type().value()) {
                  case AGENT_MESSAGE -> event.asAgentMessage().content().forEach(block -> block.text().ifPresent(textBlock -> IO.print(textBlock.text())));
                  case AGENT_TOOL_USE -> IO.println("\n[Using tool: " + event.asAgentToolUse().name() + "]");
                  case SESSION_STATUS_IDLE -> {
                      IO.println("\n\nAgent finished.");
                      break loop;
                  }
              }
          }
      }
      ```

      ```php PHP
      $stream = $client->beta->sessions->events->streamStream($session->id);

      // Send the user message after the stream opens
      $client->beta->sessions->events->send(
          $session->id,
          events: [
              [
                  'type' => 'user.message',
                  'content' => [
                      ['type' => 'text', 'text' => 'Create a Python script that generates the first 20 Fibonacci numbers and saves them to fibonacci.txt'],
                  ],
              ],
          ],
      );

      // Process streaming events
      foreach ($stream as $event) {
          match (true) {
              $event instanceof \Anthropic\Beta\Sessions\Events\ManagedAgentsAgentMessageEvent => array_walk(
                  $event->content,
                  static fn ($block) => $block instanceof \Anthropic\Beta\Sessions\Events\ManagedAgentsTextBlock ? print($block->text) : null,
              ),
              $event instanceof \Anthropic\Beta\Sessions\Events\ManagedAgentsAgentToolUseEvent => print("\n[Using tool: {$event->name}]\n"),
              $event instanceof \Anthropic\Beta\Sessions\Events\ManagedAgentsSessionStatusIdleEvent => print("\n\nAgent finished.\n"),
              default => null,
          };
          if ($event->type === 'session.status_idle') {
              break;
          }
      }
      ```

      ```ruby Ruby
      stream = client.beta.sessions.events.stream_events(session.id)

      # Send the user message after the stream opens
      client.beta.sessions.events.send_(
        session.id,
        events: [{
          type: "user.message",
          content: [{type: "text", text: "Create a Python script that generates the first 20 Fibonacci numbers and saves them to fibonacci.txt"}]
        }]
      )

      # Process streaming events
      stream.each do |event|
        case event
        when Anthropic::Beta::Sessions::BetaManagedAgentsAgentMessageEvent
          event.content.each { print it.text if it.is_a?(Anthropic::Beta::Sessions::BetaManagedAgentsTextBlock) }
        when Anthropic::Beta::Sessions::BetaManagedAgentsAgentToolUseEvent
          puts "\n[Using tool: #{event.name}]"
        when Anthropic::Beta::Sessions::BetaManagedAgentsSessionStatusIdleEvent
          puts "\n\nAgent finished."
          break
        else
          # ignore other event types
        end
      end
      ```

      ```rust Rust
      let events = client.beta().sessions().events();
      let mut stream = events.stream(&session.id).await?;

      // Send the user message after the stream opens
      let task = "Create a Python script that generates the first 20 Fibonacci numbers \
                  and saves them to fibonacci.txt";
      let params = EventSendParams::builder()
          .session_id(&session.id)
          .events([BetaManagedAgentsEventParams::user_message(task)])
          .build();
      events.send(params).await?;

      // Process streaming events
      while let Some(event) = stream.try_next().await? {
          match event {
              Event::AgentMessage(event) => {
                  for block in event.content {
                      if let Block::Text(block) = block {
                          print!("{}", block.text);
                      }
                  }
              }
              Event::AgentToolUse(event) => println!("\n[Using tool: {}]", event.name),
              Event::SessionStatusIdle(_) => {
                  println!("\n\nAgent finished.");
                  break;
              }
              _ => {}
          }
      }
      ```
    </CodeGroup>
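
To get the reply as a value instead of printing it, you can wrap the same open, send, and read sequence in a function. This sketch reuses the SDK calls from the Python example; the `ask` helper is hypothetical, and it assumes the first `session.status_idle` event on the stream marks the end of the turn you just started.

```python
def ask(client, session_id, text):
    """Hypothetical helper: send one message, return (reply text, tool names)."""
    reply, tools = [], []
    with client.beta.sessions.events.stream(session_id) as stream:
        # Send the user message after the stream opens
        client.beta.sessions.events.send(
            session_id,
            events=[
                {
                    "type": "user.message",
                    "content": [{"type": "text", "text": text}],
                },
            ],
        )
        for event in stream:
            if event.type == "agent.message":
                # Keep text blocks and skip any other block types
                reply.extend(
                    block.text for block in event.content if block.type == "text"
                )
            elif event.type == "agent.tool_use":
                tools.append(event.name)
            elif event.type == "session.status_idle":
                # Assumption: the first idle event ends this turn
                break
    return "".join(reply), tools
```

For example, `reply, tools = ask(client, session.id, "List the files you created")` returns the agent’s text and the names of the tools it called.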

    The agent writes a Python script, runs it in the sandbox, and verifies that the output file was created. Your output should look similar to this:

    ```text wrap
    I'll create a Python script that generates the first 20 Fibonacci numbers and saves them to a file.
    [Using tool: write]
    [Using tool: bash]
    The script ran successfully. Let me verify the output file.
    [Using tool: bash]
    fibonacci.txt contains the first 20 Fibonacci numbers (0 through 4181).

    Agent finished.
    ```
  </Step>
</Steps>
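
The range in the sample output, 0 through 4181, holds when the sequence starts at 0 and 1. The following sketch computes those values so you can compare them with the contents of `fibonacci.txt`. The function names are hypothetical, and it assumes the file holds only whitespace-separated numbers; the agent may choose a different layout.

```python
def fibonacci(count):
    """Hypothetical helper: return the first `count` numbers, starting at 0."""
    numbers = []
    a, b = 0, 1
    for _ in range(count):
        numbers.append(a)
        a, b = b, a + b
    return numbers


def matches_expected(text, count=20):
    """Hypothetical helper: compare file contents with the expected sequence."""
    # Assumption: the text contains only whitespace-separated integers
    return [int(token) for token in text.split()] == fibonacci(count)


expected = fibonacci(20)
print(expected[0], expected[-1])  # 0 4181
```

If the agent starts the sequence at 1 instead, the 20th number is 6765 and the check returns `False`.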

## What’s happening

When you send a user event, Claude Managed Agents:

1. **Provisions a sandbox:** Your environment configuration determines how it’s built.
2. **Runs the agent loop:** Claude determines which tools to use based on your message.
3. **Runs tools:** File writes, bash commands, and other tool calls run inside the sandbox.
4. **Streams events:** You receive real-time updates as the agent works.
5. **Goes idle:** The agent emits a `session.status_idle` event when it has nothing more to do.
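
Steps 2 through 5 can be sketched as a toy loop that runs locally. This is a simplified model, not the service’s implementation: the scripted model and the dictionary standing in for the sandbox are hypothetical. Only the event type names and their `name` and `content` fields come from the examples on this page.

```python
def agent_loop(message, choose_action, sandbox):
    """Toy model (hypothetical): yield events until no work remains."""
    history = [message]
    while True:
        action = choose_action(history)  # Step 2: decide what to do next
        if action["kind"] == "tool":
            # Step 4: stream an update to the client
            yield {"type": "agent.tool_use", "name": action["name"]}
            # Step 3: run the tool and feed its result back into the loop
            history.append(sandbox[action["name"]]())
        else:
            yield {
                "type": "agent.message",
                "content": [{"type": "text", "text": action["text"]}],
            }
            break
    yield {"type": "session.status_idle"}  # Step 5: nothing more to do


def scripted_model(history):
    """Hypothetical stand-in for Claude that follows a fixed plan."""
    plan = [
        {"kind": "tool", "name": "write"},
        {"kind": "tool", "name": "bash"},
        {"kind": "reply", "text": "The script ran successfully."},
    ]
    return plan[len(history) - 1]


# Hypothetical stand-in for the sandbox: tool name -> callable
sandbox = {"write": lambda: "file written", "bash": lambda: "exit 0"}

events = list(agent_loop("Create the script", scripted_model, sandbox))
for event in events:
    print(event["type"])
```

In this model, each tool result goes back into the history, so a single user message can produce several tool calls before the session goes idle.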

## Build a complete app

Each of these quickstarts pairs Claude Managed Agents with a popular chat framework to make a complete, runnable application. The framework renders the chat interface while a managed session runs the agent loop server-side: the session holds the transcript, runs tools in a sandbox, and streams events to the front end.

<CardGroup cols={3}>
  <Card title="Chat SDK" icon="github-logo" href="https://github.com/anthropics/claude-quickstarts/tree/main/managed-agents/chat-sdk">
    A research analyst in a browser chat built with Vercel’s Chat SDK. Each conversation is one persistent session that streams its reply while a live feed shows the tool calls. Swapping the Chat SDK adapter moves the same handler to Slack, Teams, Discord, or WhatsApp.
  </Card>

  <Card title="assistant-ui" icon="github-logo" href="https://github.com/anthropics/claude-quickstarts/tree/main/managed-agents/assistant-ui">
    A spreadsheet analyst in a chat built from assistant-ui primitives. Sessions populate the thread list, a single reducer turns the session event log into messages and tool cards, and each bash command shows an inline Allow/Deny gate before it runs.
  </Card>

  <Card title="CopilotKit (AG-UI)" icon="github-logo" href="https://github.com/anthropics/claude-quickstarts/tree/main/managed-agents/copilot-kit-ag-ui">
    A personal finance assistant in a CopilotKit chat. The AG-UI adapter for Claude Managed Agents maps each chat thread to a managed session and streams replies token by token. Custom tools render interactive charts inline in the conversation.
  </Card>
</CardGroup>
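
These apps share one pattern: each chat thread corresponds to one session, so the app can store a session ID per thread and leave the transcript to the session. The following is a minimal sketch of that mapping, not code from the quickstarts. The `ThreadSessions` class and its in-memory store are hypothetical; the `sessions.create` call matches the one used earlier on this page.

```python
class ThreadSessions:
    """Hypothetical helper: map each chat thread to one managed session."""

    def __init__(self, client, agent_id, environment_id):
        self._client = client
        self._agent_id = agent_id
        self._environment_id = environment_id
        # Assumption: an in-memory dict is enough for a single process
        self._session_ids = {}

    def session_for(self, thread_id):
        """Return the thread's session ID, creating the session on first use."""
        if thread_id not in self._session_ids:
            session = self._client.beta.sessions.create(
                agent=self._agent_id,
                environment_id=self._environment_id,
                title=f"Thread {thread_id}",
            )
            self._session_ids[thread_id] = session.id
        return self._session_ids[thread_id]
```

A deployed app would likely keep this mapping in a database so that threads still resolve to their sessions after a restart.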

## Next steps

<CardGroup cols={2}>
  <Card title="Define your agent" icon="brain" href="https://platform.claude.com/docs/en/managed-agents/agent-setup">
    Create reusable, versioned agent configurations
  </Card>

  <Card title="Configure environments" icon="settings" href="https://platform.claude.com/docs/en/managed-agents/environments">
    Customize networking and sandbox settings
  </Card>

  <Card title="Agent tools" icon="tool" href="https://platform.claude.com/docs/en/managed-agents/tools">
    Enable specific tools for your agent
  </Card>

  <Card title="Session event stream" icon="lightning" href="https://platform.claude.com/docs/en/managed-agents/events-and-streaming">
    Handle events and steer the agent while it runs
  </Card>

  <Card title="Scheduled deployments" icon="arrows-clockwise" href="https://platform.claude.com/docs/en/managed-agents/scheduled-deployments">
    Run your agent on a recurring cron schedule
  </Card>

  <Card title="Knowledge wiki quickstart" icon="github-logo" href="https://github.com/anthropics/claude-quickstarts/tree/main/managed-agents/knowledge-wiki">
    Distill a document corpus once into a knowledge wiki, then answer repeated questions from it at a fraction of the cost
  </Card>
</CardGroup>