---
title: Build in Console
url: https://platform.claude.com/docs/en/managed-agents/onboarding
description: Create, test, and iterate on agents visually in the Claude Console, then run them from your code with the API.
featureMetadata:
  topic:
    title: Managed Agents
    url: https://platform.claude.com/docs/en/managed-agents/overview
  status: beta
  betaHeader: managed-agents-2026-04-01
  zdr:
    eligibility: not-eligible
    note: Not eligible for ZDR, except for self-hosted Managed Agents under Legacy ZDR. Sessions are stateful resources; transcripts persist until you delete them.
  supportedModels:
    - claude-fable-5-2
    - claude-mythos-5-2
    - claude-fable-5-1
    - claude-mythos-5-1
    - claude-fable-5
    - claude-mythos-5
    - claude-mythos-preview
    - claude-opus-5-6
    - claude-opus-5-5
    - claude-opus-5
    - claude-sonnet-5-6
    - claude-sonnet-5-5
    - claude-sonnet-5
    - claude-haiku-5-5
    - claude-haiku-4-5-20251001
    - claude-opus-4-8
    - claude-opus-4-7
    - claude-opus-4-6
    - claude-sonnet-4-6
    - claude-opus-4-5-20251101
  supportedPlatforms:
    Claude API: beta
    Claude Platform on AWS: beta
---

The [Claude Console](https://platform.claude.com/workspaces/default/agents/create/) provides a visual interface for creating and configuring agents, so you can refine an agent's configuration interactively before you write any code.

## How to build an agent

The [visual interface](https://platform.claude.com/workspaces/default/agents/create/) in the Claude Console walks you through each field of an agent definition:

* **Model and system prompt:** Pick a model and write the system prompt in a full-width editor.
* **MCP servers:** Add remote MCP servers by URL and authenticate with them so your agent can act on your behalf.
* **Tools:** Extend your agent’s capabilities with the pre-built agent toolset and MCP tools.
* **Skills:** Attach skills provided by Anthropic or custom skills from your organization’s library.

As you configure, Console shows the equivalent API request so you can copy it into your code once you’re satisfied.
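
The following sketch shows roughly how the four fields above might map onto a request body. Every key and `type` value, the agent name, the MCP server name and URL, the skill ID, and the `undeclared_mcp_servers` helper are assumptions for illustration. Treat the request that Console generates as the source of truth.

```python
import json

# Assumption: all keys and "type" values are illustrative.
# Copy the exact request body from Console for real use.
agent_definition = {
    "name": "support-triage",  # hypothetical agent name
    # Model and system prompt
    "model": "claude-sonnet-5",
    "system": "You triage support tickets and draft a first reply.",
    # MCP servers (hypothetical name and URL)
    "mcp_servers": [
        {"type": "url", "name": "tickets", "url": "https://mcp.example.com/mcp"},
    ],
    # Tools: the pre-built toolset plus the tools from one MCP server
    "tools": [
        {"type": "agent_toolset_20260401"},
        {"type": "mcp_toolset", "mcp_server_name": "tickets"},
    ],
    # Skills (hypothetical skill ID)
    "skills": [{"type": "anthropic", "skill_id": "xlsx"}],
}


def undeclared_mcp_servers(definition: dict) -> list:
    """Hypothetical helper: list MCP servers that tools use but never declare."""
    declared = {server["name"] for server in definition.get("mcp_servers", [])}
    return [
        tool["mcp_server_name"]
        for tool in definition.get("tools", [])
        if "mcp_server_name" in tool and tool["mcp_server_name"] not in declared
    ]


print(json.dumps(agent_definition, indent=2))
print(undeclared_mcp_servers(agent_definition))  # prints []
```

A check like this can catch a renamed MCP server if you edit the copied request by hand.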

## Testing an agent

Console includes an inline session runner. After configuring your agent, you can start a test session directly, send messages, and watch the event stream without leaving the page. This is the fastest way to check that your system prompt and tool selection produce the behavior you expect.
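
To repeat a manual check in an automated test, you could scan a recorded event stream for the tool calls you expect. This minimal sketch assumes the stream uses server-sent events with a JSON payload in each `data:` field. The event type names, the `name` field, the tool name, and both helper functions are hypothetical.

```python
import json
from typing import Iterable, Iterator


def parse_events(lines: Iterable[str]) -> Iterator[dict]:
    """Hypothetical helper: yield one JSON object per server-sent event."""
    data = []
    for raw in lines:
        line = raw.rstrip("\r\n")
        if line.startswith("data:"):
            data.append(line[len("data:"):].lstrip())
        elif line == "" and data:
            # A blank line ends the current event.
            yield json.loads("\n".join(data))
            data = []


def tools_used(events: Iterable[dict]) -> list:
    """Hypothetical helper: return tool names in the order they were called."""
    # Assumption: tool calls arrive as "agent.tool_use" events with a "name".
    return [e["name"] for e in events if e.get("type") == "agent.tool_use"]


# Made-up sample stream, not real API output.
sample_stream = [
    'data: {"type": "agent.tool_use", "name": "search_tickets"}',
    "",
    'data: {"type": "agent.message"}',
    "",
]

print(tools_used(parse_events(sample_stream)))  # prints ['search_tickets']
```

Asserting on which tools were called tends to be more stable across runs than asserting on the exact wording of a reply.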

## From Console to your code base

Once your agent works as expected:

1. Copy the agent ID and [environment ID](https://platform.claude.com/docs/en/managed-agents/environments) from Console.
2. Reference them in your code when [creating sessions](https://platform.claude.com/docs/en/managed-agents/sessions):

<CodeGroup>
  ```bash cURL
  curl -fsSL https://api.anthropic.com/v1/sessions \
    -H "x-api-key: $ANTHROPIC_API_KEY" \
    -H "anthropic-version: 2026-10-21" \
    -H "anthropic-beta: managed-agents-2026-04-01" \
    -H "content-type: application/json" \
    -d '{
      "agent": "agent_01J8XkN5uT3vHpLqRfWdY2",
      "environment_id": "env_01K2mPsT7hNwR4jXuLvCqD8",
      "title": "My first session"
    }'
  ```

  ```bash CLI
  ant beta:sessions create \
    --agent agent_01J8XkN5uT3vHpLqRfWdY2 \
    --environment-id env_01K2mPsT7hNwR4jXuLvCqD8 \
    --title "My first session"
  ```

  ```python Python
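  from anthropic import Anthropic

  client = Anthropic()  # reads ANTHROPIC_API_KEY from the environment

  session = client.beta.sessions.create(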
      agent="agent_01J8XkN5uT3vHpLqRfWdY2",
      environment_id="env_01K2mPsT7hNwR4jXuLvCqD8",
      title="My first session",
  )
  ```

  ```typescript TypeScript
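  import Anthropic from "@anthropic-ai/sdk";

  const client = new Anthropic(); // reads ANTHROPIC_API_KEY from the environment

  const session = await client.beta.sessions.create({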
    agent: "agent_01J8XkN5uT3vHpLqRfWdY2",
    environment_id: "env_01K2mPsT7hNwR4jXuLvCqD8",
    title: "My first session"
  });
  ```

  ```csharp C#
  using Anthropic;

  AnthropicClient client = new(); // reads ANTHROPIC_API_KEY from the environment

  var session = await client.Beta.Sessions.Create(new()
  {
      Agent = "agent_01J8XkN5uT3vHpLqRfWdY2",
      EnvironmentID = "env_01K2mPsT7hNwR4jXuLvCqD8",
      Title = "My first session",
  });
  ```

  ```go Go
  session, err := client.Beta.Sessions.New(ctx, anthropic.BetaSessionNewParams{
  	Agent: anthropic.BetaSessionNewParamsAgentUnion{
  		OfString: anthropic.String("agent_01J8XkN5uT3vHpLqRfWdY2"),
  	},
  	EnvironmentID: "env_01K2mPsT7hNwR4jXuLvCqD8",
  	Title:         anthropic.String("My first session"),
  })
  if err != nil {
  	panic(err)
  }
  ```

  ```java Java
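  import com.anthropic.client.okhttp.AnthropicOkHttpClient;
  import com.anthropic.models.beta.sessions.SessionCreateParams; // assumed package path

  void main() { // compact source file (Java 25 or later)
      var client = AnthropicOkHttpClient.fromEnv(); // reads ANTHROPIC_API_KEY
      var session = client.beta().sessions().create(
          SessionCreateParams.builder()
              .agent("agent_01J8XkN5uT3vHpLqRfWdY2")
              .environmentId("env_01K2mPsT7hNwR4jXuLvCqD8")
              .title("My first session")
              .build()
      );
  }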
  ```

  ```php PHP
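  <?php
  require 'vendor/autoload.php'; // Composer autoloader

  $client = new Anthropic\Client(apiKey: getenv('ANTHROPIC_API_KEY'));

  $session = $client->beta->sessions->create(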
      agent: 'agent_01J8XkN5uT3vHpLqRfWdY2',
      environmentID: 'env_01K2mPsT7hNwR4jXuLvCqD8',
      title: 'My first session',
  );
  ```

  ```ruby Ruby
  require "anthropic"

  client = Anthropic::Client.new # reads ANTHROPIC_API_KEY from the environment

  session = client.beta.sessions.create(
    agent: "agent_01J8XkN5uT3vHpLqRfWdY2",
    environment_id: "env_01K2mPsT7hNwR4jXuLvCqD8",
    title: "My first session"
  )
  ```

  ```rust Rust
  // Assumes an initialized `client` and an async function that returns a Result.
  let params = SessionCreateParams::builder()
      .agent("agent_01J8XkN5uT3vHpLqRfWdY2")
      .environment_id("env_01K2mPsT7hNwR4jXuLvCqD8")
      .title("My first session")
      .build();
  let session = client.beta().sessions().create(params).await?;
  ```
</CodeGroup>
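
Hard-coded IDs tie your code to one agent and one environment. The following sketch reads them from environment variables instead and builds the same request as the cURL example with only the standard library. The variable names `AGENT_ID` and `ENVIRONMENT_ID` and both helper functions are hypothetical; the URL, headers, and body fields come from the cURL example.

```python
import json
import os
import urllib.request
from typing import Mapping


def build_session_request(env: Mapping[str, str], title: str) -> urllib.request.Request:
    """Hypothetical helper: build (but do not send) a create-session request."""
    body = {
        "agent": env["AGENT_ID"],  # hypothetical variable name
        "environment_id": env["ENVIRONMENT_ID"],  # hypothetical variable name
        "title": title,
    }
    return urllib.request.Request(
        "https://api.anthropic.com/v1/sessions",
        data=json.dumps(body).encode("utf-8"),
        headers={
            "x-api-key": env["ANTHROPIC_API_KEY"],
            "anthropic-version": "2026-10-21",
            "anthropic-beta": "managed-agents-2026-04-01",
            "content-type": "application/json",
        },
        method="POST",
    )


def create_session(title: str) -> dict:
    """Hypothetical helper: send the request and decode the JSON response."""
    request = build_session_request(os.environ, title)
    with urllib.request.urlopen(request) as response:
        return json.load(response)
```

With the three variables set, call `create_session("My first session")`. Switching to a different agent or environment then becomes a configuration change rather than a code change.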

## Availability

The Console agent builder is in beta for all models.

### API support

#### Claude API, [Claude Platform on AWS](https://platform.claude.com/docs/en/build-with-claude/claude-platform-on-aws)

| API | Status | Models |
| ----- | ----- | ----- |
| [Managed Agents](https://platform.claude.com/docs/en/managed-agents/overview) | Beta | [All models](https://platform.claude.com/docs/en/models/overview) |

### Required beta headers

[Beta headers overview](https://platform.claude.com/docs/en/api/beta-headers)

Beta headers give you access to experimental features and new model capabilities before they become part of the standard API. Managed Agents requests require this value in the `anthropic-beta` header:

* `managed-agents-2026-04-01`
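
If you build HTTP requests yourself and already send another beta value, add this one without overwriting it. The following minimal sketch assumes lowercase header keys and a comma-separated `anthropic-beta` list. The `with_beta` helper and the value `example-beta-2026-01-01` are hypothetical.

```python
def with_beta(headers: dict, *betas: str) -> dict:
    """Hypothetical helper: return a copy of headers with extra beta values."""
    current = headers.get("anthropic-beta", "")
    existing = [value.strip() for value in current.split(",") if value.strip()]
    # dict.fromkeys drops duplicates and keeps the original order.
    merged = dict.fromkeys(existing + list(betas))
    return {**headers, "anthropic-beta": ",".join(merged)}


base_headers = {"anthropic-beta": "example-beta-2026-01-01"}  # hypothetical value
headers = with_beta(base_headers, "managed-agents-2026-04-01")
print(headers["anthropic-beta"])
# prints example-beta-2026-01-01,managed-agents-2026-04-01
```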

### Data handling

[Data handling overview](https://platform.claude.com/docs/en/manage-claude/api-and-data-retention#feature-eligibility)

| Item | Zero data retention | HIPAA |
| ----- | ----- | ----- |
| Status | Not eligible | Not eligible |
| Details | Not eligible for ZDR, except for self-hosted Managed Agents under Legacy ZDR. Sessions are stateful resources; transcripts persist until you delete them. [Learn more](https://platform.claude.com/docs/en/managed-agents/self-hosted-data-and-access#how-long-data-is-kept) | Not eligible for HIPAA. Applies to all Managed Agents sub-features. |

Applicable endpoints:

* `/v1/agents`
* `/v1/sessions`
* `/v1/environments`
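
Because transcripts persist until you delete them, you may want to clean up sessions you no longer need. This sketch assumes a session is deleted with `DELETE /v1/sessions/{session_id}`; confirm the method and path in the [sessions documentation](https://platform.claude.com/docs/en/managed-agents/sessions). The helper function and the session ID are hypothetical.

```python
import urllib.parse
import urllib.request


def build_delete_request(session_id: str, api_key: str) -> urllib.request.Request:
    """Hypothetical helper: build (but do not send) a delete-session request."""
    # Assumption: sessions are deleted with DELETE /v1/sessions/{session_id}.
    path = "/v1/sessions/" + urllib.parse.quote(session_id, safe="")
    return urllib.request.Request(
        "https://api.anthropic.com" + path,
        headers={
            "x-api-key": api_key,
            "anthropic-version": "2026-10-21",
            "anthropic-beta": "managed-agents-2026-04-01",
        },
        method="DELETE",
    )


request = build_delete_request("session_example", "your-api-key")  # placeholders
print(request.get_method(), request.full_url)
# prints DELETE https://api.anthropic.com/v1/sessions/session_example
```

Pass the request to `urllib.request.urlopen` to send it.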