---
title: Migration
url: https://platform.claude.com/docs/en/managed-agents/migration
description: Move an existing agent built on the Messages API or the Claude Agent SDK to Claude Managed Agents.
featureMetadata:
  topic:
    title: Managed Agents
    url: https://platform.claude.com/docs/en/managed-agents/overview
  status: beta
  betaHeader: managed-agents-2026-04-01
  zdr:
    eligibility: not-eligible
    note: Not eligible for ZDR, except for self-hosted Managed Agents under Legacy ZDR. Sessions are stateful resources; transcripts persist until you delete them.
  supportedModels:
    - claude-fable-5-2
    - claude-mythos-5-2
    - claude-fable-5-1
    - claude-mythos-5-1
    - claude-fable-5
    - claude-mythos-5
    - claude-mythos-preview
    - claude-opus-5-6
    - claude-opus-5-5
    - claude-opus-5
    - claude-sonnet-5-6
    - claude-sonnet-5-5
    - claude-sonnet-5
    - claude-haiku-5-5
    - claude-haiku-4-5-20251001
    - claude-opus-4-8
    - claude-opus-4-7
    - claude-opus-4-6
    - claude-sonnet-4-6
    - claude-opus-4-5-20251101
  supportedPlatforms:
    Claude API: beta
    Amazon Bedrock: beta
    Claude Platform on AWS: beta
    Claude Models on Google Cloud (Anthropic managed): beta
---

Claude Managed Agents replaces your hand-written agent loop with managed infrastructure. This page covers what changes when you migrate from a custom loop built on the [Messages API](https://platform.claude.com/docs/en/build-with-claude/working-with-messages) or from the [Claude Agent SDK](https://code.claude.com/docs/en/agent-sdk/overview). It also covers [moving an agent to a new model](https://platform.claude.com/docs/en/managed-agents/migration#migrating-between-model-versions).

On Amazon Bedrock, parts of this page don’t apply as written, so read [Claude Managed Agents for Amazon Bedrock](https://platform.claude.com/docs/en/managed-agents/amazon-bedrock#what-differs-from-the-other-guides) first.

## From a Messages API agent loop

If you built an agent by calling `client.messages.create()` (csharp: `client.Messages.Create()`; go: `client.Messages.New()`; java, rust: `client.messages().create()`; php: `$client->messages->create()`; cli: `ant messages create`; curl: `POST /v1/messages`) in a loop, running tool calls yourself, and appending results to the conversation history, Claude Managed Agents replaces most of that loop code.

### What you stop managing

| Before | After |
| ----- | ----- |
| You maintain the conversation history array and pass it back on every turn. | The session stores history server-side. You send events and receive events. |
| You iterate `tool_use` content blocks, run each tool, and loop back with `tool_result` messages. | Built-in tools run inside the sandbox automatically. You only handle custom tools through `agent.custom_tool_use` events. |
| You provision your own sandbox for running agent-generated code. | The session sandbox handles code execution, file operations, and bash. |
| You decide when the loop is done. | The session emits `session.status_idle` when the agent stops working. A `stop_reason` of `end_turn` means the agent has finished its turn. |
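
The client-side work that remains can be sketched as one function for each incoming event. This is a minimal sketch that treats events as plain dictionaries instead of SDK objects. The `get_time_zone` tool, the `HANDLERS` registry, and `handle_event` are hypothetical, and the sketch assumes `agent.custom_tool_use` events carry the tool’s name in a `name` field.

```python
from collections.abc import Callable


def get_time_zone(city: str) -> str:
    """Hypothetical custom tool that runs in your client."""
    return {"Tokyo": "UTC+9"}.get(city, "unknown")


# Hypothetical registry that maps each custom tool name to its implementation.
HANDLERS: dict[str, Callable[..., str]] = {"get_time_zone": get_time_zone}


def handle_event(event: dict) -> tuple[bool, list[dict]]:
    """Return (done, events_to_send) for one session event."""
    if event["type"] == "agent.custom_tool_use":
        # Assumption: the event exposes the tool name as `name`.
        result = HANDLERS[event["name"]](**event["input"])
        reply = {
            "type": "user.custom_tool_result",
            "custom_tool_use_id": event["id"],
            "content": [{"type": "text", "text": result}],
        }
        return False, [reply]
    if event["type"] == "session.status_idle":
        # Only an `end_turn` stop reason counts as finished.
        stop_reason = event.get("stop_reason") or {}
        return stop_reason.get("type") == "end_turn", []
    # History and built-in tool calls need no response from the client.
    return False, []
```

The function keeps no conversation history, because the session stores it server-side.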

### Code comparison

**Before** (Messages API loop, simplified):

<CodeGroup exclude="shell:cURL, shell:CLI">
  <CodeGroupItem language="cURL">
    This loop needs more logic than a single shell command. Use the [Anthropic SDK](https://platform.claude.com/docs/en/cli-sdks-libraries/overview) to run it.
  </CodeGroupItem>

  <CodeGroupItem language="CLI">
    This loop needs more logic than a single shell command. Use the [Anthropic SDK](https://platform.claude.com/docs/en/cli-sdks-libraries/overview) to run it.
  </CodeGroupItem>

  ```python Python
  messages = [{"role": "user", "content": task}]
  while True:
      response = client.messages.create(
          model="claude-opus-5-6",
          max_tokens=1024,
          messages=messages,
          tools=tools,
      )
      messages.append({"role": "assistant", "content": response.content})
      if response.stop_reason == "end_turn":
          break
      for block in response.content:
          if block.type == "tool_use":
              result = execute_tool(block.name, block.input)
              messages.append(
                  {
                      "role": "user",
                      "content": [
                          {
                              "type": "tool_result",
                              "tool_use_id": block.id,
                              "content": result,
                          }
                      ],
                  }
              )
  ```

  ```typescript TypeScript
  const messages: Anthropic.MessageParam[] = [{ role: "user", content: task }];
  while (true) {
    const response = await client.messages.create({
      model: "claude-opus-5-6",
      max_tokens: 1024,
      messages,
      tools
    });
    messages.push({ role: "assistant", content: response.content });
    if (response.stop_reason === "end_turn") {
      break;
    }
    for (const block of response.content) {
      if (block.type === "tool_use") {
        const result = executeTool(block.name, block.input);
        messages.push({
          role: "user",
          content: [
            {
              type: "tool_result",
              tool_use_id: block.id,
              content: result
            }
          ]
        });
      }
    }
  }
  ```

  ```csharp C#
  List<MessageParam> messages = [new UserMessageParam { Content = task }];
  while (true)
  {
      var response = await client.Messages.Create(new()
      {
          Model = Model.ClaudeOpus5_6,
          MaxTokens = 1024,
          Messages = messages,
          Tools = tools,
      });
      messages.Add(new AssistantMessageParam
      {
          Content = new([.. response.Content.Select(block => new ContentBlockParam(block.Json))]),
      });
      if (response.StopReason == StopReason.EndTurn)
      {
          break;
      }
      foreach (var block in response.Content)
      {
          if (block.Value is ToolUseBlock toolUse)
          {
              var result = ExecuteTool(toolUse.Name, toolUse.Input);
              messages.Add(new UserMessageParam
              {
                  Content = new([new ToolResultBlockParam { ToolUseID = toolUse.ID, Content = result }]),
              });
          }
      }
  }
  ```

  ```go Go
  messages := []anthropic.MessageParam{
  	anthropic.NewUserMessage(anthropic.NewTextBlock(task)),
  }
  for {
  	response, err := client.Messages.New(ctx, anthropic.MessageNewParams{
  		Model:     anthropic.ModelClaudeOpus5_6,
  		MaxTokens: 1024,
  		Messages:  messages,
  		Tools:     tools,
  	})
  	if err != nil {
  		log.Fatal(err)
  	}
  	messages = append(messages, response.ToParam())
  	if response.StopReason == anthropic.StopReasonEndTurn {
  		break
  	}
  	for _, block := range response.Content {
  		if toolUse, ok := block.AsAny().(anthropic.ToolUseBlock); ok {
  			result := executeTool(toolUse.Name, toolUse.Input)
  			messages = append(messages, anthropic.NewUserMessage(
  				anthropic.NewToolResultBlock(toolUse.ID, result, false),
  			))
  		}
  	}
  }
  ```

  ```java Java
  var messages = new ArrayList<MessageParam>();
  messages.add(MessageParam.ofUser(task));
  while (true) {
      var response = client.messages().create(MessageCreateParams.builder()
          .model(Model.CLAUDE_OPUS_5_6)
          .maxTokens(1024)
          .messages(messages)
          .tools(tools)
          .build());
      messages.add(response.toParam());
      if (StopReason.END_TURN.equals(response.stopReason().orElse(null))) {
          break;
      }
      for (var block : response.content()) {
          block.toolUse().ifPresent(toolUse -> {
              var result = executeTool(toolUse.name(), toolUse._input());
              messages.add(MessageParam.ofUserOfContentBlockParams(List.of(
                  ContentBlockParam.ofToolResult(ToolResultBlockParam.builder()
                      .toolUseId(toolUse.id())
                      .content(result)
                      .build()))));
          });
      }
  }
  ```

  ```php PHP
  $messages = [['role' => 'user', 'content' => $task]];
  while (true) {
      $response = $client->messages->create(
          model: 'claude-opus-5-6',
          maxTokens: 1024,
          messages: $messages,
          tools: $tools,
      );
      $messages[] = ['role' => 'assistant', 'content' => $response->content];
      if ($response->stopReason === 'end_turn') {
          break;
      }
      foreach ($response->content as $block) {
          if ($block->type === 'tool_use') {
              $result = executeTool($block->name, $block->input);
              $messages[] = [
                  'role' => 'user',
                  'content' => [
                      [
                          'type' => 'tool_result',
                          'tool_use_id' => $block->id,
                          'content' => $result,
                      ],
                  ],
              ];
          }
      }
  }
  ```

  ```ruby Ruby
  messages = [{ role: "user", content: task }]
  loop do
    response = client.messages.create(
      model: "claude-opus-5-6",
      max_tokens: 1024,
      messages: messages,
      tools: tools
    )
    messages << { role: "assistant", content: response.content }
    break if response.stop_reason == :end_turn
    response.content.each do |block|
      next unless block.type == :tool_use
      result = execute_tool(block.name, block.input)
      messages << {
        role: "user",
        content: [
          {
            type: "tool_result",
            tool_use_id: block.id,
            content: result
          }
        ]
      }
    end
  end
  ```

  ```rust Rust
  let mut params = MessageCreateParams::builder()
      .model(Model::ClaudeOpus5_6)
      .max_tokens(1024)
      .messages([MessageParam::user(task)])
      .tools(tools)
      .build();
  loop {
      let response = client.messages().create(&params).await?;
      if response.stop_reason != Some(StopReason::ToolUse) {
          break;
      }
      let results: Vec<_> = response
          .tool_uses()
          .map(|call| call.result(execute_tool(&call.name, &call.input)))
          .collect();
      params = params
          .add_message(response)
          .add_message(MessageParam::user(results));
  }
  ```
</CodeGroup>

**After** (Claude Managed Agents):

<CodeGroup exclude="shell:cURL, shell:CLI">
  <CodeGroupItem language="cURL">
    This workflow needs more logic than a single shell command. Use the [Anthropic SDK](https://platform.claude.com/docs/en/cli-sdks-libraries/overview) to run it.
  </CodeGroupItem>

  <CodeGroupItem language="CLI">
    This workflow needs more logic than a single shell command. Use the [Anthropic SDK](https://platform.claude.com/docs/en/cli-sdks-libraries/overview) to run it.
  </CodeGroupItem>

  ```python Python
  agent = client.beta.agents.create(
      name="Task Runner",
      model="claude-opus-5-6",
      tools=[{"type": "agent_toolset_20260401"}],
  )

  session = client.beta.sessions.create(
      agent={"type": "agent", "id": agent.id, "version": agent.version},
      environment_id=environment.id,
  )

  with client.beta.sessions.events.stream(session.id) as stream:
      client.beta.sessions.events.send(
          session.id,
          events=[{"type": "user.message", "content": [{"type": "text", "text": task}]}],
      )
      for event in stream:
          if event.type == "session.status_idle":
              break
  ```

  ```typescript TypeScript
  const agent = await client.beta.agents.create({
    name: "Task Runner",
    model: "claude-opus-5-6",
    tools: [{ type: "agent_toolset_20260401" }]
  });

  const session = await client.beta.sessions.create({
    agent: { type: "agent", id: agent.id, version: agent.version },
    environment_id: environment.id
  });

  const stream = await client.beta.sessions.events.stream(session.id);

  await client.beta.sessions.events.send(session.id, {
    events: [
      {
        type: "user.message",
        content: [{ type: "text", text: task }]
      }
    ]
  });

  for await (const event of stream) {
    if (event.type === "session.status_idle") {
      break;
    }
  }
  ```

  ```csharp C#
  var agent = await client.Beta.Agents.Create(new()
  {
      Name = "Task Runner",
      Model = BetaManagedAgentsModel.ClaudeOpus5_6,
      Tools = [new BetaManagedAgentsAgentToolset20260401Params()],
  });

  var session = await client.Beta.Sessions.Create(new()
  {
      Agent = new BetaManagedAgentsAgentParams
      {
          ID = agent.ID,
          Version = agent.Version,
      },
      EnvironmentID = environment.ID,
  });

  var stream = client.Beta.Sessions.Events.StreamStreaming(session.ID);

  await client.Beta.Sessions.Events.Send(session.ID, new()
  {
      Events =
      [
          new BetaManagedAgentsUserMessageEventParams
          {
              Content = [new BetaManagedAgentsTextBlock { Text = task }],
          },
      ],
  });

  await foreach (var streamEvent in stream)
  {
      if (streamEvent.Value is BetaManagedAgentsSessionStatusIdleEvent)
      {
          break;
      }
  }
  ```

  ```go Go
  agent, err := client.Beta.Agents.New(ctx, anthropic.BetaAgentNewParams{
  	Name: "Task Runner",
  	Model: anthropic.BetaManagedAgentsModelConfigParams{
  		ID: anthropic.BetaManagedAgentsModelClaudeOpus5_6,
  	},
  	Tools: []anthropic.BetaAgentNewParamsToolUnion{{
  		OfAgentToolset20260401: &anthropic.BetaManagedAgentsAgentToolset20260401Params{},
  	}},
  })
  if err != nil {
  	log.Fatal(err)
  }

  session, err := client.Beta.Sessions.New(ctx, anthropic.BetaSessionNewParams{
  	Agent: anthropic.BetaSessionNewParamsAgentUnion{
  		OfBetaManagedAgentsAgent: &anthropic.BetaManagedAgentsAgentParams{
  			ID:      agent.ID,
  			Version: anthropic.Int(agent.Version),
  		},
  	},
  	EnvironmentID: environment.ID,
  })
  if err != nil {
  	log.Fatal(err)
  }

  stream := client.Beta.Sessions.Events.StreamEvents(ctx, session.ID, anthropic.BetaSessionEventStreamParams{})
  defer stream.Close()

  _, err = client.Beta.Sessions.Events.Send(ctx, session.ID, anthropic.BetaSessionEventSendParams{
  	Events: []anthropic.BetaManagedAgentsEventParamsUnion{{
  		OfUserMessage: &anthropic.BetaManagedAgentsUserMessageEventParams{
  			Content: []anthropic.BetaManagedAgentsUserMessageEventParamsContentUnion{{
  				OfText: &anthropic.BetaManagedAgentsTextBlockParam{
  					Text: task,
  				},
  			}},
  		},
  	}},
  })
  if err != nil {
  	log.Fatal(err)
  }

  for stream.Next() {
  	event := stream.Current()
  	if event.Type == "session.status_idle" {
  		break
  	}
  }
  if err := stream.Err(); err != nil {
  	log.Fatal(err)
  }
  ```

  ```java Java
  var agent = client.beta().agents().create(
      AgentCreateParams.builder()
          .name("Task Runner")
          .model(BetaManagedAgentsModel.CLAUDE_OPUS_5_6)
          .addTool(BetaManagedAgentsAgentToolset20260401Params.builder().build())
          .build()
  );

  var session = client.beta().sessions().create(
      SessionCreateParams.builder()
          .agent(
              BetaManagedAgentsAgentParams.builder()
                  .id(agent.id())
                  .version(agent.version())
                  .build()
          )
          .environmentId(environment.id())
          .build()
  );

  try (var stream = client.beta().sessions().events().streamStreaming(session.id())) {
      client.beta().sessions().events().send(
          session.id(),
          EventSendParams.builder()
              .addEvent(
                  BetaManagedAgentsUserMessageEventParams.builder()
                      .addTextContent(task)
                      .build()
              )
              .build()
      );
      stream.stream()
          .takeWhile(event -> !event.isSessionStatusIdle())
          .forEach(_ -> {});
  }
  ```

  ```php PHP
  $agent = $client->beta->agents->create(
      name: 'Task Runner',
      model: 'claude-opus-5-6',
      tools: [
          BetaManagedAgentsAgentToolset20260401Params::with(),
      ],
  );

  $session = $client->beta->sessions->create(
      agent: BetaManagedAgentsAgentParams::with(
          id: $agent->id,
          version: $agent->version,
      ),
      environmentID: $environment->id,
  );

  $stream = $client->beta->sessions->events->streamStream($session->id);

  $client->beta->sessions->events->send(
      $session->id,
      events: [
          [
              'type' => 'user.message',
              'content' => [['type' => 'text', 'text' => $task]],
          ],
      ],
  );

  foreach ($stream as $event) {
      if ($event->type === 'session.status_idle') {
          break;
      }
  }
  ```

  ```ruby Ruby
  agent = client.beta.agents.create(
    name: "Task Runner",
    model: "claude-opus-5-6",
    tools: [{type: "agent_toolset_20260401"}]
  )

  session = client.beta.sessions.create(
    agent: {type: "agent", id: agent.id, version: agent.version},
    environment_id: environment.id
  )

  stream = client.beta.sessions.events.stream_events(session.id)
  client.beta.sessions.events.send_(
    session.id,
    events: [{type: "user.message", content: [{type: "text", text: task}]}]
  )
  stream.each do
    break if it.type == :"session.status_idle"
  end
  ```

  ```rust Rust
  let params = AgentCreateParams::builder()
      .name("Task Runner")
      .model(BetaManagedAgentsModel::ClaudeOpus5_6)
      .add_tool(BetaManagedAgentsAgentToolParams::agent_toolset_20260401())
      .build();
  let agent = client.beta().agents().create(params).await?;

  let params = SessionCreateParams::builder()
      .agent(BetaManagedAgentsAgentParams::new(&agent.id).version(agent.version))
      .environment_id(&environment.id)
      .build();
  let session = client.beta().sessions().create(params).await?;

  let events = client.beta().sessions().events();
  let mut stream = events.stream(&session.id).await?;
  let params = EventSendParams::builder()
      .session_id(&session.id)
      .events([BetaManagedAgentsEventParams::user_message(task)])
      .build();
  events.send(params).await?;
  while let Some(event) = stream.try_next().await? {
      if let Event::SessionStatusIdle(_) = event {
          break;
      }
  }
  ```
</CodeGroup>
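
These samples wait for the session to go idle but discard the agent’s output. To keep the reply, you can gather the text blocks from `agent.message` events as they arrive. This minimal sketch uses plain dictionaries in place of SDK event objects; `collect_reply` and the sample events are hypothetical.

```python
from collections.abc import Iterable


def collect_reply(events: Iterable[dict]) -> str:
    """Join the text of each `agent.message` event until the session goes idle."""
    parts: list[str] = []
    for event in events:
        if event["type"] == "agent.message":
            # Skip any non-text content blocks.
            parts.append(
                "".join(
                    block["text"]
                    for block in event["content"]
                    if block["type"] == "text"
                )
            )
        elif event["type"] == "session.status_idle":
            break
    return "\n".join(parts)


# Hypothetical events that stand in for a live stream.
sample_events = [
    {"type": "agent.message", "content": [{"type": "text", "text": "Working."}]},
    {"type": "agent.message", "content": [{"type": "text", "text": "Done."}]},
    {"type": "session.status_idle", "stop_reason": {"type": "end_turn"}},
]
print(collect_reply(sample_events))
```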

### What you control

* **System prompt and model:** Same fields, set on the agent definition instead of on every request.
* **Custom tools:** Declared with JSON Schema. Your client runs them when `agent.custom_tool_use` events arrive, not inside a request loop. See [Session event stream](https://platform.claude.com/docs/en/managed-agents/events-and-streaming).
* **Web search and web fetch settings:** Same `allowed_domains` (java, php: `allowedDomains`; csharp, go: `AllowedDomains`), `blocked_domains` (java, php: `blockedDomains`; csharp, go: `BlockedDomains`), `max_content_tokens` (java, php: `maxContentTokens`; csharp, go: `MaxContentTokens`), and `user_location` (java, php: `userLocation`; csharp, go: `UserLocation`) fields, set once on the `web_search` and `web_fetch` entries of the agent toolset’s `configs` (csharp, go: `Configs`) array instead of on every request. The `max_uses` (java, php: `maxUses`; csharp, go: `MaxUses`), `citations` (csharp, go: `Citations`), and `cache_control` (java, php: `cacheControl`; csharp, go: `CacheControl`) fields are not available. See [Differences from the Messages API tools](https://platform.claude.com/docs/en/managed-agents/tools-web-restrictions#differences-from-the-messages-api-tools).
* **Context:** You can inject context through the system prompt, [file resources](https://platform.claude.com/docs/en/managed-agents/files), or [skills](https://platform.claude.com/docs/en/managed-agents/skills).
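
The tool-related changes in this list can be sketched as a one-time conversion from a Messages API `tools` array to an agent `tools` array. `to_agent_tools` is a hypothetical helper, and the sketch assumes each `configs` entry identifies its tool with a `name` field and holds the web settings directly. Check the tools reference for the exact shape.

```python
WEB_TOOLS = {"web_search", "web_fetch"}
# Settings that carry over. `max_uses`, `citations`, and `cache_control` do not.
CARRIED_OVER = (
    "allowed_domains",
    "blocked_domains",
    "max_content_tokens",
    "user_location",
)


def to_agent_tools(messages_tools: list[dict]) -> list[dict]:
    """Hypothetical helper: convert Messages API tools to agent tools."""
    configs: list[dict] = []
    custom: list[dict] = []
    for tool in messages_tools:
        if tool["name"] in WEB_TOOLS:
            settings = {key: tool[key] for key in CARRIED_OVER if key in tool}
            # Assumption: `configs` entries are keyed by `name`.
            configs.append({"name": tool["name"], **settings})
        elif "input_schema" in tool:
            custom.append(
                {
                    "type": "custom",
                    "name": tool["name"],
                    "description": tool.get("description", ""),
                    "input_schema": tool["input_schema"],
                }
            )
        else:
            raise ValueError(f"No mapping for tool: {tool['name']}")
    toolset: dict = {"type": "agent_toolset_20260401"}
    if configs:
        toolset["configs"] = configs
    return [toolset, *custom]
```

Copying only the supported settings drops the unavailable fields, and raising an error on unrecognized tools keeps them from being lost silently.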

## From the Claude Agent SDK

If you built with the [Claude Agent SDK](https://code.claude.com/docs/en/agent-sdk/overview), you’re already working with agents, tools, and sessions as concepts. The difference is where they run: the SDK runs in a process you operate, whereas Managed Agents runs in Anthropic’s infrastructure. Most of the migration is mapping SDK configuration objects to their API-side equivalents.
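
As a minimal sketch of that mapping, the following function builds agent-creation parameters from an SDK system prompt and the contents of your `CLAUDE.md` files. `build_agent_params` and the sample values are hypothetical, and joining the files in order with blank lines is an assumption, not a required format.

```python
def build_agent_params(
    name: str, model: str, system_prompt: str, claude_md_texts: list[str]
) -> dict:
    """Hypothetical helper: flatten SDK settings into agent parameters."""
    # Assumption: append CLAUDE.md contents after the system prompt, in order.
    sections = [system_prompt, *claude_md_texts]
    system = "\n\n".join(text.strip() for text in sections if text.strip())
    return {
        "name": name,
        "model": model,
        "system": system,
        # Built-in tools now run in the session sandbox.
        "tools": [{"type": "agent_toolset_20260401"}],
    }


params = build_agent_params(
    name="repo-helper",  # Hypothetical agent name.
    model="claude-opus-5-6",
    system_prompt="You are a concise coding assistant.",
    claude_md_texts=["Run tests before committing.\n", ""],
)
```

You can pass the result to `client.beta.agents.create(**params)` once instead of rebuilding options for each run.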

### What changes

| Agent SDK | Managed Agents |
| ----- | ----- |
| `ClaudeAgentOptions(...)` (typescript: `options`) constructed for each run | Call `client.beta.agents.create(...)` (csharp: `client.Beta.Agents.Create(...)`; go: `client.Beta.Agents.New(...)`; java, rust: `client.beta().agents().create(...)`; php: `$client->beta->agents->create(...)`; cli: `ant beta:agents create`; curl: `POST /v1/agents`) once. The server persists and versions the agent. See [Define your agent](https://platform.claude.com/docs/en/managed-agents/agent-setup). |
| `async with ClaudeSDKClient(...)` or `query(...)` | Call `client.beta.sessions.create(...)` (csharp: `client.Beta.Sessions.Create(...)`; go: `client.Beta.Sessions.New(...)`; java, rust: `client.beta().sessions().create(...)`; php: `$client->beta->sessions->create(...)`; cli: `ant beta:sessions create`; curl: `POST /v1/sessions`), then send and receive [events](https://platform.claude.com/docs/en/managed-agents/events-and-streaming). |
| Functions defined with `@tool` (typescript: `tool()`), dispatched automatically by the SDK | Declare each tool as `{"type": "custom", ...}` on the agent; your client handles `agent.custom_tool_use` events and replies with `user.custom_tool_result`. See [Tools](https://platform.claude.com/docs/en/managed-agents/tools). |
| Built-in tools run in your process against your filesystem | `{"type": "agent_toolset_20260401"}` runs the same tools inside the session sandbox against `/workspace`. |
| `cwd`, `add_dirs` (typescript: `additionalDirectories`) point at local paths | Upload or mount [files](https://platform.claude.com/docs/en/managed-agents/files) as session resources. |
| `system_prompt` (typescript: `systemPrompt`) and the `CLAUDE.md` hierarchy | A single `system` (csharp, go: `System`; ruby: `system_`) string on the agent. Each update that changes the agent produces a new server-side version; pin sessions to a specific version to promote or roll back without a deploy. See [Define your agent](https://platform.claude.com/docs/en/managed-agents/agent-setup). |
| `mcp_servers` (typescript: `mcpServers`) configured and authenticated in one place | Declare servers on the agent; provide credentials through a [vault](https://platform.claude.com/docs/en/managed-agents/vaults) on the session. |
| `permission_mode` (typescript: `permissionMode`), `can_use_tool` (typescript: `canUseTool`) | Per-tool [`permission_policy` (java, php: `permissionPolicy`; csharp, go: `PermissionPolicy`)](https://platform.claude.com/docs/en/managed-agents/permission-policies) (`always_allow`, `always_ask`, or `auto`). Send `user.tool_confirmation` events for calls that pause for your approval. |
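
A `can_use_tool` check can move into your client as a rule that answers paused tool calls. This minimal sketch pairs an `always_ask` policy with a function that builds the confirmation event. The `configs` entry shape, the `bash` tool name and its `command` input, and the `tool_use_id` and `result` fields are assumptions; `APPROVED_COMMANDS` and `build_confirmation` are hypothetical. Confirm the field names against the permission policies page.

```python
# Assumption: shape of a per-tool permission policy on the agent toolset.
toolset = {
    "type": "agent_toolset_20260401",
    "configs": [{"name": "bash", "permission_policy": {"type": "always_ask"}}],
}

# Hypothetical rule ported from a `can_use_tool` callback.
APPROVED_COMMANDS = {"pytest", "git status"}


def build_confirmation(tool_call: dict) -> dict:
    """Build a `user.tool_confirmation` event for a paused tool call."""
    # Allow only exact matches, so chained shell commands are denied.
    allowed = (
        tool_call["name"] == "bash"
        and tool_call["input"].get("command") in APPROVED_COMMANDS
    )
    return {
        "type": "user.tool_confirmation",
        "tool_use_id": tool_call["id"],  # Assumed field name.
        "result": "allow" if allowed else "deny",  # Assumed field and values.
    }
```

Denying by default means that any call the rule doesn’t recognize stays blocked.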

### Code comparison

**Before** (Agent SDK):

<CodeGroup exclude="shell, csharp, go, java, php, ruby">
  ```python Python
  import asyncio

  from claude_agent_sdk import (
      ClaudeAgentOptions,
      ClaudeSDKClient,
      create_sdk_mcp_server,
      tool,
  )


  @tool("get_weather", "Get the current weather for a city.", {"city": str})
  async def get_weather(args: dict) -> dict:
      return {"content": [{"type": "text", "text": f"{args['city']}: 18°C, clear"}]}


  options = ClaudeAgentOptions(
      model="claude-opus-5-6",
      system_prompt="You are a concise weather assistant.",
      mcp_servers={
          "weather": create_sdk_mcp_server("weather", "1.0", tools=[get_weather])
      },
      # Pre-approve the tool. MCP tools are named mcp__<server>__<tool>.
      allowed_tools=["mcp__weather__get_weather"],
  )


  async def main() -> None:
      async with ClaudeSDKClient(options=options) as agent:
          await agent.query("What's the weather in Tokyo?")
          async for msg in agent.receive_response():
              print(msg)


  asyncio.run(main())
  ```

  ```typescript TypeScript
  import { createSdkMcpServer, query, tool } from "@anthropic-ai/claude-agent-sdk";
  import { z } from "zod";

  const getWeather = tool(
    "get_weather",
    "Get the current weather for a city.",
    { city: z.string() },
    async (args) => ({
      content: [{ type: "text", text: `${args.city}: 18°C, clear` }]
    })
  );

  for await (const message of query({
    prompt: "What's the weather in Tokyo?",
    options: {
      model: "claude-opus-5-6",
      systemPrompt: "You are a concise weather assistant.",
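      mcpServers: {
        weather: createSdkMcpServer({ name: "weather", version: "1.0", tools: [getWeather] })
      },
      // Pre-approve the tool. MCP tools are named mcp__<server>__<tool>.
      allowedTools: ["mcp__weather__get_weather"]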
    }
  })) {
    console.log(message);
  }
  ```
</CodeGroup>

**After** (Managed Agents):

<CodeGroup exclude="shell:cURL, shell:CLI">
  <CodeGroupItem language="cURL">
    This loop needs more logic than a single shell command. Use the [Anthropic SDK](https://platform.claude.com/docs/en/cli-sdks-libraries/overview) to run it.
  </CodeGroupItem>

  <CodeGroupItem language="CLI">
    This loop needs more logic than a single shell command. Use the [Anthropic SDK](https://platform.claude.com/docs/en/cli-sdks-libraries/overview) to run it.
  </CodeGroupItem>

  ```python Python
  from anthropic import Anthropic

  client = Anthropic()

  agent = client.beta.agents.create(
      name="weather-agent",
      model="claude-opus-5-6",
      system="You are a concise weather assistant.",
      tools=[
          {
              "type": "custom",
              "name": "get_weather",
              "description": "Get the current weather for a city.",
              "input_schema": {
                  "type": "object",
                  "properties": {"city": {"type": "string"}},
                  "required": ["city"],
              },
          }
      ],
  )
  environment = client.beta.environments.create(
      name="weather-env",
      config={
          "type": "cloud",
          "networking": {"type": "limited", "allow_package_managers": True},
      },
  )

  session = client.beta.sessions.create(
      agent={"type": "agent", "id": agent.id, "version": agent.version},
      environment_id=environment.id,
  )


  def get_weather(city: str) -> str:
      return f"{city}: 18°C, clear"


  with client.beta.sessions.events.stream(session.id) as stream:
      client.beta.sessions.events.send(
          session.id,
          events=[
              {
                  "type": "user.message",
                  "content": [{"type": "text", "text": "What's the weather in Tokyo?"}],
              }
          ],
      )
      for event in stream:
          match event.type:
              case "agent.message":
                  print(
                      "".join(
                          block.text for block in event.content if block.type == "text"
                      )
                  )
              case "agent.custom_tool_use":
                  result = get_weather(**event.input)
                  client.beta.sessions.events.send(
                      session.id,
                      events=[
                          {
                              "type": "user.custom_tool_result",
                              "custom_tool_use_id": event.id,
                              "content": [{"type": "text", "text": result}],
                          }
                      ],
                  )
              case "session.status_idle":
                  if event.stop_reason and event.stop_reason.type == "end_turn":
                      break
  ```

  ```typescript TypeScript
  import Anthropic from "@anthropic-ai/sdk";

  const client = new Anthropic();

  const agent = await client.beta.agents.create({
    name: "weather-agent",
    model: "claude-opus-5-6",
    system: "You are a concise weather assistant.",
    tools: [
      {
        type: "custom",
        name: "get_weather",
        description: "Get the current weather for a city.",
        input_schema: {
          type: "object",
          properties: { city: { type: "string" } },
          required: ["city"]
        }
      }
    ]
  });
  const environment = await client.beta.environments.create({
    name: "weather-env",
    config: {
      type: "cloud",
      networking: { type: "limited", allow_package_managers: true }
    }
  });

  const session = await client.beta.sessions.create({
    agent: { type: "agent", id: agent.id, version: agent.version },
    environment_id: environment.id
  });

  function getWeather({ city }: Record<string, unknown>): string {
    return `${city}: 18°C, clear`;
  }

  const stream = await client.beta.sessions.events.stream(session.id);

  await client.beta.sessions.events.send(session.id, {
    events: [
      {
        type: "user.message",
        content: [{ type: "text", text: "What's the weather in Tokyo?" }]
      }
    ]
  });

  loop: for await (const event of stream) {
    switch (event.type) {
      case "agent.message":
        for (const block of event.content) {
          if (block.type === "text") {
            console.log(block.text);
          }
        }
        break;
      case "agent.custom_tool_use": {
        const result = getWeather(event.input);
        await client.beta.sessions.events.send(session.id, {
          events: [
            {
              type: "user.custom_tool_result",
              custom_tool_use_id: event.id,
              content: [{ type: "text", text: result }]
            }
          ]
        });
        break;
      }
      case "session.status_idle":
        if (event.stop_reason?.type === "end_turn") {
          break loop;
        }
        break;
    }
  }
  ```

  ```csharp C#
  using System.Text.Json;

  using Anthropic;
  using Anthropic.Models.Beta.Agents;
  using Anthropic.Models.Beta.Environments;
  using Anthropic.Models.Beta.Sessions;
  using Anthropic.Models.Beta.Sessions.Events;

  AnthropicClient client = new();

  var agent = await client.Beta.Agents.Create(new()
  {
      Name = "weather-agent",
      Model = BetaManagedAgentsModel.ClaudeOpus5_6,
      System = "You are a concise weather assistant.",
      Tools =
      [
          new BetaManagedAgentsCustomToolParams
          {
              Name = "get_weather",
              Description = "Get the current weather for a city.",
              InputSchema = new()
              {
                  Properties = new Dictionary<string, JsonElement>
                  {
                      ["city"] = JsonSerializer.SerializeToElement(new { type = "string" }),
                  },
                  Required = ["city"],
              },
          },
      ],
  });
  var environment = await client.Beta.Environments.Create(new()
  {
      Name = "weather-env",
      Config = new BetaCloudConfigParams
      {
          Networking = new BetaLimitedNetworkParams { AllowPackageManagers = true },
      },
  });

  var session = await client.Beta.Sessions.Create(new()
  {
      Agent = new BetaManagedAgentsAgentParams
      {
          ID = agent.ID,
          Version = agent.Version,
      },
      EnvironmentID = environment.ID,
  });

  static string GetWeather(string city) => $"{city}: 18°C, clear";

  using var stream = await client.Beta.Sessions.Events.WithRawResponse.StreamStreaming(session.ID);

  await client.Beta.Sessions.Events.Send(session.ID, new()
  {
      Events =
      [
          new BetaManagedAgentsUserMessageEventParams
          {
              Content = [new BetaManagedAgentsTextBlock { Text = "What's the weather in Tokyo?" }],
          },
      ],
  });

  await foreach (var streamEvent in stream.Enumerate())
  {
      if (streamEvent.Value is BetaManagedAgentsAgentMessageEvent message)
      {
          var text = string.Concat(message.Content.Select(block =>
              block.Value is BetaManagedAgentsTextBlock textBlock ? textBlock.Text : ""));
          Console.WriteLine(text);
      }
      else if (streamEvent.Value is BetaManagedAgentsAgentCustomToolUseEvent toolUse)
      {
          var result = GetWeather(toolUse.Input["city"].GetString()!);
          await client.Beta.Sessions.Events.Send(session.ID, new()
          {
              Events =
              [
                  new BetaManagedAgentsUserCustomToolResultEventParams
                  {
                      CustomToolUseID = toolUse.ID,
                      Content = [new BetaManagedAgentsTextBlock { Text = result }],
                  },
              ],
          });
      }
      else if (streamEvent.Value is BetaManagedAgentsSessionStatusIdleEvent idle
          && idle.StopReason?.Value is BetaManagedAgentsSessionEndTurn)
      {
          break;
      }
  }
  ```

  ```go Go
  client := anthropic.NewClient()
  ctx := context.Background()

  agent, err := client.Beta.Agents.New(ctx, anthropic.BetaAgentNewParams{
  	Name: "weather-agent",
  	Model: anthropic.BetaManagedAgentsModelConfigParams{
  		ID: anthropic.BetaManagedAgentsModelClaudeOpus5_6,
  	},
  	System: anthropic.String("You are a concise weather assistant."),
  	Tools: []anthropic.BetaAgentNewParamsToolUnion{{
  		OfCustom: &anthropic.BetaManagedAgentsCustomToolParams{
  			Name:        "get_weather",
  			Description: "Get the current weather for a city.",
  			InputSchema: anthropic.BetaManagedAgentsCustomToolInputSchemaParam{
  				Properties: map[string]any{
  					"city": map[string]any{"type": "string"},
  				},
  				Required: []string{"city"},
  			},
  		},
  	}},
  })
  if err != nil {
  	panic(err)
  }
  environment, err := client.Beta.Environments.New(ctx, anthropic.BetaEnvironmentNewParams{
  	Name: "weather-env",
  	Config: anthropic.BetaEnvironmentNewParamsConfigUnion{
  		OfCloud: &anthropic.BetaCloudConfigParams{
  			Networking: anthropic.BetaCloudConfigParamsNetworkingUnion{
  				OfLimited: &anthropic.BetaLimitedNetworkParams{
  					AllowPackageManagers: anthropic.Bool(true),
  				},
  			},
  		},
  	},
  })
  if err != nil {
  	panic(err)
  }

  session, err := client.Beta.Sessions.New(ctx, anthropic.BetaSessionNewParams{
  	Agent: anthropic.BetaSessionNewParamsAgentUnion{
  		OfBetaManagedAgentsAgent: &anthropic.BetaManagedAgentsAgentParams{
  			ID:      agent.ID,
  			Version: anthropic.Int(agent.Version),
  		},
  	},
  	EnvironmentID: environment.ID,
  })
  if err != nil {
  	panic(err)
  }

  getWeather := func(city string) string {
  	return fmt.Sprintf("%s: 18°C, clear", city)
  }

  stream := client.Beta.Sessions.Events.StreamEvents(ctx, session.ID, anthropic.BetaSessionEventStreamParams{})
  defer stream.Close()

  _, err = client.Beta.Sessions.Events.Send(ctx, session.ID, anthropic.BetaSessionEventSendParams{
  	Events: []anthropic.BetaManagedAgentsEventParamsUnion{{
  		OfUserMessage: &anthropic.BetaManagedAgentsUserMessageEventParams{
  			Content: []anthropic.BetaManagedAgentsUserMessageEventParamsContentUnion{{
  				OfText: &anthropic.BetaManagedAgentsTextBlockParam{
  					Text: "What's the weather in Tokyo?",
  				},
  			}},
  		},
  	}},
  })
  if err != nil {
  	panic(err)
  }

  loop:
  for stream.Next() {
  	event := stream.Current()
  	switch event.Type {
  	case "agent.message":
  		for _, block := range event.AsAgentMessage().Content {
  			if block.Type == "text" {
  				fmt.Println(block.Text)
  			}
  		}
  	case "agent.custom_tool_use":
  		toolUse := event.AsAgentCustomToolUse()
  		result := getWeather(toolUse.Input["city"].(string))
  		if _, err := client.Beta.Sessions.Events.Send(ctx, session.ID, anthropic.BetaSessionEventSendParams{
  			Events: []anthropic.BetaManagedAgentsEventParamsUnion{{
  				OfUserCustomToolResult: &anthropic.BetaManagedAgentsUserCustomToolResultEventParams{
  					CustomToolUseID: toolUse.ID,
  					Content: []anthropic.BetaManagedAgentsUserCustomToolResultEventParamsContentUnion{{
  						OfText: &anthropic.BetaManagedAgentsTextBlockParam{
  							Text: result,
  						},
  					}},
  				},
  			}},
  		}); err != nil {
  			panic(err)
  		}
  	case "session.status_idle":
  		idle := event.AsSessionStatusIdle()
  		if _, ok := idle.StopReason.AsAny().(anthropic.BetaManagedAgentsSessionEndTurn); ok {
  			break loop
  		}
  	}
  }
  if err := stream.Err(); err != nil {
  	panic(err)
  }
  ```

  ```java Java
  import java.util.Map;
  import java.util.function.Function;

  import com.anthropic.client.okhttp.AnthropicOkHttpClient;
  import com.anthropic.core.JsonValue;
  import com.anthropic.models.beta.agents.AgentCreateParams;
  import com.anthropic.models.beta.agents.BetaManagedAgentsCustomToolInputSchema;
  import com.anthropic.models.beta.agents.BetaManagedAgentsCustomToolParams;
  import com.anthropic.models.beta.agents.BetaManagedAgentsModel;
  import com.anthropic.models.beta.environments.BetaCloudConfigParams;
  import com.anthropic.models.beta.environments.BetaLimitedNetworkParams;
  import com.anthropic.models.beta.environments.EnvironmentCreateParams;
  import com.anthropic.models.beta.sessions.BetaManagedAgentsAgentParams;
  import com.anthropic.models.beta.sessions.SessionCreateParams;
  import com.anthropic.models.beta.sessions.events.BetaManagedAgentsUserCustomToolResultEventParams;
  import com.anthropic.models.beta.sessions.events.BetaManagedAgentsUserMessageEventParams;
  import com.anthropic.models.beta.sessions.events.EventSendParams;

  var client = AnthropicOkHttpClient.fromEnv();

  var agent = client.beta().agents().create(AgentCreateParams.builder()
      .name("weather-agent")
      .model(BetaManagedAgentsModel.CLAUDE_OPUS_5_6)
      .system("You are a concise weather assistant.")
      .addTool(BetaManagedAgentsCustomToolParams.builder()
          .name("get_weather")
          .description("Get the current weather for a city.")
          .inputSchema(BetaManagedAgentsCustomToolInputSchema.builder()
              .properties(BetaManagedAgentsCustomToolInputSchema.Properties.builder()
                  .putAdditionalProperty("city", JsonValue.from(Map.of("type", "string")))
                  .build())
              .addRequired("city")
              .build())
          .build())
      .build());
  var environment = client.beta().environments().create(EnvironmentCreateParams.builder()
      .name("weather-env")
      .config(BetaCloudConfigParams.builder()
          .networking(BetaLimitedNetworkParams.builder()
              .allowPackageManagers(true)
              .build())
          .build())
      .build());

  var session = client.beta().sessions().create(SessionCreateParams.builder()
      .agent(BetaManagedAgentsAgentParams.builder()
          .id(agent.id())
          .version(agent.version())
          .build())
      .environmentId(environment.id())
      .build());

  Function<String, String> getWeather = city -> city + ": 18°C, clear";

  try (var stream = client.beta().sessions().events().streamStreaming(session.id())) {
      client.beta().sessions().events().send(
          session.id(),
          EventSendParams.builder()
              .addEvent(BetaManagedAgentsUserMessageEventParams.builder()
                  .addTextContent("What's the weather in Tokyo?")
                  .build())
              .build());

      loop:
      for (var event : stream) {
          switch (event.type().value()) {
              case AGENT_MESSAGE -> {
                  for (var block : event.asAgentMessage().content()) {
                      block.text().ifPresent(textBlock -> IO.println(textBlock.text()));
                  }
              }
              case AGENT_CUSTOM_TOOL_USE -> {
                  var toolUse = event.asAgentCustomToolUse();
                  var city = toolUse.input()._additionalProperties().get("city").asStringOrThrow();
                  var result = getWeather.apply(city);
                  client.beta().sessions().events().send(
                      session.id(),
                      EventSendParams.builder()
                          .addEvent(BetaManagedAgentsUserCustomToolResultEventParams.builder()
                              .customToolUseId(toolUse.id())
                              .addTextContent(result)
                              .build())
                          .build());
              }
              case SESSION_STATUS_IDLE -> {
                  if (event.asSessionStatusIdle().stopReason().isEndTurn()) {
                      break loop;
                  }
              }
          }
      }
  }
  ```

  ```php PHP
  use Anthropic\Client;
  use Anthropic\Beta\Agents\BetaManagedAgentsCustomToolInputSchema;
  use Anthropic\Beta\Agents\BetaManagedAgentsCustomToolParams;
  use Anthropic\Beta\Sessions\BetaManagedAgentsAgentParams;
  use Anthropic\Beta\Sessions\Events\ManagedAgentsAgentCustomToolUseEvent;
  use Anthropic\Beta\Sessions\Events\ManagedAgentsAgentMessageEvent;
  use Anthropic\Beta\Sessions\Events\ManagedAgentsSessionEndTurn;
  use Anthropic\Beta\Sessions\Events\ManagedAgentsSessionStatusIdleEvent;
  use Anthropic\Beta\Sessions\Events\ManagedAgentsTextBlock;

  $client = new Client();

  $agent = $client->beta->agents->create(
      name: 'weather-agent',
      model: 'claude-opus-5-6',
      system: 'You are a concise weather assistant.',
      tools: [
          BetaManagedAgentsCustomToolParams::with(
              name: 'get_weather',
              description: 'Get the current weather for a city.',
              inputSchema: BetaManagedAgentsCustomToolInputSchema::with(
                  properties: ['city' => ['type' => 'string']],
                  required: ['city'],
              ),
          ),
      ],
  );
  $environment = $client->beta->environments->create(
      name: 'weather-env',
      config: [
          'type' => 'cloud',
          'networking' => ['type' => 'limited', 'allow_package_managers' => true],
      ],
  );

  $session = $client->beta->sessions->create(
      agent: BetaManagedAgentsAgentParams::with(
          id: $agent->id,
          version: $agent->version,
      ),
      environmentID: $environment->id,
  );

  function getWeather(string $city): string
  {
      return "{$city}: 18°C, clear";
  }

  $stream = $client->beta->sessions->events->streamStream($session->id);

  $client->beta->sessions->events->send(
      $session->id,
      events: [
          [
              'type' => 'user.message',
              'content' => [['type' => 'text', 'text' => "What's the weather in Tokyo?"]],
          ],
      ],
  );

  foreach ($stream as $event) {
      switch (true) {
          case $event instanceof ManagedAgentsAgentMessageEvent:
              foreach ($event->content as $block) {
                  if ($block instanceof ManagedAgentsTextBlock) {
                      echo $block->text . "\n";
                  }
              }
              break;
          case $event instanceof ManagedAgentsAgentCustomToolUseEvent:
              $result = getWeather($event->input['city']);
              $client->beta->sessions->events->send(
                  $session->id,
                  events: [
                      [
                          'type' => 'user.custom_tool_result',
                          'custom_tool_use_id' => $event->id,
                          'content' => [['type' => 'text', 'text' => $result]],
                      ],
                  ],
              );
              break;
          case $event instanceof ManagedAgentsSessionStatusIdleEvent:
              if ($event->stopReason instanceof ManagedAgentsSessionEndTurn) {
                  break 2; // Leave the foreach loop
              }
              break;
      }
  }
  $stream->close();
  ```

  ```ruby Ruby
  require "anthropic"

  client = Anthropic::Client.new

  agent = client.beta.agents.create(
    name: "weather-agent",
    model: Anthropic::Beta::BetaManagedAgentsModel::CLAUDE_OPUS_5_6,
    system_: "You are a concise weather assistant.",
    tools: [
      {
        type: "custom",
        name: "get_weather",
        description: "Get the current weather for a city.",
        input_schema: {
          type: "object",
          properties: {city: {type: "string"}},
          required: ["city"]
        }
      }
    ]
  )
  environment = client.beta.environments.create(
    name: "weather-env",
    config: {type: "cloud", networking: {type: "limited", allow_package_managers: true}}
  )

  session = client.beta.sessions.create(
    agent: {type: "agent", id: agent.id, version: agent.version},
    environment_id: environment.id
  )

  def get_weather(city)
    "#{city}: 18°C, clear"
  end

  stream = client.beta.sessions.events.stream_events(session.id)
  client.beta.sessions.events.send_(
    session.id,
    events: [{type: "user.message", content: [{type: "text", text: "What's the weather in Tokyo?"}]}]
  )

  stream.each do |event|
    case event
    when Anthropic::Beta::Sessions::BetaManagedAgentsAgentMessageEvent
      event.content.each do |block|
        puts block.text if block.is_a?(Anthropic::Beta::Sessions::BetaManagedAgentsTextBlock)
      end
    when Anthropic::Beta::Sessions::BetaManagedAgentsAgentCustomToolUseEvent
      result = get_weather(event.input[:city])
      client.beta.sessions.events.send_(
        session.id,
        events: [
          {
            type: "user.custom_tool_result",
            custom_tool_use_id: event.id,
            content: [{type: "text", text: result}]
          }
        ]
      )
    when Anthropic::Beta::Sessions::BetaManagedAgentsSessionStatusIdleEvent
      break if event.stop_reason.is_a?(Anthropic::Beta::Sessions::BetaManagedAgentsSessionEndTurn)
    end
  end
  ```

  ```rust Rust
  // cargo add serde --features derive
  // cargo add serde_json
  // cargo add tokio --features macros,rt-multi-thread
  use anthropic::{
      Client,
      types::beta::{
          agents::{
              AgentCreateParams, BetaManagedAgentsCustomToolInputSchema,
              BetaManagedAgentsCustomToolParams, BetaManagedAgentsModel,
          },
          environments::{BetaCloudConfigParams, BetaLimitedNetworkParams, EnvironmentCreateParams},
          sessions::{
              BetaManagedAgentsAgentParams, SessionCreateParams,
              events::{
                  BetaManagedAgentsAgentMessageContentBlock as Block, BetaManagedAgentsEventParams,
                  BetaManagedAgentsSessionStatusIdleEventStopReason as StopReason,
                  BetaManagedAgentsStreamSessionEvents as Event, EventSendParams,
              },
          },
      },
  };
  use serde_json::json;

  #[derive(serde::Deserialize)]
  struct GetWeather {
      city: String,
  }

  fn get_weather(city: &str) -> String {
      format!("{city}: 18°C, clear")
  }

  #[tokio::main]
  async fn main() -> anthropic::Result<()> {
      let client = Client::from_env()?;

      let schema = BetaManagedAgentsCustomToolInputSchema::try_from(json!({
          "type": "object",
          "properties": { "city": { "type": "string" } },
          "required": ["city"],
      }))?;
      let tool = BetaManagedAgentsCustomToolParams::builder()
          .name("get_weather")
          .description("Get the current weather for a city.")
          .input_schema(schema)
          .build();
      let params = AgentCreateParams::builder()
          .name("weather-agent")
          .model(BetaManagedAgentsModel::ClaudeOpus5_6)
          .system("You are a concise weather assistant.")
          .add_tool(tool)
          .build();
      let agent = client.beta().agents().create(params).await?;

      let networking = BetaLimitedNetworkParams::new().allow_package_managers(true);
      let params = EnvironmentCreateParams::new("weather-env")
          .config(BetaCloudConfigParams::new().networking(networking));
      let environment = client.beta().environments().create(params).await?;

      let params = SessionCreateParams::builder()
          .agent(BetaManagedAgentsAgentParams::new(&agent.id).version(agent.version))
          .environment_id(&environment.id)
          .build();
      let session = client.beta().sessions().create(params).await?;

      let events = client.beta().sessions().events();
      let mut stream = events.stream(&session.id).await?;
      let message = BetaManagedAgentsEventParams::user_message("What's the weather in Tokyo?");
      let params = EventSendParams::builder()
          .session_id(&session.id)
          .events([message])
          .build();
      events.send(params).await?;

      while let Some(event) = stream.try_next().await? {
          match event {
              Event::AgentMessage(event) => {
                  for block in event.content {
                      if let Block::Text(block) = block {
                          print!("{}", block.text);
                      }
                  }
                  println!();
              }
              Event::AgentCustomToolUse(call) => {
                  let GetWeather { city } = serde_json::from_value(call.input)?;
                  let output = get_weather(&city);
                  let result = BetaManagedAgentsEventParams::user_custom_tool_result(call.id, output);
                  let params = EventSendParams::builder()
                      .session_id(&session.id)
                      .events([result])
                      .build();
                  events.send(params).await?;
              }
              Event::SessionStatusIdle(idle) if let StopReason::EndTurn(_) = idle.stop_reason => {
                  break;
              }
              _ => {}
          }
      }
      Ok(())
  }
  ```
</CodeGroup>

You create the agent and environment once and reuse them across sessions. The tool function still runs in your process. The difference is that you read the `agent.custom_tool_use` event and send the result yourself, instead of letting the Agent SDK dispatch the call for you.
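
With more than one custom tool, your client also has to route each call to the right function. The following minimal sketch shows one way to do that, working on events as parsed JSON. The `HANDLERS` registry, the `tool_result` helper, and the sample event ID are hypothetical, and the sketch assumes that the event carries the tool’s name in a `name` field.

```python
from typing import Any, Callable


def get_weather(city: str) -> str:
    return f"{city}: 18°C, clear"


# Hypothetical registry that maps each custom tool's name to a local handler.
HANDLERS: dict[str, Callable[..., str]] = {"get_weather": get_weather}


def tool_result(event: dict[str, Any]) -> dict[str, Any]:
    """Run the handler for an agent.custom_tool_use event and build the reply event."""
    # Assumption: the event carries the tool's name in a `name` field.
    handler = HANDLERS.get(event["name"])
    if handler is None:
        text = f"Unknown tool: {event['name']}"
    else:
        # Pass the tool input's keys as keyword arguments.
        text = handler(**event["input"])
    return {
        "type": "user.custom_tool_result",
        "custom_tool_use_id": event["id"],
        "content": [{"type": "text", "text": text}],
    }


# Hypothetical event, for illustration only.
sample = {
    "type": "agent.custom_tool_use",
    "id": "example-id",
    "name": "get_weather",
    "input": {"city": "Tokyo"},
}
print(tool_result(sample)["content"][0]["text"])  # Tokyo: 18°C, clear
```

The helper builds a reply even for an unknown tool name, so no call goes unanswered. Pass the returned object in the `events` list when you send it to the session.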

### Features that move to your client

Because Anthropic runs the agent loop, a few things that the Agent SDK handled automatically become your client’s responsibility.

| SDK feature | Managed Agents approach |
| ----- | ----- |
| Plan mode | Run a planning-only session first, then a second session that carries out the plan. |
| Output styles, slash commands | Apply them in your client before sending `user.message` or after receiving `agent.message`. |
| `PreToolUse` / `PostToolUse` hooks | Your client already sees every `agent.custom_tool_use` event before responding, so put the logic there. For built-in tools, use `permission_policy: always_ask` to review every call. [`auto`](https://platform.claude.com/docs/en/managed-agents/permission-policies#let-the-server-evaluate-each-call-with-auto) lets the server evaluate each call instead, but a call that the server evaluates as safe runs without reaching your client. |
| `max_turns` (typescript: `maxTurns`) | Count turns client-side. |
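
The hook and turn-limit rows might look like the following sketch in your client. Every name in it is hypothetical, and so are the example policies (require a `city`, cap the output length). It also assumes that one `agent.custom_tool_use` event counts as one turn, which ignores built-in tool calls, so adjust the count to match your own definition.

```python
from dataclasses import dataclass
from typing import Any, Callable, Optional

MAX_OUTPUT_CHARS = 2000  # Hypothetical limit.


def pre_tool_use(tool_input: dict[str, Any]) -> Optional[str]:
    """Hypothetical PreToolUse stand-in: return a reason to block the call, or None."""
    if not tool_input.get("city"):
        return "Blocked: city is required."
    return None


def post_tool_use(output: str) -> str:
    """Hypothetical PostToolUse stand-in: truncate the output before it is sent."""
    return output[:MAX_OUTPUT_CHARS]


def run_with_hooks(handler: Callable[..., str], tool_input: dict[str, Any]) -> str:
    """Return the text to send as the custom tool result."""
    reason = pre_tool_use(tool_input)
    if reason is not None:
        return reason  # The handler never runs.
    return post_tool_use(handler(**tool_input))


@dataclass
class TurnCounter:
    """Hypothetical client-side stand-in for max_turns."""

    max_turns: int
    turns: int = 0

    def exceeded(self, event_type: str) -> bool:
        """Record an event and report whether the limit has been passed."""
        # Assumption: each custom tool call counts as one turn.
        if event_type == "agent.custom_tool_use":
            self.turns += 1
        return self.turns > self.max_turns
```

Call `exceeded` on each event before you run a handler. Leaving your event loop might not stop the session itself, so check [events and streaming](https://platform.claude.com/docs/en/managed-agents/events-and-streaming) for how to end the turn.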

## Migration checklist

1. [Create an environment](https://platform.claude.com/docs/en/managed-agents/environments) with the networking and runtimes your agent needs.
2. Port your system prompt and tool selection to an [agent definition](https://platform.claude.com/docs/en/managed-agents/agent-setup).
3. Replace your loop: [create a session](https://platform.claude.com/docs/en/managed-agents/sessions) with `client.beta.sessions.create()` (go: `client.Beta.Sessions.New()`; csharp: `client.Beta.Sessions.Create()`; java, rust: `client.beta().sessions().create()`; php: `$client->beta->sessions->create()`; cli: `ant beta:sessions create`; curl: `POST /v1/sessions`) and [stream its events](https://platform.claude.com/docs/en/managed-agents/events-and-streaming) with `client.beta.sessions.events.stream()` (ruby: `client.beta.sessions.events.stream_events()`; go: `client.Beta.Sessions.Events.StreamEvents()`; csharp: `client.Beta.Sessions.Events.StreamStreaming()`; java: `client.beta().sessions().events().streamStreaming()`; php: `$client->beta->sessions->events->streamStream()`; cli: `ant beta:sessions:events stream`; curl: `GET /v1/sessions/{session_id}/events/stream`; rust: `client.beta().sessions().events().stream()`).
4. Upload any local files that the agent reads through the [Files API](https://platform.claude.com/docs/en/managed-agents/files), and mount them as `resources` (csharp, go: `Resources`).
5. Run any custom tool handlers in your event loop, in response to `agent.custom_tool_use` events.
6. Run a test session before you point production traffic at the migrated flow.

## Migrating between model versions

When a new Claude model is released, update `model` (csharp, go: `Model`) on your [agent definition](https://platform.claude.com/docs/en/managed-agents/agent-setup). The change takes effect on the next session you create, except in the [cases that keep the old model](https://platform.claude.com/docs/en/managed-agents/migration#what-keeps-the-old-model).

### Prepare for the new model

Complete these steps before you update the agent:

1. **Check your access.** Make sure that your workspace can use the new model, has high enough rate limits for it, and meets any [data retention requirement](https://platform.claude.com/docs/en/manage-claude/api-and-data-retention#model-specific-data-retention-requirements). Without the required retention, the update can succeed, but sessions report a `session.error` event when they call the model.
2. **Review your prompts.** Use the [new model’s prompting guide](https://platform.claude.com/docs/en/build-with-claude/prompt-engineering/claude-prompting-best-practices#model-specific-guidance) to draft changes to your agent’s system prompt, its skills, and the messages that you send.
3. **Handle refusals.** On a `session.status_idle` event, treat the turn as refused if `stop_details` (java, php: `stopDetails`; csharp, go: `StopDetails`) or `stop_reason` (java, php: `stopReason`; csharp, go: `StopReason`) has the type `refusal`. A refusal that gives no details can look like an ordinary end of turn.
4. **Check your progress updates.** On [some models](https://platform.claude.com/docs/en/build-with-claude/thinking/progress-updates), such as Claude Opus 5.5, longer text that the agent writes between tool calls might not reach your client. You get an `agent.thinking` event, which has no text, instead of an `agent.message` event. If you show these updates to users, prompt the agent to keep each one to a short sentence.
5. **Test on a copy of the agent.** Give the copy the new model, your draft prompts, and the settings and advisor that you choose in the next two sections. Run your typical tasks on both agents, and compare the results, cost, and latency.
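
The refusal check in step 3 can be sketched as a small predicate over the parsed JSON event. The `is_refusal` name is hypothetical, and the sketch assumes that either field can be missing or `null` and that an ordinary end of turn has the type `end_turn`.

```python
from typing import Any


def is_refusal(event: dict[str, Any]) -> bool:
    """Hypothetical helper: True if an idle event reports a refusal in either field."""
    if event.get("type") != "session.status_idle":
        return False
    # Assumption: either field can be missing or null, so fall back to {}.
    return any(
        (event.get(field) or {}).get("type") == "refusal"
        for field in ("stop_details", "stop_reason")
    )


# Assumption: `end_turn` is the type of an ordinary end of turn.
event = {
    "type": "session.status_idle",
    "stop_reason": {"type": "end_turn"},
    "stop_details": {"type": "refusal"},
}
print(is_refusal(event))  # True
```

Run this check before you test for an end of turn. A `False` result doesn’t rule out a refusal that gives no details.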

Claude Managed Agents manages `max_tokens` (java, php: `maxTokens`; csharp, go: `MaxTokens`), `thinking` (csharp, go: `Thinking`), and the conversation history, so you don’t change those for a new model. For background on how the new model behaves differently, see its [migration guide](https://platform.claude.com/docs/en/about-claude/models/migration-guide).

### Keep the model’s other settings

Besides the model’s ID, the `model` (csharp, go: `Model`) field can hold settings, such as an inference geo pin. An update to a new model replaces the whole `model` (csharp, go: `Model`) value, so it resets each setting that it leaves out:

| Setting | What it does | If you leave it out |
| ----- | ----- | ----- |
| `effort` (csharp, go: `Effort`) | Sets the model’s effort level. | A default level for the new model applies if that model takes an effort level. That level might differ from the model’s Messages API default. |
| `speed` (csharp, go: `Speed`) | `"fast"` runs the model in [fast mode](https://platform.claude.com/docs/en/build-with-claude/fast-mode), at premium prices. | The speed resets to `"standard"`. |
| `inference_geo` (java, php: `inferenceGeo`; csharp, go: `InferenceGeo`) | Pins [where inference runs](https://platform.claude.com/docs/en/managed-agents/agent-setup#pin-the-inference-geo). | The agent loses its pin. If it [lists other agents](https://platform.claude.com/docs/en/managed-agents/multiagent-orchestration#list-the-subagents) that have the same pin, the API returns a 400 error instead, so send the pin in the update. |

[Retrieve the agent](https://platform.claude.com/docs/en/api/beta/agents/retrieve) to see its current settings, and send the ones that you want to keep. Choose the effort level again, starting from the [new model’s recommended level](https://platform.claude.com/docs/en/build-with-claude/effort#recommended-effort-levels). If the new model doesn’t support a setting, the API returns a 400 error and leaves the agent as it is.
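
One way to avoid resetting a setting by accident is to build the new `model` object from the retrieved one. In this minimal sketch, `model_update` and the sample values are hypothetical, and the retrieved value is assumed to be a dictionary that uses the setting names from the table.

```python
from typing import Any, Optional


def model_update(
    current: dict[str, Any], new_id: str, effort: Optional[str] = None
) -> dict[str, Any]:
    """Hypothetical helper: build the `model` object to send in an agent update."""
    model: dict[str, Any] = {"id": new_id}
    # Assumption: the retrieved value uses the same key names as the update.
    for key in ("speed", "inference_geo"):
        if current.get(key) is not None:
            model[key] = current[key]
    # The old effort level is never copied; it is sent only if you choose one.
    if effort is not None:
        model["effort"] = effort
    return model


# Hypothetical retrieved value.
current = {"id": "claude-opus-5-5", "effort": "high", "inference_geo": "us"}
print(model_update(current, "claude-opus-5-6", effort="medium"))
# {'id': 'claude-opus-5-6', 'inference_geo': 'us', 'effort': 'medium'}
```

The helper doesn’t check what the new model supports, so remove any carried-over setting that the new model doesn’t take.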

### If your agent has an advisor

An [agent’s advisor](https://platform.claude.com/docs/en/managed-agents/multiagent-orchestration#give-the-session-an-advisor) is a second model that the agent consults. The two models must form a [valid pair](https://platform.claude.com/docs/en/agents-and-tools/tool-use/advisor-tool#model-compatibility) after the update, or the API returns a 400 error.

If the current advisor doesn’t pair with the new model, change the advisor’s model in the same update. What you send depends on the type of the retrieved agent’s `multiagent` (csharp, go: `Multiagent`) block:

* **`multiagent_20261001` type:** Send only the block’s `type` and its `advisor` (csharp, go: `Advisor`) setting. The agent keeps the block’s other settings.
* **[`coordinator` type](https://platform.claude.com/docs/en/managed-agents/multiagent-orchestration#move-from-the-coordinator-type):** Send the whole block as retrieved, with the advisor’s new model. Each setting that you leave out takes its default.
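
These two cases can be sketched as a helper that picks what to send. It assumes that you have already set the advisor’s new model in the retrieved block, so it doesn’t depend on how the advisor is stored. The `multiagent_update` name and the sample values are hypothetical.

```python
import copy
from typing import Any


def multiagent_update(block: dict[str, Any]) -> dict[str, Any]:
    """Hypothetical helper: select the part of the multiagent block to send.

    Assumption: `block` is the retrieved block with the advisor's model already changed.
    """
    if block["type"] == "multiagent_20261001":
        # The agent keeps the other settings, so send only these two keys.
        return {"type": block["type"], "advisor": copy.deepcopy(block["advisor"])}
    if block["type"] == "coordinator":
        # Omitted settings take their defaults, so send the whole block.
        return copy.deepcopy(block)
    raise ValueError(f"Unexpected multiagent type: {block['type']}")


# Hypothetical block; the values are samples.
edited = {
    "type": "multiagent_20261001",
    "advisor": {"type": "enabled", "model": "claude-opus-5-6"},
    "subagents": {
        "type": "enabled",
        "predefined_agents": [{"type": "agent", "id": "agent_01J8XkN5uT3vHpLqRfWdY2"}],
    },
}
print(sorted(multiagent_update(edited)))  # ['advisor', 'type']
```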

With some advisor models, the agent reads the full advice but your client sees only a placeholder (see [Result variants](https://platform.claude.com/docs/en/agents-and-tools/tool-use/advisor-tool#result-variants)). The new model might pair only with such an advisor. If your code reads the advice, check [how consultations work](https://platform.claude.com/docs/en/managed-agents/multiagent-orchestration#how-consultations-work) before you change either model.

### Send the update

Send `model` (csharp, go: `Model`) as an object that holds the new model’s ID and each setting that you chose. Include any prompt or advisor changes in the same update.

If you manage the agent with [`ant apply`](https://platform.claude.com/docs/en/cli-sdks-libraries/cli/apply#edit-and-reapply), put the object in the agent’s file. If you update the agent any other way, your next `ant apply` refuses to run. With the [Terraform provider](https://platform.claude.com/docs/en/cli-sdks-libraries/sdks/terraform), put the object in the agent’s resource, or your next `terraform apply` changes the model back.

The following samples update the agent that you retrieved, with an effort level and an inference geo pin. Change or remove those settings to match your choices. To keep fast mode on a model that supports it, also set `speed` (csharp, go: `Speed`) to `"fast"`.

<CodeGroup defaultLanguage="CLI">
  ```bash cURL
  curl -sS --fail-with-body "https://api.anthropic.com/v1/agents/$AGENT_ID" \
    -H "x-api-key: $ANTHROPIC_API_KEY" \
    -H "anthropic-version: 2026-10-21" \
    -H "anthropic-beta: managed-agents-2026-04-01" \
    -H "content-type: application/json" \
    -d '{
      "version": '"$AGENT_VERSION"',
      "model": {
        "id": "claude-opus-5-6",
        "effort": "medium",
        "inference_geo": "us"
      }
    }'
  ```

  <CodeGroupItem>
    ```bash CLI
    ant apply agent.md
    ```

    <File filename="agent.md">
      ```markdown
      ---
      name: Task Runner
      model:
        id: claude-opus-5-6
        effort: medium
        inference_geo: us
      tools:
        - type: agent_toolset_20260401
      ---

      You are a task automation agent. Complete the task you are given end to end.
      ```
    </File>

    Make this change in the file that you created the agent from. Applying a new file creates a second agent.
  </CodeGroupItem>

  ```python Python
  updated_agent = client.beta.agents.update(
      agent.id,
      version=agent.version,
      model={
          "id": "claude-opus-5-6",
          "effort": "medium",
          "inference_geo": "us",
      },
  )

  print(updated_agent.model)
  ```

  ```typescript TypeScript
  const updatedAgent = await client.beta.agents.update(agent.id, {
    version: agent.version,
    model: {
      id: "claude-opus-5-6",
      effort: "medium",
      inference_geo: "us"
    }
  });

  console.log(updatedAgent.model);
  ```

  ```csharp C#
  var updatedAgent = await client.Beta.Agents.Update(agent.ID, new()
  {
      Version = agent.Version,
      Model = new BetaManagedAgentsModelConfigParams
      {
          ID = BetaManagedAgentsModel.ClaudeOpus5_6,
          Effort = BetaManagedAgentsEffortLevel.Medium,
          InferenceGeo = "us",
      },
  });

  Console.WriteLine(updatedAgent.Model);
  ```

  ```go Go
  updatedAgent, err := client.Beta.Agents.Update(ctx, agent.ID, anthropic.BetaAgentUpdateParams{
  	Version: anthropic.Int(agent.Version),
  	Model: anthropic.BetaManagedAgentsModelConfigParams{
  		ID: anthropic.BetaManagedAgentsModelClaudeOpus5_6,
  		Effort: anthropic.BetaManagedAgentsModelConfigParamsEffortUnion{
  			OfBetaManagedAgentsEffortMedium: &anthropic.BetaManagedAgentsEffortMediumParam{},
  		},
  		InferenceGeo: anthropic.String("us"),
  	},
  })
  if err != nil {
  	panic(err)
  }

  fmt.Println(updatedAgent.Model.RawJSON())
  ```

  ```java Java
  var updatedAgent = client.beta().agents().update(
      agent.id(),
      AgentUpdateParams.builder()
          .version(agent.version())
          .model(
              BetaManagedAgentsModelConfigParams.builder()
                  .id(BetaManagedAgentsModel.CLAUDE_OPUS_5_6)
                  .effort(
                      BetaManagedAgentsModelConfigParams.Effort.BetaManagedAgentsEffortLevel.MEDIUM
                  )
                  .inferenceGeo("us")
                  .build()
          )
          .build()
  );

  IO.println(updatedAgent.model());
  ```

  ```php PHP
  $updatedAgent = $client->beta->agents->update(
      $agent->id,
      version: $agent->version,
      model: BetaManagedAgentsModelConfigParams::with(
          id: BetaManagedAgentsModel::CLAUDE_OPUS_5_6,
          effort: 'medium',
          inferenceGeo: 'us',
      ),
  );

  echo json_encode($updatedAgent->model), PHP_EOL;
  ```

  ```ruby Ruby
  updated_agent = client.beta.agents.update(
    agent.id,
    version: agent.version,
    model: {
      id: Anthropic::Beta::BetaManagedAgentsModel::CLAUDE_OPUS_5_6,
      effort: "medium",
      inference_geo: "us"
    }
  )

  puts updated_agent.model
  ```

  ```rust Rust
  let model = BetaManagedAgentsModelConfigParams::new(BetaManagedAgentsModel::ClaudeOpus5_6)
      .effort(BetaManagedAgentsEffortLevel::Medium)
      .inference_geo("us");
  let params = AgentUpdateParams::new(&agent.id)
      .version(agent.version)
      .model(model);
  let updated_agent = client.beta().agents().update(params).await?;

  println!("{:#?}", updated_agent.model);
  ```

  ```hcl Terraform
  model = {
    id            = "claude-opus-5-6"
    effort        = { medium = {} }
    inference_geo = "us"
  }
  ```
</CodeGroup>

### What keeps the old model

Version pins, scheduled deployments, and agents that list this agent keep the old agent version, and therefore the old model. Move each one to the new version, as described in [When a model is retired](https://platform.claude.com/docs/en/managed-agents/migration#when-a-model-is-retired). Repeat this for each agent that you update along the way, because that agent gets a new version too.
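
Because each update creates a new version, the order matters: an agent that you update before one of the agents it lists needs a second update. The following sketch finds the affected agents and sorts them so that each one is updated once. The `update_order` helper, its `lists` input, and the agent names are hypothetical, and it assumes that the listings contain no cycles other than an agent that lists itself.

```python
from collections import deque
from graphlib import TopologicalSorter


def update_order(lists: dict[str, set[str]], updated: str) -> list[str]:
    """Hypothetical helper: agents to update after `updated`, listed agents first.

    `lists` maps each agent to the agents that it lists.
    """
    # Find every agent that lists `updated`, directly or through other agents.
    affected = {updated}
    queue = deque([updated])
    while queue:
        current = queue.popleft()
        for agent, listed in lists.items():
            if current in listed and agent not in affected:
                affected.add(agent)
                queue.append(agent)

    # Each agent depends on the affected agents it lists, ignoring itself.
    # Assumption: no cycles remain; otherwise static_order raises CycleError.
    graph = {a: (lists.get(a, set()) & affected) - {a} for a in affected}
    return [a for a in TopologicalSorter(graph).static_order() if a != updated]


# Hypothetical agents.
lists = {
    "lead": {"planner", "worker"},
    "planner": {"worker"},
    "reporter": {"writer"},
}
print(update_order(lists, "worker"))  # ['planner', 'lead']
```

Version pins and scheduled deployments aren’t part of this graph, so move those separately for each agent in the result.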

If your code [overrides the model](https://platform.claude.com/docs/en/managed-agents/sessions#override-agent-configuration-for-a-session) when it creates a session, set the new model and its settings there too.

### When a model is retired

Claude Managed Agents doesn’t move your agents to a newer model. Make the following changes before the retirement date on [Model deprecations](https://platform.claude.com/docs/en/about-claude/model-deprecations).

| What uses the model | After the model is retired | What to do |
| ----- | ----- | ----- |
| An agent, as its model or its [advisor model](https://platform.claude.com/docs/en/managed-agents/multiagent-orchestration#give-the-session-an-advisor) | Creating a session with that agent version returns a 400 error. | Update the agent, and [resend the model settings](https://platform.claude.com/docs/en/managed-agents/agent-setup#update-semantics) that you want to keep. If you pin a version when you create sessions, pin the new one. |
| An agent that another agent lists | Creating a session with the agent that lists it returns a 400 error. | Update the listed agent. Then, update the agent that lists it so that [its list references the new version](https://platform.claude.com/docs/en/managed-agents/multiagent-orchestration#list-the-subagents). |
| An existing session, as its agent’s model | Each new turn fails with a `session.error` event of type `model_request_failed_error`. | Create a new session with the updated agent. An existing session [can’t change its model](https://platform.claude.com/docs/en/managed-agents/session-operations#updating-the-agent-configuration). |
| A scheduled deployment | The next scheduled run fails, and the deployment stops starting sessions. | [Move the deployment](https://platform.claude.com/docs/en/managed-agents/scheduled-deployments#failure-behavior) to the new agent version. |
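
For existing sessions, your event loop could detect this failure and create a new session instead of sending more turns. In this minimal sketch, `needs_new_session` and `RETIRED_MODELS` are hypothetical, and the error’s type is assumed to be nested under an `error` field of the parsed event.

```python
from typing import Any

# Hypothetical set that you maintain from the Model deprecations page.
RETIRED_MODELS = {"example-retired-model"}


def needs_new_session(event: dict[str, Any], session_model: str) -> bool:
    """Hypothetical helper: True if a turn failed and the session's model is retired."""
    if event.get("type") != "session.error":
        return False
    # Assumption: the error's type is nested under an `error` field.
    error_type = (event.get("error") or {}).get("type")
    return error_type == "model_request_failed_error" and session_model in RETIRED_MODELS


event = {"type": "session.error", "error": {"type": "model_request_failed_error"}}
print(needs_new_session(event, "example-retired-model"))  # True
```

The sketch also checks the model ID because the same error type might have causes other than retirement.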

A request that sets a retired model on an agent or in a [session override](https://platform.claude.com/docs/en/managed-agents/sessions#override-agent-configuration-for-a-session) also returns a 400 error. An override with a supported model replaces the agent’s retired model for that session.
