---
title: Define your agent
url: https://platform.claude.com/docs/en/managed-agents/agent-setup
description: Create a reusable, versioned agent configuration.
featureMetadata:
  topic:
    title: Managed Agents
    url: https://platform.claude.com/docs/en/managed-agents/overview
  status: beta
  betaHeader: managed-agents-2026-04-01
  zdr:
    eligibility: not-eligible
    note: Not eligible for ZDR, except for self-hosted Managed Agents under Legacy ZDR. Sessions are stateful resources; transcripts persist until you delete them.
  supportedModels:
    - claude-fable-5-2
    - claude-mythos-5-2
    - claude-fable-5-1
    - claude-mythos-5-1
    - claude-fable-5
    - claude-mythos-5
    - claude-mythos-preview
    - claude-opus-5-6
    - claude-opus-5-5
    - claude-opus-5
    - claude-sonnet-5-6
    - claude-sonnet-5-5
    - claude-sonnet-5
    - claude-haiku-5-5
    - claude-haiku-4-5-20251001
    - claude-opus-4-8
    - claude-opus-4-7
    - claude-opus-4-6
    - claude-sonnet-4-6
    - claude-opus-4-5-20251101
  supportedPlatforms:
    Claude API: beta
    Amazon Bedrock: beta
    Claude Platform on AWS: beta
    Claude Models on Google Cloud (Anthropic managed): beta
---

An agent is a reusable, versioned configuration that defines persona and capabilities. It bundles the model, system prompt, tools, MCP servers, and skills that shape how Claude behaves during a session.

Create the agent once and reference it by ID each time you [start a session](https://platform.claude.com/docs/en/managed-agents/sessions). Because the agent is a versioned resource, you manage its configuration in one place instead of repeating it for every session.

On Amazon Bedrock, some of what this page describes works differently: see [Claude Managed Agents for Amazon Bedrock](https://platform.claude.com/docs/en/managed-agents/amazon-bedrock).

## Agent configuration fields

| Field | Description |
| ----- | ----- |
| `name` (csharp, go: `Name`) | Required. A human-readable name for the agent. |
| `model` (csharp, go: `Model`) | Required. The Claude model that powers the agent (see [Models overview](https://platform.claude.com/docs/en/models/overview)). Accepts a model ID string (for example, `"claude-opus-5-6"`) or an object (for example, `{"id": "claude-opus-5-6", "speed": "standard", "effort": "high", "inference_geo": "global"}`). |
| `system` (csharp, go: `System`; ruby: `system_`) | A [system prompt](https://platform.claude.com/docs/en/build-with-claude/prompt-engineering/claude-prompting-best-practices#give-claude-a-role) that defines the agent’s behavior and persona. The system prompt is distinct from [user messages](https://platform.claude.com/docs/en/managed-agents/reference#event-types), which should describe the work to be done. |
| `tools` (csharp, go: `Tools`) | The tools available to the agent. Combines [pre-built agent tools](https://platform.claude.com/docs/en/managed-agents/tools), [MCP tools](https://platform.claude.com/docs/en/managed-agents/mcp-connector), and [custom tools](https://platform.claude.com/docs/en/managed-agents/tools#custom-tools). |
| `mcp_servers` (java, php: `mcpServers`; csharp: `McpServers`; go: `MCPServers`) | [MCP servers](https://platform.claude.com/docs/en/managed-agents/mcp-connector) that provide standardized third-party capabilities. |
| `skills` (csharp, go: `Skills`) | [Skills](https://platform.claude.com/docs/en/managed-agents/skills) that supply domain-specific context with progressive disclosure. |
| `multiagent` (csharp, go: `Multiagent`) | Lets the agent hand work to other agents, as subagents or in [dynamic workflows](https://platform.claude.com/docs/en/managed-agents/multiagent-orchestration#dynamic-workflows), and optionally consult an [advisor](https://platform.claude.com/docs/en/managed-agents/multiagent-orchestration#give-the-session-an-advisor) model. With the `multiagent_20261001` type, dynamic workflows are on unless you disable them. See [Multiagent orchestration](https://platform.claude.com/docs/en/managed-agents/multiagent-orchestration). |
| `description` (csharp, go: `Description`) | A description of what the agent does. |
| `metadata` (csharp, go: `Metadata`) | Arbitrary key-value pairs for your own tracking. |

You can also override `model` (csharp, go: `Model`), `system` (csharp, go: `System`; ruby: `system_`), `tools` (csharp, go: `Tools`), `mcp_servers` (java, php: `mcpServers`; csharp: `McpServers`; go: `MCPServers`), and `skills` (csharp, go: `Skills`) for a single session without changing the agent. A `model` override replaces the agent’s `model` object in full, so the agent’s own `effort` (csharp, go: `Effort`) isn’t carried over. To run the session at a specific effort level, set `effort` inside the override’s `model` object. See [Override agent configuration for a session](https://platform.claude.com/docs/en/managed-agents/sessions#override-agent-configuration-for-a-session).
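
Because the override replaces the whole object, keeping the agent’s effort level means copying it yourself. The following is a minimal sketch of one way to do that. The `model_override` helper is hypothetical, it works on plain dictionaries rather than SDK objects, and it assumes the target model supports the copied effort level.

```python
def model_override(agent_model: dict, model_id: str) -> dict:
    """Hypothetical helper: build a session `model` override that keeps the agent's effort."""
    override = {"id": model_id}
    # The override replaces the agent's model object in full, so copy effort explicitly.
    # Assumption: the target model supports this effort level.
    if "effort" in agent_model:
        override["effort"] = agent_model["effort"]
    return override


agent_model = {"id": "claude-opus-5-6", "effort": {"type": "high"}, "speed": "standard"}
print(model_override(agent_model, "claude-sonnet-5-6"))
# {'id': 'claude-sonnet-5-6', 'effort': {'type': 'high'}}
```

The sketch copies only `effort`. Any other field you want to keep, such as `speed`, needs the same treatment.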

## Create an agent

The following example defines a coding agent that uses the newest Claude Opus model with access to the pre-built agent toolset. The toolset lets the agent write code, read files, search the web, and more. See [Tools](https://platform.claude.com/docs/en/managed-agents/tools) for the full list of supported tools.

The examples use curl, the `ant` CLI, or an SDK. If you haven’t set one up, [Get started with Claude Managed Agents](https://platform.claude.com/docs/en/managed-agents/quickstart#before-you-begin) covers installation and client setup.

<CodeGroup defaultLanguage="CLI">
  ```bash cURL
  curl -fsSL https://api.anthropic.com/v1/agents \
    -H "x-api-key: $ANTHROPIC_API_KEY" \
    -H "anthropic-version: 2026-10-21" \
    -H "anthropic-beta: managed-agents-2026-04-01" \
    -H "content-type: application/json" \
    -d '{
      "name": "Coding Assistant",
      "model": "claude-opus-5-6",
      "system": "You are a helpful coding agent.",
      "tools": [{"type": "agent_toolset_20260401"}]
    }'
  ```

  <CodeGroupItem>
    ```bash CLI
    ant apply coding-assistant.md
    ```

    <File filename="coding-assistant.md">
      ```markdown
      ---
      name: Coding Assistant
      model: claude-opus-5-6
      tools:
        - type: agent_toolset_20260401
      ---

      You are a helpful coding agent.
      ```
    </File>

    [`ant apply`](https://platform.claude.com/docs/en/cli-sdks-libraries/cli/apply) creates the agent from `coding-assistant.md`, prints its ID, and records it in `claude-lock.json`. Commit `claude-lock.json` so the next `ant apply` updates this agent instead of creating a second one.
  </CodeGroupItem>

  ```python Python
  agent = client.beta.agents.create(
      name="Coding Assistant",
      model="claude-opus-5-6",
      system="You are a helpful coding agent.",
      tools=[
          {"type": "agent_toolset_20260401"},
      ],
  )
  ```

  ```typescript TypeScript
  const agent = await client.beta.agents.create({
    name: "Coding Assistant",
    model: "claude-opus-5-6",
    system: "You are a helpful coding agent.",
    tools: [{ type: "agent_toolset_20260401" }]
  });
  ```

  ```csharp C#
  var agent = await client.Beta.Agents.Create(new()
  {
      Name = "Coding Assistant",
      Model = BetaManagedAgentsModel.ClaudeOpus5_6,
      System = "You are a helpful coding agent.",
      Tools = [new BetaManagedAgentsAgentToolset20260401Params()],
  });
  ```

  ```go Go
  agent, err := client.Beta.Agents.New(ctx, anthropic.BetaAgentNewParams{
  	Name: "Coding Assistant",
  	Model: anthropic.BetaManagedAgentsModelConfigParams{
  		ID: anthropic.BetaManagedAgentsModelClaudeOpus5_6,
  	},
  	System: anthropic.String("You are a helpful coding agent."),
  	Tools: []anthropic.BetaAgentNewParamsToolUnion{{
  		OfAgentToolset20260401: &anthropic.BetaManagedAgentsAgentToolset20260401Params{},
  	}},
  })
  if err != nil {
  	panic(err)
  }
  ```

  ```java Java
  var agent = client.beta().agents().create(
      AgentCreateParams.builder()
          .name("Coding Assistant")
          .model(BetaManagedAgentsModel.CLAUDE_OPUS_5_6)
          .system("You are a helpful coding agent.")
          .addTool(BetaManagedAgentsAgentToolset20260401Params.builder().build())
          .build()
  );
  ```

  ```php PHP
  $agent = $client->beta->agents->create(
      name: 'Coding Assistant',
      model: 'claude-opus-5-6',
      system: 'You are a helpful coding agent.',
      tools: [
          BetaManagedAgentsAgentToolset20260401Params::with(),
      ],
  );
  ```

  ```ruby Ruby
  agent = client.beta.agents.create(
    name: "Coding Assistant",
    model: Anthropic::Beta::BetaManagedAgentsModel::CLAUDE_OPUS_5_6,
    system_: "You are a helpful coding agent.",
    tools: [{type: "agent_toolset_20260401"}]
  )
  ```

  ```rust Rust
  let params = AgentCreateParams::builder()
      .name("Coding Assistant")
      .model(BetaManagedAgentsModel::ClaudeOpus5_6)
      .system("You are a helpful coding agent.")
      .add_tool(BetaManagedAgentsAgentToolParams::agent_toolset_20260401())
      .build();
  let agent = client.beta().agents().create(params).await?;
  ```

  ```hcl Terraform
  resource "anthropic_beta_agent" "coding_assistant" {
    name   = "Coding Assistant"
    model  = { id = "claude-opus-5-6" }
    system = "You are a helpful coding agent."
    tools = [
      { agent_toolset_20260401 = {} },
    ]
  }
  ```
</CodeGroup>

The response echoes your configuration and fills in defaults for the `model` fields you omit, such as `effort`. It also adds the agent’s `id`, `type`, `version`, and timestamps. The `version` starts at 1 and increments each time an update changes the agent.

```json
{
  "id": "agent_01HqR2k7vXbZ9mNpL3wYcT8f",
  "type": "agent",
  "name": "Coding Assistant",
  "model": {
    "id": "claude-opus-5-6",
    "effort": { "type": "medium" },
    "speed": "standard"
  },
  "system": "You are a helpful coding agent.",
  "description": null,
  "tools": [
    {
      "type": "agent_toolset_20260401",
      "default_config": {
        "permission_policy": { "type": "always_allow" }
      }
    }
  ],
  "skills": [],
  "mcp_servers": [],
  "multiagent": null,
  "metadata": {},
  "version": 1,
  "created_at": "2026-04-03T18:24:10.412Z",
  "updated_at": "2026-04-03T18:24:10.412Z",
  "archived_at": null
}
```

The `default_config` on the toolset shows its default [permission policy](https://platform.claude.com/docs/en/managed-agents/permission-policies), `always_allow`, which applies unless you configure one.
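
To see which policy a toolset ended up with, you can read it from the response. This is a minimal sketch over the parsed JSON shape shown in the sample response. The `toolset_policy` helper is hypothetical, and it looks only at `default_config`.

```python
def toolset_policy(tool: dict) -> str:
    """Hypothetical helper: return the toolset's default permission policy type."""
    config = tool.get("default_config") or {}
    # always_allow applies when no policy is configured.
    policy = config.get("permission_policy") or {"type": "always_allow"}
    return policy["type"]


toolset = {
    "type": "agent_toolset_20260401",
    "default_config": {"permission_policy": {"type": "always_allow"}},
}
print(toolset_policy(toolset))  # always_allow
```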

### Set effort and speed

To set the [effort level](https://platform.claude.com/docs/en/build-with-claude/effort#effort-levels), pass `model` (csharp, go: `Model`) as an object, such as `{"id": "claude-opus-5-6", "effort": "high"}`. The `effort` (csharp, go: `Effort`) field accepts a level string (`low`, `medium`, `high`, `xhigh`, or `max`) or an object such as `{"type": "high"}`.

To use [fast mode](https://platform.claude.com/docs/en/build-with-claude/fast-mode), choose a [model that supports it](https://platform.claude.com/docs/en/build-with-claude/fast-mode#feature-availability) on Claude Managed Agents. Then, set `speed` (csharp, go: `Speed`) in the model object, as in `{"id": "claude-opus-5-5", "speed": "fast"}`. Fast mode has [premium pricing](https://platform.claude.com/docs/en/about-claude/pricing#fast-mode-pricing).
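
If your code assembles the `model` object from settings, it can accept both forms of `effort` and reject unknown levels before the request is sent. The following is a minimal sketch. The `build_model` helper is hypothetical, and it doesn’t check whether a given model supports the effort level or fast mode.

```python
EFFORT_LEVELS = ("low", "medium", "high", "xhigh", "max")


def build_model(model_id, effort=None, speed=None):
    """Hypothetical helper: build the object form of `model`."""
    model = {"id": model_id}
    if effort is not None:
        # Accept either a level string or an object such as {"type": "high"}.
        level = effort["type"] if isinstance(effort, dict) else effort
        if level not in EFFORT_LEVELS:
            raise ValueError(f"unknown effort level: {level}")
        model["effort"] = {"type": level}
    if speed is not None:
        # Not validated here: fast mode support depends on the model.
        model["speed"] = speed
    return model


print(build_model("claude-opus-5-6", effort="high"))
# {'id': 'claude-opus-5-6', 'effort': {'type': 'high'}}
print(build_model("claude-opus-5-5", speed="fast"))
# {'id': 'claude-opus-5-5', 'speed': 'fast'}
```

Fields you don’t pass stay out of the object, so the API can fill in its own defaults for them.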

### Pin the inference geo

Like `speed` (csharp, go: `Speed`) and `effort` (csharp, go: `Effort`), `inference_geo` (java, php: `inferenceGeo`; csharp, go: `InferenceGeo`) is set through the object form of `model` (csharp, go: `Model`), alongside `id` (csharp, go: `ID`). The field accepts `"us"` or `"global"`. When it’s unset, each model request follows the workspace’s default inference geo at the time the request is served. See [Data residency](https://platform.claude.com/docs/en/manage-claude/data-residency) for the workspace-level geo controls and pricing.

The following example pins an agent to US inference. The response carries the `inference_geo` (java, php: `inferenceGeo`; csharp, go: `InferenceGeo`) value in the agent’s `model` (csharp, go: `Model`) object:

<CodeGroup defaultLanguage="CLI">
  ```bash cURL
  curl -fsSL https://api.anthropic.com/v1/agents \
    -H "x-api-key: $ANTHROPIC_API_KEY" \
    -H "anthropic-version: 2026-10-21" \
    -H "anthropic-beta: managed-agents-2026-04-01" \
    -H "content-type: application/json" \
    -d '{
      "name": "Geo-pinned assistant",
      "model": {"id": "claude-opus-5-6", "inference_geo": "us"},
      "system": "You are a helpful assistant."
    }'
  ```

  <CodeGroupItem>
    ```bash CLI
    ant apply geo-pinned-assistant.md
    ```

    <File filename="geo-pinned-assistant.md">
      ```markdown
      ---
      name: Geo-pinned assistant
      model:
        id: claude-opus-5-6
        inference_geo: us
      ---

      You are a helpful assistant.
      ```
    </File>
  </CodeGroupItem>

  ```python Python
  agent = client.beta.agents.create(
      name="Geo-pinned assistant",
      model={
          "id": "claude-opus-5-6",
          "inference_geo": "us",
      },
      system="You are a helpful assistant.",
  )

  print(f"Inference geo: {agent.model.inference_geo}")
  ```

  ```typescript TypeScript
  const agent = await client.beta.agents.create({
    name: "Geo-pinned assistant",
    model: { id: "claude-opus-5-6", inference_geo: "us" },
    system: "You are a helpful assistant."
  });

  console.log(`Inference geo: ${agent.model.inference_geo}`);
  ```

  ```csharp C#
  var agent = await client.Beta.Agents.Create(new()
  {
      Name = "Geo-pinned assistant",
      Model = new BetaManagedAgentsModelConfigParams
      {
          ID = BetaManagedAgentsModel.ClaudeOpus5_6,
          InferenceGeo = "us",
      },
      System = "You are a helpful assistant.",
  });

  Console.WriteLine($"Inference geo: {agent.Model.InferenceGeo}");
  ```

  ```go Go
  agent, err := client.Beta.Agents.New(ctx, anthropic.BetaAgentNewParams{
  	Name: "Geo-pinned assistant",
  	Model: anthropic.BetaManagedAgentsModelConfigParams{
  		ID:           anthropic.BetaManagedAgentsModelClaudeOpus5_6,
  		InferenceGeo: anthropic.String("us"),
  	},
  	System: anthropic.String("You are a helpful assistant."),
  })
  if err != nil {
  	panic(err)
  }

  fmt.Printf("Inference geo: %s\n", agent.Model.InferenceGeo)
  ```

  ```java Java
  var agent = client.beta().agents().create(
      AgentCreateParams.builder()
          .name("Geo-pinned assistant")
          .model(
              BetaManagedAgentsModelConfigParams.builder()
                  .id(BetaManagedAgentsModel.CLAUDE_OPUS_5_6)
                  .inferenceGeo("us")
                  .build()
          )
          .system("You are a helpful assistant.")
          .build()
  );

  IO.println("Inference geo: " + agent.model().inferenceGeo().orElseThrow());
  ```

  ```php PHP
  $agent = $client->beta->agents->create(
      name: 'Geo-pinned assistant',
      model: BetaManagedAgentsModelConfigParams::with(
          id: 'claude-opus-5-6',
          inferenceGeo: 'us',
      ),
      system: 'You are a helpful assistant.',
  );

  echo "Inference geo: {$agent->model->inferenceGeo}\n";
  ```

  ```ruby Ruby
  agent = client.beta.agents.create(
    name: "Geo-pinned assistant",
    model: {id: "claude-opus-5-6", inference_geo: "us"},
    system_: "You are a helpful assistant."
  )

  puts "Inference geo: #{agent.model.inference_geo}"
  ```

  ```rust Rust
  let model = BetaManagedAgentsModelConfigParams::new(BetaManagedAgentsModel::ClaudeOpus5_6)
      .inference_geo("us");
  let params = AgentCreateParams::builder()
      .name("Geo-pinned assistant")
      .model(model)
      .system("You are a helpful assistant.")
      .build();
  let agent = client.beta().agents().create(params).await?;

  if let Some(geo) = &agent.model.inference_geo {
      println!("Inference geo: {geo}");
  }
  ```

  ```hcl Terraform
  resource "anthropic_beta_agent" "geo_pinned_assistant" {
    name = "Geo-pinned assistant"
    model = {
      id            = "claude-opus-5-6"
      inference_geo = "us"
    }
    system = "You are a helpful assistant."
  }

  output "inference_geo" {
    value = anthropic_beta_agent.geo_pinned_assistant.model.inference_geo
  }
  ```
</CodeGroup>

To change or clear the pin later, update the agent’s `model` (csharp, go: `Model`) object. Supplying `model` without `inference_geo` (java, php: `inferenceGeo`; csharp, go: `InferenceGeo`) clears the pin, as described under [Update semantics](https://platform.claude.com/docs/en/managed-agents/agent-setup#update-semantics).
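
This means an update that changes some other `model` field can drop the pin by accident. One way to avoid that is to start from the stored object, as in this minimal sketch. The `model_update` helper and its `clear_pin` parameter are hypothetical, and the stored model is assumed to be a plain dictionary.

```python
def model_update(stored: dict, clear_pin: bool = False, **changes) -> dict:
    """Hypothetical helper: build a `model` update that keeps the geo pin by default."""
    # Resend these stored fields, because the new object replaces the old one.
    kept = ("id", "speed", "inference_geo")
    model = {key: stored[key] for key in kept if stored.get(key) is not None}
    model.update(changes)
    if clear_pin:
        # Leaving inference_geo out of the request is what clears the pin.
        model.pop("inference_geo", None)
    return model


stored = {"id": "claude-opus-5-6", "speed": "standard", "inference_geo": "us"}
print(model_update(stored, effort="high"))
# {'id': 'claude-opus-5-6', 'speed': 'standard', 'inference_geo': 'us', 'effort': 'high'}
print(model_update(stored, clear_pin=True))
# {'id': 'claude-opus-5-6', 'speed': 'standard'}
```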

Setting `inference_geo` (java, php: `inferenceGeo`; csharp, go: `InferenceGeo`) on a model that doesn’t support it returns a 400 error. See [Model availability](https://platform.claude.com/docs/en/manage-claude/data-residency#model-availability) for the models that do.

In a `multiagent` (csharp, go: `Multiagent`) configuration, `subagents` (csharp, go: `Subagents`) and `workflows` (csharp, go: `Workflows`) each have a `predefined_agents` (java, php: `predefinedAgents`; csharp, go: `PredefinedAgents`) list. The agent and every agent in those lists must either all pin the same geo or all have no pin. See [Multiagent orchestration](https://platform.claude.com/docs/en/managed-agents/multiagent-orchestration).
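
This rule can be checked locally before you send the configuration. The following is a minimal sketch. The `geos_consistent` helper is hypothetical, and it assumes you have already fetched the `model` value of each listed agent.

```python
def geos_consistent(agent_model, listed_models) -> bool:
    """Hypothetical helper: True if all agents share one pin, or none has a pin."""

    def pin(model):
        # A model given as an ID string has no pin; None stands for "no pin".
        return model.get("inference_geo") if isinstance(model, dict) else None

    pins = {pin(model) for model in [agent_model, *listed_models]}
    return len(pins) == 1


us = {"id": "claude-opus-5-6", "inference_geo": "us"}
unpinned = {"id": "claude-opus-5-6"}
print(geos_consistent(us, [us, us]))  # True
print(geos_consistent(us, [us, unpinned]))  # False
```

Treating the absence of a pin as its own value covers both allowed cases with one comparison.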

The API checks an `inference_geo` (java, php: `inferenceGeo`; csharp, go: `InferenceGeo`) pin against the workspace’s [`allowed_inference_geos`](https://platform.claude.com/docs/en/manage-claude/data-residency#workspace-level-restrictions) list. The check runs when you set the pin, when you create a session from the agent, and on every turn of that session. If the list changes and no longer allows the pin, you can’t create new sessions from the agent. Running sessions also refuse further turns. This applies even to a pin that was allowed when you set it, because workspaces rely on these checks for compliance and data residency.
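
The following sketch models that behavior locally. It isn’t the API’s implementation: `request_geo` and `GeoNotAllowed` are hypothetical names, and the allowed geos are assumed to be a plain list of strings. The point it shows is that the pin is compared with the current list on each call, not only when it’s set.

```python
class GeoNotAllowed(Exception):
    """Hypothetical stand-in for the API refusing a pinned geo."""


def request_geo(model: dict, allowed_geos: list, workspace_default: str) -> str:
    """Hypothetical model of which geo one request uses."""
    pin = model.get("inference_geo")
    if pin is None:
        # Unpinned agents follow the workspace default at request time.
        return workspace_default
    if pin not in allowed_geos:
        raise GeoNotAllowed(pin)
    return pin


model = {"id": "claude-opus-5-6", "inference_geo": "global"}
print(request_geo(model, ["us", "global"], "us"))  # global

# The workspace later narrows its list, so the same pin is refused.
try:
    request_geo(model, ["us"], "us")
except GeoNotAllowed as error:
    print(f"refused: {error}")  # refused: global
```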

## Update an agent

Updating an agent generates a new version when the configuration changes. The `version` (csharp, go: `Version`) field is optional. If you supply the version that you last read, the update applies only if the agent is still at that version. Otherwise, the request returns a 409 error. Omit `version` to apply the update regardless of the agent’s current version. In that case, if two updates set the same field or `metadata` (csharp, go: `Metadata`) key, the last write wins. The API rejects updates to archived agents.
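
Supplying `version` is a form of optimistic concurrency control: read, change, and retry on a conflict. The following is a minimal sketch of that loop. `FakeAgentStore` is a hypothetical in-memory stand-in for the API, `VersionConflict` stands in for the 409 error, and `update_with_retry` is an illustrative helper, not an SDK method.

```python
class VersionConflict(Exception):
    """Hypothetical stand-in for the 409 error."""


class FakeAgentStore:
    """Hypothetical in-memory stand-in for one stored agent."""

    def __init__(self, agent):
        self._agent = dict(agent)

    def read(self):
        return dict(self._agent)

    def update(self, version=None, **fields):
        if version is not None and version != self._agent["version"]:
            raise VersionConflict(f"agent is no longer at version {version}")
        # Only an actual change creates a new version.
        if any(self._agent.get(key) != value for key, value in fields.items()):
            self._agent.update(fields)
            self._agent["version"] += 1
        return self.read()


def update_with_retry(store, change, attempts=3):
    """Reread the agent and recompute the change after each conflict."""
    for _ in range(attempts):
        agent = store.read()
        try:
            return store.update(version=agent["version"], **change(agent))
        except VersionConflict:
            continue
    raise VersionConflict(f"still conflicting after {attempts} attempts")


store = FakeAgentStore({"version": 1, "system": "You are a helpful coding agent."})
versions_read = []


def add_rule(agent):
    versions_read.append(agent["version"])
    if len(versions_read) == 1:
        # Simulate another caller writing between our read and our update.
        store.update(description="Writes and reviews code.")
    return {"system": agent["system"] + " Always write tests."}


result = update_with_retry(store, add_rule)
print(result["version"], versions_read)  # 3 [1, 2]
```

The change is a function of the freshly read agent, so each retry builds on the other caller’s write instead of resending stale values.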

To move an agent off a retiring model, see [When a model is retired](https://platform.claude.com/docs/en/managed-agents/migration#when-a-model-is-retired).

<CodeGroup defaultLanguage="CLI">
  ```bash cURL
  curl -fsSL "https://api.anthropic.com/v1/agents/$AGENT_ID" \
    -H "x-api-key: $ANTHROPIC_API_KEY" \
    -H "anthropic-version: 2026-10-21" \
    -H "anthropic-beta: managed-agents-2026-04-01" \
    -H "content-type: application/json" \
    -d '{
      "version": '"$AGENT_VERSION"',
      "system": "You are a helpful coding agent. Always write tests."
    }'
  ```

  <CodeGroupItem>
    ```bash CLI
    ant apply coding-assistant.md
    ```

    <File filename="coding-assistant.md">
      ```markdown
      ---
      name: Coding Assistant
      model: claude-opus-5-6
      tools:
        - type: agent_toolset_20260401
      ---

      You are a helpful coding agent. Always write tests.
      ```
    </File>

    Edit the agent’s file and run `ant apply` again. The command supplies `version` for you.
  </CodeGroupItem>

  ```python Python
  updated_agent = client.beta.agents.update(
      agent.id,
      version=agent.version,
      system="You are a helpful coding agent. Always write tests.",
  )

  print(f"New version: {updated_agent.version}")
  ```

  ```typescript TypeScript
  const updatedAgent = await client.beta.agents.update(agent.id, {
    version: agent.version,
    system: "You are a helpful coding agent. Always write tests."
  });

  console.log(`New version: ${updatedAgent.version}`);
  ```

  ```csharp C#
  var updatedAgent = await client.Beta.Agents.Update(agent.ID, new()
  {
      Version = agent.Version,
      System = "You are a helpful coding agent. Always write tests.",
  });

  Console.WriteLine($"New version: {updatedAgent.Version}");
  ```

  ```go Go
  updatedAgent, err := client.Beta.Agents.Update(ctx, agent.ID, anthropic.BetaAgentUpdateParams{
  	Version: anthropic.Int(agent.Version),
  	System:  anthropic.String("You are a helpful coding agent. Always write tests."),
  })
  if err != nil {
  	panic(err)
  }

  fmt.Printf("New version: %d\n", updatedAgent.Version)
  ```

  ```java Java
  var updatedAgent = client.beta().agents().update(
      agent.id(),
      AgentUpdateParams.builder()
          .version(agent.version())
          .system("You are a helpful coding agent. Always write tests.")
          .build()
  );

  IO.println("New version: " + updatedAgent.version());
  ```

  ```php PHP
  $updatedAgent = $client->beta->agents->update(
      $agent->id,
      version: $agent->version,
      system: 'You are a helpful coding agent. Always write tests.',
  );

  echo "New version: {$updatedAgent->version}\n";
  ```

  ```ruby Ruby
  updated_agent = client.beta.agents.update(
    agent.id,
    version: agent.version,
    system_: "You are a helpful coding agent. Always write tests."
  )

  puts "New version: #{updated_agent.version}"
  ```

  ```rust Rust
  let params = AgentUpdateParams::new(&agent.id)
      .version(agent.version)
      .system("You are a helpful coding agent. Always write tests.");
  let updated_agent = client.beta().agents().update(params).await?;

  println!("New version: {}", updated_agent.version);
  ```

  ```hcl Terraform
  resource "anthropic_beta_agent" "coding_assistant" {
    name   = "Coding Assistant"
    model  = { id = "claude-opus-5-6" }
    system = "You are a helpful coding agent. Always write tests."
    tools = [
      { agent_toolset_20260401 = {} },
    ]
  }
  ```
</CodeGroup>

The preceding example supplies `version` (csharp, go: `Version`), so the update applies only if the agent is still at that version. To apply an update unconditionally, omit `version` from the request:

<CodeGroup>
  ```bash cURL
  curl -fsSL "https://api.anthropic.com/v1/agents/$AGENT_ID" \
    -H "x-api-key: $ANTHROPIC_API_KEY" \
    -H "anthropic-version: 2026-10-21" \
    -H "anthropic-beta: managed-agents-2026-04-01" \
    -H "content-type: application/json" \
    -d '{
      "description": "Writes and reviews code."
    }'
  ```

  ```bash CLI
  ant beta:agents update \
    --agent-id "$AGENT_ID" \
    --description "Writes and reviews code."
  ```

  ```python Python
  unconditional_agent = client.beta.agents.update(
      agent.id,
      description="Writes and reviews code.",
  )

  print(f"New version: {unconditional_agent.version}")
  ```

  ```typescript TypeScript
  const unconditionalAgent = await client.beta.agents.update(agent.id, {
    description: "Writes and reviews code."
  });

  console.log(`New version: ${unconditionalAgent.version}`);
  ```

  ```csharp C#
  var unconditionalAgent = await client.Beta.Agents.Update(agent.ID, new()
  {
      Description = "Writes and reviews code.",
  });

  Console.WriteLine($"New version: {unconditionalAgent.Version}");
  ```

  ```go Go
  unconditionalAgent, err := client.Beta.Agents.Update(ctx, agent.ID, anthropic.BetaAgentUpdateParams{
  	Description: anthropic.String("Writes and reviews code."),
  })
  if err != nil {
  	panic(err)
  }

  fmt.Printf("New version: %d\n", unconditionalAgent.Version)
  ```

  ```java Java
  var unconditionalAgent = client.beta().agents().update(
      agent.id(),
      AgentUpdateParams.builder()
          .description("Writes and reviews code.")
          .build()
  );

  IO.println("New version: " + unconditionalAgent.version());
  ```

  ```php PHP
  $unconditionalAgent = $client->beta->agents->update(
      $agent->id,
      description: 'Writes and reviews code.',
  );

  echo "New version: {$unconditionalAgent->version}\n";
  ```

  ```ruby Ruby
  unconditional_agent = client.beta.agents.update(
    agent.id,
    description: "Writes and reviews code."
  )

  puts "New version: #{unconditional_agent.version}"
  ```

  ```rust Rust
  let params = AgentUpdateParams::new(&agent.id).description("Writes and reviews code.");
  let unconditional_agent = client.beta().agents().update(params).await?;

  println!("New version: {}", unconditional_agent.version);
  ```
</CodeGroup>

### Update semantics

* **`version` (csharp, go: `Version`)** is optional and must be at least 1 when supplied:

  * When supplied, it must match the agent’s current version. If it doesn’t, the request returns a 409, even when the fields you send already match the stored values. Reread the agent and retry.
  * When omitted, the update applies unconditionally. If two concurrent updates set the same field or `metadata` (csharp, go: `Metadata`) key, the later value is kept, with no error to either caller.

  When too many writes reach the agent at once, a request can fail with a 429 error. Supplying `version` is the recommended default for interactive callers. Omitting it fits declarative apply loops where the loop owns the agent, such as a CI job that syncs checked-in agent definitions.

* **Omitted fields are preserved.** You only need to include the fields you want to change.

* **`model` (csharp, go: `Model`), `system` (csharp, go: `System`; ruby: `system_`), `name` (csharp, go: `Name`), and `description` (csharp, go: `Description`)** are replaced with the new value. To clear `system` or `description`, pass `null` (python: `None`; ruby: `nil`; java: `Optional.empty()`; go: `param.Null[string]()`; php: `requestOptions: ['extraBodyParams' => ['system' => null, 'description' => null]]`; rust: `Nullable::Null`). Every agent needs a `model` and a `name`, so those two can’t be cleared.

  When you supply `model`, it replaces the stored object as a whole, so `model` fields that you omit aren’t kept. For example, supplying `model` without `inference_geo` (java, php: `inferenceGeo`; csharp, go: `InferenceGeo`) clears the agent’s inference geo pin. The one exception to this rule is `effort` (csharp, go: `Effort`). If the model `id` (csharp, go: `ID`) is unchanged, omitting `effort` leaves the stored effort level unchanged. If you change the model `id`, an omitted `effort` resets to the new model’s default.

* **Array fields** (`tools` (csharp, go: `Tools`), `mcp_servers` (java, php: `mcpServers`; csharp: `McpServers`; go: `MCPServers`), `skills` (csharp, go: `Skills`)) take the new array, which fully replaces the stored one. To clear an array field entirely, pass an empty array or `null`. For example, to clear `tools`, pass `null` (python: `None`; ruby: `nil`; java: `Optional.empty()`; go: `param.NullSlice[[]anthropic.BetaAgentUpdateParamsToolUnion]()`; php: `requestOptions: ['extraBodyParams' => ['tools' => null]]`; rust: `Nullable::Null`). When you update an agent or session, include each custom tool’s `permission_policy` (java, php: `permissionPolicy`; csharp, go: `PermissionPolicy`), or the policy reverts to `always_allow`. If you send back tools that you read from the API, check that the request still includes that field.

* **`multiagent` (csharp, go: `Multiagent`)** updates merge or replace, depending on the type:

  * When the stored block and the update both use the `multiagent_20261001` type, the update is merged into the stored block. A setting that you omit keeps its stored value, both at the top of the block and inside `subagents` (csharp, go: `Subagents`) or `workflows` (csharp, go: `Workflows`). A `predefined_agents` (java, php: `predefinedAgents`; csharp, go: `PredefinedAgents`) list that you send replaces the stored list. A setting that you send with a new `type`, such as `{"type": "disabled"}`, replaces the stored setting. Fields that it omits take their defaults.
  * If the stored block or the update uses the [`coordinator` type](https://platform.claude.com/docs/en/managed-agents/multiagent-orchestration#move-from-the-coordinator-type), the update replaces the stored block as a whole. Settings that it omits take their defaults.

  To clear the whole block, pass `"multiagent": null` (python: `multiagent=None`; typescript: `multiagent: null`; ruby: `multiagent: nil`; go: `Multiagent: param.NullStruct[anthropic.BetaManagedAgentsMultiagentParamsUnion]()`; java: `.multiagent(Optional.empty())`; csharp: `Multiagent = null`; php: `requestOptions: ['extraBodyParams' => ['multiagent' => null]]`; rust: `.multiagent(Nullable::Null)`). To reset one setting to its default, set it to `null` inside the block. For example, setting `workflows` (csharp, go: `Workflows`) to `null` turns dynamic workflows on, because that is its default. See [Turn on dynamic workflows](https://platform.claude.com/docs/en/managed-agents/multiagent-orchestration#turn-on-dynamic-workflows).

* **Metadata** is merged at the key level. Keys you provide are added or updated. Keys you omit are preserved. To delete a specific key, set its value to `null`.

* **No-op detection.** If the update produces no change relative to the current version, no new version is created and the existing version is returned.

* **Other agents’ `predefined_agents` (java, php: `predefinedAgents`; csharp, go: `PredefinedAgents`) lists are not updated.** Updating this agent doesn’t change any agent that lists it in the `predefined_agents` list of `subagents` (csharp, go: `Subagents`) or `workflows` (csharp, go: `Workflows`). The listing agent keeps referencing the same version of this agent. That version is set when the listing agent is created, and again whenever an update to the listing agent includes that list. A reference that omits `version` (csharp, go: `Version`) is set to the latest version at that moment and doesn’t follow later versions. To delegate to the new version, [update the agent that lists it](https://platform.claude.com/docs/en/managed-agents/multiagent-orchestration#list-the-subagents) so that the list references the new version.
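
The field rules in this list can be sketched as a local function, which may help you predict what an update does. This is a simplified model, not the API’s implementation. `apply_update`, `merge_multiagent`, and the `default_effort` callback are hypothetical. The sketch assumes that an absent key stands for a default value, and it skips the `version` check.

```python
import copy

ARRAY_FIELDS = ("tools", "mcp_servers", "skills")
MERGE_TYPE = "multiagent_20261001"


def merge_multiagent(stored, update):
    """Hypothetical model; an absent key stands for the default value (assumption)."""
    if update is None:
        return None
    if not (stored and stored["type"] == MERGE_TYPE == update["type"]):
        # Any other combination replaces the block as a whole.
        return {key: value for key, value in update.items() if value is not None}
    merged = dict(stored)
    for key, setting in update.items():
        old = merged.get(key)
        if setting is None:
            merged.pop(key, None)  # null resets the setting to its default
        elif (isinstance(setting, dict) and isinstance(old, dict)
              and setting.get("type", old.get("type")) == old.get("type")):
            # Same type: merge one level down; a list such as predefined_agents is replaced.
            combined = {**old, **setting}
            merged[key] = {k: v for k, v in combined.items() if v is not None}
        else:
            merged[key] = setting  # a new type replaces the stored setting
    return merged


def apply_update(stored, update, default_effort):
    """Hypothetical model of the update rules; omitted fields are preserved."""
    new = copy.deepcopy(stored)
    for field, value in copy.deepcopy(update).items():
        if field in ("model", "name") and value is None:
            raise ValueError(f"{field} can't be cleared")
        if field == "model":
            model = {"id": value} if isinstance(value, str) else value
            if "effort" not in model:
                same_id = model["id"] == new["model"]["id"]
                model["effort"] = (new["model"]["effort"] if same_id
                                   else default_effort(model["id"]))
            new["model"] = model
        elif field == "metadata":
            for key, item in value.items():
                if item is None:
                    new["metadata"].pop(key, None)
                else:
                    new["metadata"][key] = item
        elif field == "multiagent":
            new[field] = merge_multiagent(new[field], value)
        elif field in ARRAY_FIELDS:
            new[field] = value or []  # null and [] both clear the array
        else:
            new[field] = value
    if new != stored:  # no-op detection: only a change creates a version
        new["version"] += 1
    return new


stored = {
    "name": "Code Reviewer",
    "model": {"id": "claude-opus-5-6", "effort": {"type": "high"}},
    "description": "Writes and reviews code.",
    "tools": [{"type": "agent_toolset_20260401"}],
    "metadata": {"owner": "docs", "team": "example"},
    "multiagent": {"type": MERGE_TYPE, "workflows": {"type": "disabled"}},
    "version": 1,
}
update = {
    "metadata": {"team": None},
    "multiagent": {"type": MERGE_TYPE, "workflows": None},
}
result = apply_update(stored, update, lambda model_id: {"type": "medium"})
print(result["metadata"], result["multiagent"], result["version"])
# {'owner': 'docs'} {'type': 'multiagent_20261001'} 2
```

Applying the same update to `result` changes nothing, so the version stays at 2.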

The following update clears the description, deletes the `team` key from `metadata` (csharp, go: `Metadata`), and sets `workflows` (csharp, go: `Workflows`) to `null`, which turns dynamic workflows on:

<CodeGroup defaultLanguage="CLI">
  ```bash cURL
  curl -fsSL "https://api.anthropic.com/v1/agents/$AGENT_ID" \
    -H "x-api-key: $ANTHROPIC_API_KEY" \
    -H "anthropic-version: 2026-10-21" \
    -H "anthropic-beta: managed-agents-2026-04-01" \
    -H "content-type: application/json" \
    -d '{
      "description": null,
      "metadata": {"team": null},
      "multiagent": {"type": "multiagent_20261001", "workflows": null}
    }'
  ```

  <CodeGroupItem>
    ```bash CLI
    ant apply code-reviewer.md
    ```

    <File filename="code-reviewer.md">
      ```markdown
      ---
      name: Code Reviewer
      model: claude-opus-5-6
      tools:
        - type: agent_toolset_20260401
      metadata:
        owner: docs
      multiagent:
        type: multiagent_20261001
        workflows: null
      ---

      You are a helpful coding agent.
      ```
    </File>

    The stored agent has a `description` and a `team` key in `metadata`, but the file doesn’t, so `ant apply` sends `null` for them. `multiagent` is different: for a setting missing from inside it, `ant apply` sends nothing, so the API keeps the stored value. To reset `workflows`, the file sets it to `null`.
  </CodeGroupItem>

  ```python Python
  cleared_agent = client.beta.agents.update(
      agent.id,
      description=None,
      metadata={"team": None},
      multiagent={"type": "multiagent_20261001", "workflows": None},
  )

  print(f"Description: {cleared_agent.description}")
  ```

  ```typescript TypeScript
  const clearedAgent = await client.beta.agents.update(agent.id, {
    description: null,
    metadata: { team: null },
    multiagent: { type: "multiagent_20261001", workflows: null }
  });

  console.log(`Description: ${clearedAgent.description}`);
  ```

  ```csharp C#
  var clearedAgent = await client.Beta.Agents.Update(agent.ID, new()
  {
      Description = null,
      Metadata = new Dictionary<string, string?> { ["team"] = null },
      Multiagent = new BetaManagedAgentsMultiagent20261001Params { Workflows = null },
  });

  Console.WriteLine($"Description: {clearedAgent.Description}");
  ```

  ```go Go
  // Metadata is a map[string]string, so send the null for team as a request option.
  clearedAgent, err := client.Beta.Agents.Update(ctx, agent.ID, anthropic.BetaAgentUpdateParams{
  	Description: param.Null[string](),
  	Multiagent: anthropic.BetaManagedAgentsMultiagentParamsUnion{
  		OfMultiagent20261001: &anthropic.BetaManagedAgentsMultiagent20261001Params{
  			Workflows: param.NullStruct[anthropic.BetaManagedAgentsMultiagentWorkflowsParamsUnion](),
  		},
  	},
  }, option.WithJSONSet("metadata.team", nil))
  if err != nil {
  	panic(err)
  }

  fmt.Printf("Description: %q\n", clearedAgent.Description)
  ```

  ```java Java
  var clearedAgent = client.beta().agents().update(
      agent.id(),
      AgentUpdateParams.builder()
          .description(Optional.empty())
          .metadata(
              AgentUpdateParams.Metadata.builder()
                  .putAdditionalProperty("team", JsonValue.from(null))
                  .build()
          )
          .multiagent(
              BetaManagedAgentsMultiagent20261001Params.builder()
                  .workflows(Optional.empty())
                  .build()
          )
          .build()
  );

  IO.println("Description: " + clearedAgent.description().orElse(null));
  ```

  ```php PHP
  // update() drops null arguments, so pass the nulls in extraBodyParams.
  $clearedAgent = $client->beta->agents->update(
      $agent->id,
      requestOptions: [
          'extraBodyParams' => [
              'description' => null,
              'metadata' => ['team' => null],
              'multiagent' => ['type' => 'multiagent_20261001', 'workflows' => null],
          ],
      ],
  );

  echo 'Description: ' . json_encode($clearedAgent->description) . "\n";
  ```

  ```ruby Ruby
  cleared_agent = client.beta.agents.update(
    agent.id,
    description: nil,
    metadata: {team: nil},
    multiagent: {type: :multiagent_20261001, workflows: nil}
  )

  puts "Description: #{cleared_agent.description.inspect}"
  ```

  ```rust Rust
  let params = AgentUpdateParams::new(&agent.id)
      .description(Nullable::Null)
      .metadata([("team", None)])
      .multiagent(BetaManagedAgentsMultiagent20261001Params::new().workflows(Nullable::Null));
  let cleared_agent = client.beta().agents().update(params).await?;

  println!("Description: {:?}", cleared_agent.description);
  ```
</CodeGroup>
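
If you manage agent configuration from your own files, you can derive the nulls the same way the CLI example describes. This is a rough sketch of that rule, not the `ant apply` implementation: the `build_update` helper and the stored values are hypothetical, it covers only `description`, `metadata`, and `multiagent`, and it assumes that resending unchanged fields is acceptable.

```python
import json


def build_update(stored: dict, desired: dict) -> dict:
    """Hypothetical helper: build an update body from stored and desired config."""
    # Start from the desired fields. `multiagent` is copied as written, so a
    # setting omitted from it isn't sent at all.
    body = dict(desired)

    # A stored description that the desired config omits is cleared with null.
    if "description" not in desired and stored.get("description") is not None:
        body["description"] = None

    # Metadata keys that exist only in the stored agent are deleted with null.
    stored_meta = stored.get("metadata") or {}
    desired_meta = desired.get("metadata") or {}
    removed = {key: None for key in stored_meta if key not in desired_meta}
    if desired_meta or removed:
        body["metadata"] = {**desired_meta, **removed}
    return body


# Hypothetical stored values.
stored = {
    "description": "Reviews code",
    "metadata": {"owner": "docs", "team": "platform"},
}
desired = {
    "metadata": {"owner": "docs"},
    # The explicit None is what resets `workflows`.
    "multiagent": {"type": "multiagent_20261001", "workflows": None},
}

body = build_update(stored, desired)
print(json.dumps(body["metadata"]))  # {"owner": "docs", "team": null}
```

`json.dumps` serializes `None` as `null`, so the body keeps the distinction between a field that is cleared and a field that is left out.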

## Agent lifecycle

| Operation | Behavior |
| ----- | ----- |
| **Update** | Generates a new agent version when the configuration changes. |
| **List versions** | Returns the full version history so you can track changes over time. |
| **Archive** | Makes the agent read-only. New sessions cannot reference it, but existing sessions continue to run. |
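
The three operations in the table can be sketched as a small in-memory model. The `AgentModel` class is hypothetical and not part of the SDK. Versions are numbered from 1, omitted fields are preserved, and an update to an archived agent fails (the exception type is a stand-in for the API error). The sketch leaves out the merge rules for `metadata` and `multiagent`.

```python
from dataclasses import dataclass


@dataclass
class AgentModel:
    """Hypothetical model of the agent lifecycle, not an SDK class."""

    versions: list[dict]  # Version history, oldest first (version 1 first).
    archived: bool = False

    def update(self, changes: dict) -> int:
        if self.archived:
            # Stand-in error type: the API reports its own error.
            raise PermissionError("archived agents are read-only")
        merged = {**self.versions[-1], **changes}
        # A new version is added only when the configuration changes.
        if merged != self.versions[-1]:
            self.versions.append(merged)
        return len(self.versions)

    def archive(self) -> None:
        self.archived = True

    def accepts_new_sessions(self) -> bool:
        return not self.archived


agent = AgentModel(versions=[{"name": "Code Reviewer", "model": "claude-opus-5-6"}])
unchanged = agent.update({"name": "Code Reviewer"})
changed = agent.update({"description": "Reviews code"})
print(unchanged, changed)  # 1 2

agent.archive()
print(agent.accepts_new_sessions())  # False
```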

### List versions

Fetch the full version history to track how an agent has changed over time. Results are paginated: a single HTTP request returns one page, while the SDK examples iterate over every page for you.

<CodeGroup>
  ```bash cURL
  curl -fsSL "https://api.anthropic.com/v1/agents/$AGENT_ID/versions" \
    -H "x-api-key: $ANTHROPIC_API_KEY" \
    -H "anthropic-version: 2026-10-21" \
    -H "anthropic-beta: managed-agents-2026-04-01"
  ```

  ```bash CLI
  ant beta:agents:versions list --agent-id "$AGENT_ID"
  ```

  ```python Python
  for version in client.beta.agents.versions.list(agent.id):
      print(f"Version {version.version}: {version.updated_at.isoformat()}")
  ```

  ```typescript TypeScript
  for await (const version of client.beta.agents.versions.list(agent.id)) {
    console.log(`Version ${version.version}: ${version.updated_at}`);
  }
  ```

  ```csharp C#
  var versions = await client.Beta.Agents.Versions.List(agent.ID);
  await foreach (var version in versions.Paginate())
  {
      Console.WriteLine($"Version {version.Version}: {version.UpdatedAt:O}");
  }
  ```

  ```go Go
  iter := client.Beta.Agents.Versions.ListAutoPaging(ctx, agent.ID, anthropic.BetaAgentVersionListParams{})
  for iter.Next() {
  	version := iter.Current()
  	fmt.Printf("Version %d: %s\n", version.Version, version.UpdatedAt.Format(time.RFC3339))
  }
  if err := iter.Err(); err != nil {
  	panic(err)
  }
  ```

  ```java Java
  for (var version : client.beta().agents().versions().list(agent.id()).autoPager()) {
      IO.println("Version " + version.version() + ": " + version.updatedAt());
  }
  ```

  ```php PHP
  foreach ($client->beta->agents->versions->list($agent->id)->pagingEachItem() as $version) {
      echo "Version {$version->version}: {$version->updatedAt->format(\DateTimeInterface::ATOM)}\n";
  }
  ```

  ```ruby Ruby
  client.beta.agents.versions.list(agent.id).auto_paging_each do |agent_version|
    puts "Version #{agent_version.version}: #{agent_version.updated_at.iso8601}"
  end
  ```

  ```rust Rust
  let mut versions = client
      .beta()
      .agents()
      .versions()
      .list(&agent.id)
      .auto_pager();
  while let Some(version) = versions.try_next().await? {
      println!("Version {}: {}", version.version, version.updated_at);
  }
  ```
</CodeGroup>

### Archive an agent

Archiving makes the agent read-only and cannot be undone. Existing sessions continue to run, but new sessions cannot reference the agent. The response sets `archived_at` (java, php: `archivedAt`; csharp, go: `ArchivedAt`) to the archive timestamp.

<CodeGroup>
  ```bash cURL
  curl -fsSL -X POST "https://api.anthropic.com/v1/agents/$AGENT_ID/archive" \
    -H "x-api-key: $ANTHROPIC_API_KEY" \
    -H "anthropic-version: 2026-10-21" \
    -H "anthropic-beta: managed-agents-2026-04-01"
  ```

  ```bash CLI
  ant beta:agents archive --agent-id "$AGENT_ID"
  ```

  ```python Python
  archived = client.beta.agents.archive(agent.id)

  print(f"Archived at: {archived.archived_at.isoformat()}")
  ```

  ```typescript TypeScript
  const archived = await client.beta.agents.archive(agent.id);
  console.log(`Archived at: ${archived.archived_at}`);
  ```

  ```csharp C#
  var archived = await client.Beta.Agents.Archive(agent.ID);
  Console.WriteLine($"Archived at: {archived.ArchivedAt:O}");
  ```

  ```go Go
  archived, err := client.Beta.Agents.Archive(ctx, agent.ID, anthropic.BetaAgentArchiveParams{})
  if err != nil {
  	panic(err)
  }
  fmt.Printf("Archived at: %s\n", archived.ArchivedAt.Format(time.RFC3339))
  ```

  ```java Java
  var archived = client.beta().agents().archive(agent.id());
  IO.println("Archived at: " + archived.archivedAt().orElseThrow());
  ```

  ```php PHP
  $archived = $client->beta->agents->archive($agent->id);

  echo "Archived at: {$archived->archivedAt->format(\DateTimeInterface::ATOM)}\n";
  ```

  ```ruby Ruby
  archived = client.beta.agents.archive(agent.id)
  puts "Archived at: #{archived.archived_at.iso8601}"
  ```

  ```rust Rust
  let archived = client.beta().agents().archive(&agent.id).await?;

  if let Some(archived_at) = archived.archived_at {
      println!("Archived at: {archived_at}");
  }
  ```
</CodeGroup>
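
Because new sessions cannot reference an archived agent, you might check `archived_at` before starting one. This is a minimal sketch that relies on `archived_at` being `null` for an agent that hasn’t been archived. The `require_active` helper, the agent IDs, and the timestamp are hypothetical.

```python
def require_active(agent: dict) -> str:
    """Hypothetical guard: return the agent ID, or fail if it's archived."""
    # `archived_at` is null until the agent is archived.
    archived_at = agent.get("archived_at")
    if archived_at is not None:
        raise ValueError(f"agent {agent['id']} was archived at {archived_at}")
    return agent["id"]


# Hypothetical agent records, shaped like parsed JSON responses.
active = {"id": "agent_active", "archived_at": None}
retired = {"id": "agent_retired", "archived_at": "2026-06-01T00:00:00Z"}

print(require_active(active))  # agent_active

try:
    require_active(retired)
except ValueError as error:
    print(error)  # agent agent_retired was archived at 2026-06-01T00:00:00Z
```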

## Next steps

<CardGroup cols={2}>
  <Card title="Tools" icon="tool" href="https://platform.claude.com/docs/en/managed-agents/tools">
    Configure the tools available to your agent.
  </Card>

  <Card title="Skills" icon="graduation-cap" href="https://platform.claude.com/docs/en/managed-agents/skills">
    Attach reusable, filesystem-based expertise to your agent for domain-specific workflows.
  </Card>

  <Card title="Start a session" icon="play" href="https://platform.claude.com/docs/en/managed-agents/sessions">
    Create a session to start running tasks with your agent.
  </Card>

  <Card title="Reference" icon="book" href="https://platform.claude.com/docs/en/managed-agents/reference">
    Event types, self-hosted worker CLI flags, supported MCP server types, rate limits, and branding guidelines for Claude Managed Agents.
  </Card>
</CardGroup>

## Availability

Agent configurations are in beta on every model.

### API support

#### Claude API, [Amazon Bedrock](https://platform.claude.com/docs/en/build-with-claude/claude-in-amazon-bedrock), [Claude Platform on AWS](https://platform.claude.com/docs/en/build-with-claude/claude-platform-on-aws), [Claude Models on Google Cloud (Anthropic managed)](https://platform.claude.com/docs/en/build-with-claude/claude-models-on-google-cloud/anthropic-managed)

| API | Status | Models |
| ----- | ----- | ----- |
| [Managed Agents](https://platform.claude.com/docs/en/managed-agents/overview) | Beta | [All models](https://platform.claude.com/docs/en/models/overview) |

### Required beta headers

[Beta headers overview](https://platform.claude.com/docs/en/api/beta-headers)

Beta headers give you access to experimental features and new model capabilities before they become part of the standard API.

* `managed-agents-2026-04-01`
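
If you call the API without an SDK, the value goes in the `anthropic-beta` header, as in the cURL examples on this page. This sketch only builds a request with the Python standard library and doesn’t send it. The `agents_request` helper and the `agent_example` ID are hypothetical.

```python
import os
import urllib.request


def agents_request(path: str, method: str = "GET") -> urllib.request.Request:
    """Hypothetical helper: build a request with the headers from the cURL examples."""
    headers = {
        # Falls back to an empty key so the request can be built offline.
        "x-api-key": os.environ.get("ANTHROPIC_API_KEY", ""),
        "anthropic-version": "2026-10-21",
        "anthropic-beta": "managed-agents-2026-04-01",
    }
    url = f"https://api.anthropic.com{path}"
    return urllib.request.Request(url, headers=headers, method=method)


# `agent_example` is a placeholder agent ID.
request = agents_request("/v1/agents/agent_example/versions")

# urllib stores header names with only the first letter capitalized.
print(request.get_header("Anthropic-beta"))  # managed-agents-2026-04-01
```

To send the request, pass it to `urllib.request.urlopen` with a real agent ID and API key.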

### Data handling

[Data handling overview](https://platform.claude.com/docs/en/manage-claude/api-and-data-retention#feature-eligibility)

| Item | Zero data retention | HIPAA |
| ----- | ----- | ----- |
| Status | Not eligible | Not eligible |
| Details | Not eligible for ZDR, except for self-hosted Managed Agents under Legacy ZDR. Sessions are stateful resources; transcripts persist until you delete them. [Learn more](https://platform.claude.com/docs/en/managed-agents/self-hosted-data-and-access#how-long-data-is-kept) | Not eligible for HIPAA. Applies to all Managed Agents sub-features. |

Applicable endpoints:

* `/v1/agents`
* `/v1/sessions`
* `/v1/environments`