---
title: MCP connector
url: https://platform.claude.com/docs/en/managed-agents/mcp-connector
description: Connect MCP servers to your agents for access to external tools and data sources.
featureMetadata:
  topic:
    title: Managed Agents
    url: https://platform.claude.com/docs/en/managed-agents/overview
  status: beta
  betaHeader: managed-agents-2026-04-01
  zdr:
    eligibility: not-eligible
    note: Not eligible for ZDR, except for self-hosted Managed Agents under Legacy ZDR. Sessions are stateful resources; transcripts persist until you delete them.
  supportedModels:
    - claude-fable-5-2
    - claude-mythos-5-2
    - claude-fable-5-1
    - claude-mythos-5-1
    - claude-fable-5
    - claude-mythos-5
    - claude-mythos-preview
    - claude-opus-5-6
    - claude-opus-5-5
    - claude-opus-5
    - claude-sonnet-5-6
    - claude-sonnet-5-5
    - claude-sonnet-5
    - claude-haiku-5-5
    - claude-haiku-4-5-20251001
    - claude-opus-4-8
    - claude-opus-4-7
    - claude-opus-4-6
    - claude-sonnet-4-6
    - claude-opus-4-5-20251101
  supportedPlatforms:
    Claude API: beta
    Amazon Bedrock: beta
    Claude Platform on AWS: beta
    Claude Models on Google Cloud (Anthropic managed): beta
---

Claude Managed Agents can connect your agents to [Model Context Protocol (MCP)](https://modelcontextprotocol.io) servers, which give an agent access to external tools, data sources, and services through a standardized protocol.

MCP configuration is split across two steps:

1. **Agent creation** declares which MCP servers the agent connects to, by name and URL.
2. **Session creation** supplies authentication for those servers by referencing a preregistered vault (see [Authenticate with vaults](https://platform.claude.com/docs/en/managed-agents/vaults)).

This separation keeps secrets out of reusable agent definitions while letting each session authenticate with its own credentials.

On Amazon Bedrock, AgentCore Gateways replace server URLs and the default permission policy differs, so read [Claude Managed Agents for Amazon Bedrock](https://platform.claude.com/docs/en/managed-agents/amazon-bedrock#what-differs-from-the-other-guides) first.

## Declare MCP servers on the agent

Specify MCP servers in the `mcp_servers` (java, php: `mcpServers`; csharp: `McpServers`; go: `MCPServers`) array when creating an agent. Each server has a `type` (csharp, go: `Type`) of `url`, a unique `name` (csharp, go: `Name`), and a `url` (csharp: `Url`; go: `URL`). You don’t provide authentication tokens at this stage.

Each declared server also needs a matching `mcp_toolset` entry in the `tools` (csharp, go: `Tools`) array. The toolset’s `mcp_server_name` (java, php: `mcpServerName`; csharp: `McpServerName`; go: `MCPServerName`) must match the server’s `name` (csharp, go: `Name`).

<CodeGroup defaultLanguage="CLI">
  ```bash cURL
  curl -sS --fail-with-body https://api.anthropic.com/v1/agents \
    -H "x-api-key: $ANTHROPIC_API_KEY" \
    -H "anthropic-version: 2026-10-21" \
    -H "anthropic-beta: managed-agents-2026-04-01" \
    -H "content-type: application/json" \
    -d '{
      "name": "GitHub Assistant",
      "model": "claude-opus-5-6",
      "mcp_servers": [
        {
          "type": "url",
          "name": "github",
          "url": "https://api.githubcopilot.com/mcp/"
        }
      ],
      "tools": [
        {"type": "agent_toolset_20260401"},
        {"type": "mcp_toolset", "mcp_server_name": "github"}
      ]
    }'
  ```

  <CodeGroupItem>
    ```bash CLI
    ant apply github-assistant.md
    ```

    <File filename="github-assistant.md">
      ```markdown
      ---
      name: GitHub Assistant
      model: claude-opus-5-6
      mcp_servers:
        - type: url
          name: github
          url: https://api.githubcopilot.com/mcp/
      tools:
        - type: agent_toolset_20260401
        - type: mcp_toolset
          mcp_server_name: github
      ---
      ```
    </File>
  </CodeGroupItem>

  ```python Python
  agent = client.beta.agents.create(
      name="GitHub Assistant",
      model="claude-opus-5-6",
      mcp_servers=[
          {
              "type": "url",
              "name": "github",
              "url": "https://api.githubcopilot.com/mcp/",
          },
      ],
      tools=[
          {"type": "agent_toolset_20260401"},
          {"type": "mcp_toolset", "mcp_server_name": "github"},
      ],
  )
  ```

  ```typescript TypeScript
  const agent = await client.beta.agents.create({
    name: "GitHub Assistant",
    model: "claude-opus-5-6",
    mcp_servers: [
      {
        type: "url",
        name: "github",
        url: "https://api.githubcopilot.com/mcp/"
      }
    ],
    tools: [
      { type: "agent_toolset_20260401" },
      { type: "mcp_toolset", mcp_server_name: "github" }
    ]
  });
  ```

  ```csharp C#
  var agent = await client.Beta.Agents.Create(new()
  {
      Name = "GitHub Assistant",
      Model = BetaManagedAgentsModel.ClaudeOpus5_6,
      McpServers =
      [
          new() { Name = "github", Url = "https://api.githubcopilot.com/mcp/" },
      ],
      Tools =
      [
          new BetaManagedAgentsAgentToolset20260401Params(),
          new BetaManagedAgentsMcpToolsetParams { McpServerName = "github" },
      ],
  });
  ```

  ```go Go
  agent, err := client.Beta.Agents.New(ctx, anthropic.BetaAgentNewParams{
  	Name: "GitHub Assistant",
  	Model: anthropic.BetaManagedAgentsModelConfigParams{
  		ID: anthropic.BetaManagedAgentsModelClaudeOpus5_6,
  	},
  	MCPServers: []anthropic.BetaManagedAgentsURLMCPServerParams{{
  		Name: "github",
  		URL:  "https://api.githubcopilot.com/mcp/",
  	}},
  	Tools: []anthropic.BetaAgentNewParamsToolUnion{
  		{
  			OfAgentToolset20260401: &anthropic.BetaManagedAgentsAgentToolset20260401Params{},
  		},
  		{
  			OfMCPToolset: &anthropic.BetaManagedAgentsMCPToolsetParams{
  				MCPServerName: "github",
  			},
  		},
  	},
  })
  if err != nil {
  	panic(err)
  }
  ```

  ```java Java
  var agent = client.beta().agents().create(
      AgentCreateParams.builder()
          .name("GitHub Assistant")
          .model(BetaManagedAgentsModel.CLAUDE_OPUS_5_6)
          .addMcpServer(
              BetaManagedAgentsUrlMcpServerParams.builder()
                  .name("github")
                  .url("https://api.githubcopilot.com/mcp/")
                  .build()
          )
          .addTool(BetaManagedAgentsAgentToolset20260401Params.builder().build())
          .addTool(
              BetaManagedAgentsMcpToolsetParams.builder()
                  .mcpServerName("github")
                  .build()
          )
          .build()
  );
  ```

  ```php PHP
  $agent = $client->beta->agents->create(
      name: 'GitHub Assistant',
      model: BetaManagedAgentsModel::CLAUDE_OPUS_5_6,
      mcpServers: [
          BetaManagedAgentsURLMCPServerParams::with(
              name: 'github',
              url: 'https://api.githubcopilot.com/mcp/',
          ),
      ],
      tools: [
          BetaManagedAgentsAgentToolset20260401Params::with(),
          BetaManagedAgentsMCPToolsetParams::with(
              mcpServerName: 'github',
          ),
      ],
  );
  ```

  ```ruby Ruby
  agent = client.beta.agents.create(
    name: "GitHub Assistant",
    model: "claude-opus-5-6",
    mcp_servers: [
      {
        type: "url",
        name: "github",
        url: "https://api.githubcopilot.com/mcp/"
      }
    ],
    tools: [
      {type: "agent_toolset_20260401"},
      {type: "mcp_toolset", mcp_server_name: "github"}
    ]
  )
  ```

  ```rust Rust
  let server = BetaManagedAgentsUrlMcpServerParams::builder()
      .name("github")
      .url("https://api.githubcopilot.com/mcp/")
      .build();
  let params = AgentCreateParams::builder()
      .name("GitHub Assistant")
      .model(BetaManagedAgentsModel::ClaudeOpus5_6)
      .add_mcp_server(server)
      .add_tool(BetaManagedAgentsAgentToolParams::agent_toolset_20260401())
      .add_tool(BetaManagedAgentsAgentToolParams::mcp_toolset("github"))
      .build();
  let agent = client.beta().agents().create(params).await?;
  ```

  ```hcl Terraform
  resource "anthropic_beta_agent" "github_assistant" {
    name  = "GitHub Assistant"
    model = { id = "claude-opus-5-6" }
    mcp_servers = [
      { url = { name = "github", url = "https://api.githubcopilot.com/mcp/" } },
    ]
    tools = [
      { agent_toolset_20260401 = {} },
      {
        mcp_toolset = {
          mcp_server_name = "github"
        }
      },
    ]
  }
  ```
</CodeGroup>

<Tip>
  The MCP toolset defaults to a permission policy of `always_ask`, which requires user approval before each tool call. See [Permission policies](https://platform.claude.com/docs/en/managed-agents/permission-policies) to configure this behavior.
</Tip>

### `mcp_servers` field reference

Each entry in the `mcp_servers` (java, php: `mcpServers`; csharp: `McpServers`; go: `MCPServers`) array defines one connection.

| Field | Description |
| ----- | ----- |
| `type` (csharp, go: `Type`) | Required. Must be `"url"`. |
| `name` (csharp, go: `Name`) | Required. A unique name for this server within the agent (1–255 characters). Used as the `mcp_server_name` (java, php: `mcpServerName`; csharp: `McpServerName`; go: `MCPServerName`) in the `tools` (csharp, go: `Tools`) array and surfaced on MCP tool events in the [session event stream](https://platform.claude.com/docs/en/managed-agents/events-and-streaming). |
| `url` (csharp: `Url`; go: `URL`) | Required. The endpoint of the remote MCP server (up to 2,048 characters). See [Supported MCP server types](https://platform.claude.com/docs/en/managed-agents/reference#supported-mcp-server-types) for transport requirements. |

Constraints:

* An agent can declare up to 20 MCP servers. Server names must be unique within the array.
* Every `mcp_servers` (java, php: `mcpServers`; csharp: `McpServers`; go: `MCPServers`) entry must be referenced by an `mcp_toolset` in the `tools` (csharp, go: `Tools`) array, and every `mcp_toolset` must reference a declared server. The API rejects agent definitions with unreferenced servers or dangling toolsets.
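
To catch these errors before calling the API, you can check a definition locally. The following is a minimal sketch that applies the field limits and constraints above to the JSON-style dictionaries used in the Python example. The `check_mcp_config` helper, its messages, and the `docs` server are hypothetical and not part of the SDK; the API may enforce additional rules.

```python
# Limits taken from the field reference and constraints above.
MAX_SERVERS = 20
MAX_NAME_LENGTH = 255
MAX_URL_LENGTH = 2048


def check_mcp_config(mcp_servers: list[dict], tools: list[dict]) -> list[str]:
    """Hypothetical helper: return a list of problems (empty if none are found)."""
    problems = []
    if len(mcp_servers) > MAX_SERVERS:
        problems.append(f"too many servers: {len(mcp_servers)}")

    declared = set()
    for server in mcp_servers:
        name = server.get("name", "")
        if server.get("type") != "url":
            problems.append(f"type must be 'url': {name}")
        if not 1 <= len(name) <= MAX_NAME_LENGTH:
            problems.append(f"invalid name length: {len(name)}")
        if not 1 <= len(server.get("url", "")) <= MAX_URL_LENGTH:
            problems.append(f"invalid url length: {name}")
        if name in declared:
            problems.append(f"duplicate server name: {name}")
        declared.add(name)

    # Servers and MCP toolsets must reference each other in both directions.
    referenced = {
        tool.get("mcp_server_name", "")
        for tool in tools
        if tool.get("type") == "mcp_toolset"
    }
    for name in sorted(declared - referenced):
        problems.append(f"unreferenced server: {name}")
    for name in sorted(referenced - declared):
        problems.append(f"dangling toolset: {name}")
    return problems


servers = [
    {"type": "url", "name": "github", "url": "https://api.githubcopilot.com/mcp/"},
    # Hypothetical second server that has no matching toolset.
    {"type": "url", "name": "docs", "url": "https://mcp.example.com/mcp"},
]
tools = [{"type": "mcp_toolset", "mcp_server_name": "github"}]
print(check_mcp_config(servers, tools))  # ['unreferenced server: docs']
```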

## Configure which MCP tools are available

The `mcp_toolset` entry supports a `default_config` (java, php: `defaultConfig`; csharp, go: `DefaultConfig`) object and a `configs` (csharp, go: `Configs`) array, applied to the tools the MCP server exposes. Each `configs` (csharp, go: `Configs`) entry accepts only `name` (csharp, go: `Name`), `enabled` (csharp, go: `Enabled`), and `permission_policy` (java, php: `permissionPolicy`; csharp, go: `PermissionPolicy`). The `name` (csharp, go: `Name`) in each entry is the bare tool name as reported by the server.

Unlike entries in the built-in agent toolset, MCP tool entries do not take a `type` (csharp, go: `Type`) field, and the [web settings](https://platform.claude.com/docs/en/managed-agents/tools-web-restrictions#settings) available on `web_search` and `web_fetch` do not apply to MCP tools.

By default, all tools that the MCP server exposes are enabled. To enable only specific tools, set `default_config.enabled` (java, php: `defaultConfig.enabled`; csharp, go: `DefaultConfig.Enabled`) to `false` and explicitly enable the tools you want:

```json
{
  "type": "mcp_toolset",
  "mcp_server_name": "github",
  "default_config": { "enabled": false },
  "configs": [
    { "name": "get_issue", "enabled": true },
    { "name": "list_issues", "enabled": true },
    { "name": "add_issue_comment", "enabled": true }
  ]
}
```

With the Terraform provider, this entry goes in the `tools` argument of an `anthropic_beta_agent` resource:

```hcl
tools = [
  {
    mcp_toolset = {
      mcp_server_name = "github"
      default_config  = { enabled = false }
      configs = [
        { name = "get_issue", enabled = true },
        { name = "list_issues", enabled = true },
        { name = "add_issue_comment", enabled = true },
      ]
    }
  },
]
```

This pattern is useful when a server exposes many tools but the agent needs only a few, or when you want tools that the server operator adds later to stay off until you review them.

To disable specific tools while keeping the rest enabled, omit `default_config` (java, php: `defaultConfig`; csharp, go: `DefaultConfig`) and set `enabled: false` on individual entries:

```json
{
  "type": "mcp_toolset",
  "mcp_server_name": "github",
  "configs": [{ "name": "delete_repository", "enabled": false }]
}
```

With the Terraform provider, this entry goes in the `tools` argument of an `anthropic_beta_agent` resource:

```hcl
tools = [
  {
    mcp_toolset = {
      mcp_server_name = "github"
      configs = [
        { name = "delete_repository", enabled = false },
      ]
    }
  },
]
```
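
Both patterns can be read as one rule: a tool's `configs` entry overrides the default, and the default is enabled unless `default_config.enabled` is `false`. The following is a minimal sketch of that rule, not the service's implementation. The `enabled_tools` helper and the server's tool list are hypothetical.

```python
def enabled_tools(toolset: dict, server_tools: list[str]) -> list[str]:
    """Hypothetical helper: return the server tools a toolset leaves enabled."""
    # Tools are enabled unless default_config.enabled is set to false.
    default = toolset.get("default_config", {}).get("enabled", True)
    overrides = {
        entry["name"]: entry["enabled"]
        for entry in toolset.get("configs", [])
    }
    return [name for name in server_tools if overrides.get(name, default)]


# Hypothetical list of tool names reported by the server.
server_tools = ["get_issue", "list_issues", "delete_repository"]

allow_only = {
    "default_config": {"enabled": False},
    "configs": [{"name": "get_issue", "enabled": True}],
}
deny_one = {"configs": [{"name": "delete_repository", "enabled": False}]}

print(enabled_tools(allow_only, server_tools))  # ['get_issue']
print(enabled_tools(deny_one, server_tools))  # ['get_issue', 'list_issues']
```

The two patterns diverge when the server adds a tool: it stays off under `allow_only` and becomes available under `deny_one`.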

See [Configuring the toolset](https://platform.claude.com/docs/en/managed-agents/tools#configuring-the-toolset) for how `default_config` (java, php: `defaultConfig`; csharp, go: `DefaultConfig`) and `configs` (csharp, go: `Configs`) work in general. See [MCP toolset permissions](https://platform.claude.com/docs/en/managed-agents/permission-policies#mcp-toolset-permissions) for setting `permission_policy` (java, php: `permissionPolicy`; csharp, go: `PermissionPolicy`) on MCP tools and handling confirmation requests.

### MCP tool output handling

When the output of an MCP tool call exceeds 100,000 characters (about 25,000 tokens), it is automatically written to a file in the sandbox. The model receives a truncated preview along with the file path and can read the full content from that file.

## Provide authentication at session creation

When starting a session, pass `vault_ids` (java: `vaultIds`; php: `vaultIDs`; csharp: `VaultIds`; go: `VaultIDs`) to provide credentials for your MCP servers. Vaults are collections of credentials that you register once and reference by ID. See [Authenticate with vaults](https://platform.claude.com/docs/en/managed-agents/vaults) for how to create vaults and manage credentials.

If the environment uses `limited` networking, session creation fails with a 400 error when the agent declares an MCP server whose host is not in `allowed_hosts` (java, php: `allowedHosts`; csharp, go: `AllowedHosts`). To turn this check off, set `allow_mcp_servers` (java: `allowMcpServers`; php: `allowMCPServers`; csharp: `AllowMcpServers`; go: `AllowMCPServers`) to `true` in the environment’s networking configuration. See [Networking](https://platform.claude.com/docs/en/managed-agents/environments#networking) in Cloud environment setup.

<CodeGroup>
  ```bash cURL
  curl -sS --fail-with-body https://api.anthropic.com/v1/sessions \
    -H "x-api-key: $ANTHROPIC_API_KEY" \
    -H "anthropic-version: 2026-10-21" \
    -H "anthropic-beta: managed-agents-2026-04-01" \
    -H "content-type: application/json" \
    -d '{
      "agent": "'"$agent_id"'",
      "environment_id": "'"$environment_id"'",
      "vault_ids": ["'"$vault_id"'"]
    }'
  ```

  ```bash CLI
  ant beta:sessions create \
    --agent "$AGENT_ID" \
    --environment-id "$ENVIRONMENT_ID" \
    --vault-id "$VAULT_ID"
  ```

  ```python Python
  session = client.beta.sessions.create(
      agent=agent.id,
      environment_id=environment.id,
      vault_ids=[vault.id],
  )
  ```

  ```typescript TypeScript
  const session = await client.beta.sessions.create({
    agent: agent.id,
    environment_id: environment.id,
    vault_ids: [vault.id]
  });
  ```

  ```csharp C#
  var session = await client.Beta.Sessions.Create(new()
  {
      Agent = agent.ID,
      EnvironmentID = environment.ID,
      VaultIds = [vault.ID],
  });
  ```

  ```go Go
  session, err := client.Beta.Sessions.New(ctx, anthropic.BetaSessionNewParams{
  	Agent:         anthropic.BetaSessionNewParamsAgentUnion{OfString: anthropic.String(agent.ID)},
  	EnvironmentID: environment.ID,
  	VaultIDs:      []string{vault.ID},
  })
  if err != nil {
  	panic(err)
  }
  ```

  ```java Java
  var session = client.beta().sessions().create(
      SessionCreateParams.builder()
          .agent(agent.id())
          .environmentId(environment.id())
          .addVaultId(vault.id())
          .build()
  );
  ```

  ```php PHP
  $session = $client->beta->sessions->create(
      agent: $agent->id,
      environmentID: $environment->id,
      vaultIDs: [$vault->id],
  );
  ```

  ```ruby Ruby
  session = client.beta.sessions.create(
    agent: agent.id,
    environment_id: environment.id,
    vault_ids: [vault.id]
  )
  ```

  ```rust Rust
  let params = SessionCreateParams::builder()
      .agent(&agent.id)
      .environment_id(&environment.id)
      .add_vault_id(&vault.id)
      .build();
  let session = client.beta().sessions().create(params).await?;
  ```
</CodeGroup>
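
To anticipate the 400 error under `limited` networking, you can compare each server's host with `allowed_hosts` before creating the session. The following is a minimal sketch: the `host_allowed` and `blocked_servers` helpers are hypothetical. The networking configuration stores its mode in a `type` field, and `allowed_hosts` holds bare hostnames or wildcard patterns such as `*.example.com`. See the networking documentation for the shape and matching rules.

```python
from urllib.parse import urlsplit


def host_allowed(host: str, allowed_hosts: list[str]) -> bool:
    """Hypothetical helper: check a host against allowed_hosts."""
    for pattern in allowed_hosts:
        if pattern.startswith("*."):
            # *.example.com matches every subdomain, but not example.com itself.
            if host.endswith(pattern[1:]):
                return True
        # A bare hostname matches that exact host.
        elif host == pattern:
            return True
    return False


def blocked_servers(mcp_servers: list[dict], networking: dict) -> list[str]:
    """Hypothetical helper: return names of servers whose host is not allowed."""
    # The networking mode is stored under "type".
    if networking.get("type") != "limited":
        return []
    # allow_mcp_servers turns the host check off.
    if networking.get("allow_mcp_servers"):
        return []
    allowed = networking.get("allowed_hosts", [])
    return [
        server["name"]
        for server in mcp_servers
        # urlsplit(...).hostname is lowercased and excludes the port.
        if not host_allowed(urlsplit(server["url"]).hostname, allowed)
    ]


servers = [
    {"type": "url", "name": "github", "url": "https://api.githubcopilot.com/mcp/"}
]
restricted = {"type": "limited", "allowed_hosts": ["example.com"]}
print(blocked_servers(servers, restricted))  # ['github']
print(blocked_servers(servers, {**restricted, "allow_mcp_servers": True}))  # []
```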

Credentials are matched by URL, so the vault must contain a credential whose `mcp_server_url` (java: `mcpServerUrl`; php: `mcpServerURL`; csharp: `McpServerUrl`; go: `MCPServerURL`) refers to the same server as the `url` (csharp: `Url`; go: `URL`) declared in `mcp_servers` (java, php: `mcpServers`; csharp: `McpServers`; go: `MCPServers`). Both URLs are normalized before matching: the scheme and host are lowercased, and default ports and trailing slashes are stripped. Differences in host casing, a default port, or a trailing slash therefore don’t prevent a match, but a different path, subdomain, or non-default port does. If no credential matches, the connection is attempted without authentication. See [Add a credential](https://platform.claude.com/docs/en/managed-agents/vaults#add-a-credential) for the `static_bearer` and `mcp_oauth` credential types.
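
The matching rules above can be sketched as follows, which is useful for checking why a credential wasn’t picked up. The `normalize` and `find_credential` helpers are hypothetical. The sketch takes the `mcp_server_url` values of your credentials and applies only the normalization steps listed above.

```python
from typing import Optional
from urllib.parse import urlsplit

DEFAULT_PORTS = {"http": 80, "https": 443}


def normalize(url: str) -> tuple:
    """Hypothetical helper: reduce a URL to a comparable key."""
    parts = urlsplit(url)
    scheme = parts.scheme.lower()
    # Drop the port when it is the default for the scheme.
    port = None if parts.port == DEFAULT_PORTS.get(scheme) else parts.port
    # hostname is already lowercased.
    return (scheme, parts.hostname, port, parts.path.rstrip("/"), parts.query)


def find_credential(server_url: str, credential_urls: list[str]) -> Optional[str]:
    """Return a matching mcp_server_url, or None (unauthenticated attempt)."""
    target = normalize(server_url)
    for credential_url in credential_urls:
        if normalize(credential_url) == target:
            return credential_url
    return None


declared = "https://api.githubcopilot.com/mcp/"
same = ["https://API.githubcopilot.com:443/mcp"]
other_port = ["https://api.githubcopilot.com:8443/mcp/"]
print(find_credential(declared, same) is not None)  # True
print(find_credential(declared, other_port) is not None)  # False
```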

### Handle connection and authentication failures

Session creation does not validate MCP connectivity or credentials, but it does check each declared server’s host against the environment’s networking configuration. With `limited` networking, session creation fails with a 400 error when a host is not allowed, as described under [Provide authentication at session creation](https://platform.claude.com/docs/en/managed-agents/mcp-connector#provide-authentication-at-session-creation). Session creation also fails [when your organization turns off the MCP connector](https://platform.claude.com/docs/en/managed-agents/mcp-connector#when-your-organization-turns-off-the-mcp-connector).

If an MCP server is unreachable or rejects the supplied credential, the session still starts, and you can still interact with it. The session emits a [`session.error`](https://platform.claude.com/docs/en/managed-agents/reference#event-types) event with the `mcp_server_name` (java, php: `mcpServerName`; csharp: `McpServerName`; go: `MCPServerName`) of the affected server and a `retry_status` (java, php: `retryStatus`; csharp, go: `RetryStatus`). The error type identifies the cause:

| Error type | Meaning |
| ----- | ----- |
| `mcp_connection_failed_error` | The MCP server could not be reached (network error, timeout, or non-authentication HTTP failure), or [your organization turned off the MCP connector](https://platform.claude.com/docs/en/managed-agents/mcp-connector#when-your-organization-turns-off-the-mcp-connector). |
| `mcp_authentication_failed_error` | Authentication with the MCP server failed: the server rejected the credential from the attached vault, the server required authentication when no matching credential was configured, or an OAuth token refresh failed. |

When you receive one of these errors, you can block further interaction, trigger a credential rotation, or let the session continue without the affected server’s tools. The connection is retried on the next transition from `session.status_idle` to `session.status_running`.
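
One way to map these error types to those choices is sketched below. The `choose_action` helper, the action names, and the `required_servers` set are hypothetical application code. The sketch also assumes the event is a dictionary with the error details nested under an `error` key; check the event reference for the exact shape.

```python
def choose_action(event: dict, required_servers: set[str]) -> str:
    """Hypothetical policy: decide how to react to an MCP-related event."""
    if event.get("type") != "session.error":
        return "not_mcp_error"
    # Assumption: error details are nested under "error".
    error = event.get("error", {})
    error_type = error.get("type")
    if error_type == "mcp_authentication_failed_error":
        # Rejected, missing, or unrefreshable credential.
        return "rotate_credential"
    if error_type == "mcp_connection_failed_error":
        # Block only when the task cannot proceed without this server.
        if error.get("mcp_server_name") in required_servers:
            return "block"
        return "continue_without_server"
    return "not_mcp_error"


event = {
    "type": "session.error",
    "error": {"type": "mcp_connection_failed_error", "mcp_server_name": "github"},
}
print(choose_action(event, {"github"}))  # block
print(choose_action(event, set()))  # continue_without_server
```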

## When your organization turns off the MCP connector

An organization admin can [turn off the MCP connector](https://platform.claude.com/docs/en/agents-and-tools/mcp-connector#turn-off-the-mcp-connector-for-your-organization) in the Claude Console. While the connector is off:

* Creating a session whose agent has MCP servers fails.
* [Updating a session](https://platform.claude.com/docs/en/managed-agents/session-operations#updating-the-agent-configuration) to add an MCP server fails.
* Existing sessions continue without their MCP tools. At the start of each turn, the session emits an `mcp_connection_failed_error` for each MCP server.
* [Validating an MCP OAuth credential](https://platform.claude.com/docs/en/managed-agents/vaults#diagnose-an-o-auth-refresh-failure) in a vault fails.

This Console setting is not available on Amazon Bedrock.
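
Because an unreachable server produces the same error type, a single `mcp_connection_failed_error` doesn’t tell you which cause applies. The following is a rough heuristic, not a definitive check: if every declared server fails to connect in the same turn, the Console setting is worth inspecting. The `all_servers_failed` helper and the `docs` server are hypothetical, and the sketch assumes error details are nested under an `error` key.

```python
def all_servers_failed(turn_events: list[dict], declared: set[str]) -> bool:
    """Hypothetical heuristic: did every declared server fail to connect?"""
    failed = set()
    for event in turn_events:
        if event.get("type") != "session.error":
            continue
        # Assumption: error details are nested under "error".
        error = event.get("error", {})
        if error.get("type") == "mcp_connection_failed_error":
            failed.add(error.get("mcp_server_name"))
    # An agent with no servers gives no signal either way.
    return bool(declared) and declared <= failed


events = [
    {
        "type": "session.error",
        "error": {"type": "mcp_connection_failed_error", "mcp_server_name": name},
    }
    for name in ("github", "docs")  # "docs" is a hypothetical server name.
]
print(all_servers_failed(events, {"github", "docs"}))  # True
print(all_servers_failed(events[:1], {"github", "docs"}))  # False
```

A network outage that affects every server looks the same, so treat a `True` result as a prompt to check with your admin rather than as proof.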

## Next steps

<CardGroup cols={2}>
  <Card title="Permission policies" icon="check" href="https://platform.claude.com/docs/en/managed-agents/permission-policies">
    Control when agent and MCP tools run.
  </Card>

  <Card title="Session event stream" icon="lightning" href="https://platform.claude.com/docs/en/managed-agents/events-and-streaming">
    Send events, stream responses, and interrupt or redirect your session while it runs.
  </Card>

  <Card title="Supported MCP server types" icon="book" href="https://platform.claude.com/docs/en/managed-agents/reference#supported-mcp-server-types">
    Review the transport requirements for remote MCP servers.
  </Card>
</CardGroup>