---
title: Permission policies
url: https://platform.claude.com/docs/en/managed-agents/permission-policies
description: Control which agent, MCP, and custom tool calls can run.
featureMetadata:
  topic:
    title: Managed Agents
    url: https://platform.claude.com/docs/en/managed-agents/overview
  status: beta
  betaHeader: managed-agents-2026-04-01
  zdr:
    eligibility: not-eligible
    note: Not eligible for ZDR, except for self-hosted Managed Agents under Legacy ZDR. Sessions are stateful resources; transcripts persist until you delete them.
  supportedModels:
    - claude-fable-5-2
    - claude-mythos-5-2
    - claude-fable-5-1
    - claude-mythos-5-1
    - claude-fable-5
    - claude-mythos-5
    - claude-mythos-preview
    - claude-opus-5-6
    - claude-opus-5-5
    - claude-opus-5
    - claude-sonnet-5-6
    - claude-sonnet-5-5
    - claude-sonnet-5
    - claude-haiku-5-5
    - claude-haiku-4-5-20251001
    - claude-opus-4-8
    - claude-opus-4-7
    - claude-opus-4-6
    - claude-sonnet-4-6
    - claude-opus-4-5-20251101
  supportedPlatforms:
    Claude API: beta
    Amazon Bedrock:
      availability: beta
      note: On Amazon Bedrock, an agent toolset or MCP toolset that a request sends with no permission policy gets `auto`, or `always_ask` where `auto` isn't available. See [Permission policy defaults](https://platform.claude.com/docs/en/managed-agents/amazon-bedrock#permission-policy-defaults).
    Claude Platform on AWS: beta
    Claude Models on Google Cloud (Anthropic managed): beta
---

Permission policies control which tool calls can run across the agent toolset, MCP toolsets, and custom tools. Your application executes custom tools itself, so check the permission outcome of each custom tool call before you execute it.

On Amazon Bedrock, some of what this page describes works differently: see [Claude Managed Agents for Amazon Bedrock](https://platform.claude.com/docs/en/managed-agents/amazon-bedrock).

## Permission policy types

Use `auto` for most tools. On Anthropic-hosted Claude Managed Agents, its checks aren’t billed.

| Policy | Behavior |
| ----- | ----- |
| `auto` | The server determines whether to allow the call, deny it, or ask you. |
| `always_ask` | Each call waits for your approval. |
| `always_allow` | Calls run without a check. |

In the API, the agent toolset and custom tools default to `always_allow`, and MCP toolsets default to `always_ask`.
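
A minimal sketch of how the three policies and the API defaults fit together. The `outcome` function and the keys in `API_DEFAULTS` are this sketch’s own names for illustration, the labels `"allow"`, `"deny"`, and `"ask"` match the API’s `evaluated_permission` values, and the `evaluate` callback only stands in for the server’s check under `auto`.

```python
from typing import Callable, Optional

# Default policies in the API. The keys are this sketch's own labels.
API_DEFAULTS = {
    "agent_toolset": "always_allow",
    "custom_tool": "always_allow",
    "mcp_toolset": "always_ask",
}


def outcome(kind: str, policy: Optional[str], evaluate: Callable[[], str]) -> str:
    """Return "allow", "deny", or "ask" for one call."""
    policy = policy or API_DEFAULTS[kind]  # no policy set: use the default
    if policy == "always_allow":
        return "allow"  # runs without a check
    if policy == "always_ask":
        return "ask"  # waits for approval
    if policy == "auto":
        return evaluate()  # stand-in for the server's per-call evaluation
    raise ValueError(f"unknown policy: {policy}")


print(outcome("mcp_toolset", None, lambda: "allow"))  # ask
print(outcome("agent_toolset", "auto", lambda: "deny"))  # deny
```

In this model, only `auto` consults the evaluation, so its result can differ from one call to the next.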

A permission policy controls whether a call to an enabled tool runs; the tool stays available to the agent either way. To remove a tool from the agent entirely, disable it instead. See [Disabling specific tools](https://platform.claude.com/docs/en/managed-agents/tools#disabling-specific-tools).

## Set a policy for a toolset

You set permission policies in the agent’s `tools` (csharp, go: `Tools`) configuration when you create the agent, and you can change them later by [updating the agent](https://platform.claude.com/docs/en/managed-agents/agent-setup#update-an-agent). An update applies only to sessions created afterward: running sessions keep the toolset configuration they were created with. To change an existing session’s policies, [update that session’s tools](https://platform.claude.com/docs/en/managed-agents/session-operations#updating-the-agent-configuration).
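
One way to picture this behavior is that each session takes a snapshot of the agent’s tools when it starts. The following local sketch assumes that model; `Agent`, `Session`, `start_session`, and `default_policy` are hypothetical stand-ins, not SDK types or calls.

```python
import copy
from dataclasses import dataclass


@dataclass
class Agent:  # hypothetical stand-in for the stored agent
    tools: list


@dataclass
class Session:  # hypothetical stand-in for a session
    tools: list


def start_session(agent: Agent) -> Session:
    # Assumption: a session copies the agent's tools at creation time.
    return Session(tools=copy.deepcopy(agent.tools))


def default_policy(session: Session) -> str:
    # Read the default policy of the first toolset entry.
    return session.tools[0]["default_config"]["permission_policy"]["type"]


agent = Agent(
    tools=[
        {
            "type": "agent_toolset_20260401",
            "default_config": {"permission_policy": {"type": "always_allow"}},
        }
    ]
)
running = start_session(agent)

# Model an agent update that tightens the policy.
agent.tools[0]["default_config"]["permission_policy"] = {"type": "always_ask"}
later = start_session(agent)

print(default_policy(running))  # always_allow
print(default_policy(later))  # always_ask
```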

### Agent toolset permissions

When creating an agent, you can apply a policy to every tool in `agent_toolset_20260401` using `default_config.permission_policy` (java, php: `defaultConfig.permissionPolicy`; csharp, go: `DefaultConfig.PermissionPolicy`):

<CodeGroup defaultLanguage="CLI">
  ```bash cURL
  curl -fsSL https://api.anthropic.com/v1/agents \
    -H "x-api-key: $ANTHROPIC_API_KEY" \
    -H "anthropic-version: 2026-10-21" \
    -H "anthropic-beta: managed-agents-2026-04-01" \
    -H "content-type: application/json" \
    -d '{
      "name": "Coding Assistant",
      "model": "claude-opus-5-6",
      "tools": [
        {
          "type": "agent_toolset_20260401",
          "default_config": {
            "permission_policy": {"type": "always_ask"}
          }
        }
      ]
    }'
  ```

  <CodeGroupItem>
    ```bash CLI
    ant apply agent.md
    ```

    <File filename="agent.md">
      ```markdown
      ---
      name: Coding Assistant
      model: claude-opus-5-6
      tools:
        - type: agent_toolset_20260401
          default_config:
            permission_policy:
              type: always_ask
      ---
      ```
    </File>
  </CodeGroupItem>

  ```python Python
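  import anthropic

  client = anthropic.Anthropic()  # reads ANTHROPIC_API_KEY from the environment

  # Every tool in the agent toolset waits for approval.
  agent = client.beta.agents.create(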
      name="Coding Assistant",
      model="claude-opus-5-6",
      tools=[
          {
              "type": "agent_toolset_20260401",
              "default_config": {
                  "permission_policy": {"type": "always_ask"},
              },
          },
      ],
  )
  ```

  ```typescript TypeScript
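  import Anthropic from "@anthropic-ai/sdk";

  const client = new Anthropic(); // reads ANTHROPIC_API_KEY from the environment

  // Every tool in the agent toolset waits for approval.
  const agent = await client.beta.agents.create({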
    name: "Coding Assistant",
    model: "claude-opus-5-6",
    tools: [
      {
        type: "agent_toolset_20260401",
        default_config: {
          permission_policy: { type: "always_ask" }
        }
      }
    ]
  });
  ```

  ```csharp C#
  using Anthropic;
  using Anthropic.Models.Beta.Agents;

  AnthropicClient client = new(); // reads ANTHROPIC_API_KEY from the environment

  var agent = await client.Beta.Agents.Create(new()
  {
      Name = "Coding Assistant",
      Model = BetaManagedAgentsModel.ClaudeOpus5_6,
      Tools =
      [
          new BetaManagedAgentsAgentToolset20260401Params
          {
              DefaultConfig = new()
              {
                  PermissionPolicy = new BetaManagedAgentsAlwaysAskPolicy(),
              },
          },
      ],
  });
  ```

  ```go Go
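  // Requires the "context" and "github.com/anthropics/anthropic-sdk-go/v2" imports.
  client := anthropic.NewClient() // reads ANTHROPIC_API_KEY from the environment
  ctx := context.Background()

  agent, err := client.Beta.Agents.New(ctx, anthropic.BetaAgentNewParams{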
  	Name: "Coding Assistant",
  	Model: anthropic.BetaManagedAgentsModelConfigParams{
  		ID: anthropic.BetaManagedAgentsModelClaudeOpus5_6,
  	},
  	Tools: []anthropic.BetaAgentNewParamsToolUnion{{
  		OfAgentToolset20260401: &anthropic.BetaManagedAgentsAgentToolset20260401Params{
  			DefaultConfig: anthropic.BetaManagedAgentsAgentToolsetDefaultConfigParams{
  				PermissionPolicy: anthropic.BetaManagedAgentsAgentToolsetDefaultConfigParamsPermissionPolicyUnion{
  					OfAlwaysAsk: &anthropic.BetaManagedAgentsAlwaysAskPolicyParam{},
  				},
  			},
  		},
  	}},
  })
  if err != nil {
  	panic(err)
  }
  _ = agent // Go rejects unused local variables
  ```

  ```java Java
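  import com.anthropic.client.AnthropicClient;
  import com.anthropic.client.okhttp.AnthropicOkHttpClient;
  import com.anthropic.models.beta.agents.*;

  // Reads ANTHROPIC_API_KEY from the environment.
  AnthropicClient client = AnthropicOkHttpClient.fromEnv();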

  var agent = client.beta().agents().create(
      AgentCreateParams.builder()
          .name("Coding Assistant")
          .model(BetaManagedAgentsModel.CLAUDE_OPUS_5_6)
          .addTool(
              BetaManagedAgentsAgentToolset20260401Params.builder()
                  .defaultConfig(
                      BetaManagedAgentsAgentToolsetDefaultConfigParams.builder()
                          .permissionPolicy(BetaManagedAgentsAlwaysAskPolicy.builder().build())
                          .build()
                  )
                  .build()
          )
          .build()
  );
  ```

  ```php PHP
  use Anthropic\Beta\Agents\BetaManagedAgentsAgentToolset20260401Params;
  use Anthropic\Beta\Agents\BetaManagedAgentsAgentToolsetDefaultConfigParams;
  use Anthropic\Beta\Agents\BetaManagedAgentsAlwaysAskPolicy;
  use Anthropic\Client;

  $client = new Client(apiKey: getenv('ANTHROPIC_API_KEY'));

  $agent = $client->beta->agents->create(
      name: 'Coding Assistant',
      model: 'claude-opus-5-6',
      tools: [
          BetaManagedAgentsAgentToolset20260401Params::with(
              defaultConfig: BetaManagedAgentsAgentToolsetDefaultConfigParams::with(
                  permissionPolicy: BetaManagedAgentsAlwaysAskPolicy::with(),
              ),
          ),
      ],
  );
  ```

  ```ruby Ruby
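  require "anthropic"

  client = Anthropic::Client.new # reads ANTHROPIC_API_KEY from the environment

  # Every tool in the agent toolset waits for approval.
  agent = client.beta.agents.create(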
    name: "Coding Assistant",
    model: "claude-opus-5-6",
    tools: [
      {
        type: "agent_toolset_20260401",
        default_config: {
          permission_policy: {type: "always_ask"}
        }
      }
    ]
  )
  ```

  ```rust Rust
  use anthropic::{
      Client,
      types::beta::agents::{
          AgentCreateParams, BetaManagedAgentsAgentToolset20260401Params,
          BetaManagedAgentsAgentToolsetDefaultConfigParams, BetaManagedAgentsModel,
          BetaManagedAgentsPermissionPolicy,
      },
  };

  #[tokio::main]
  async fn main() -> anthropic::Result<()> {
      let client = Client::from_env()?;

      let defaults = BetaManagedAgentsAgentToolsetDefaultConfigParams::new()
          .permission_policy(BetaManagedAgentsPermissionPolicy::always_ask());
      let params = AgentCreateParams::builder()
          .name("Coding Assistant")
          .model(BetaManagedAgentsModel::ClaudeOpus5_6)
          .add_tool(BetaManagedAgentsAgentToolset20260401Params::new().default_config(defaults))
          .build();
      let agent = client.beta().agents().create(params).await?;
      Ok(())
  }
  ```

  ```hcl Terraform
  resource "anthropic_beta_agent" "coding_assistant" {
    name  = "Coding Assistant"
    model = { id = "claude-opus-5-6" }
    tools = [
      {
        agent_toolset_20260401 = {
          default_config = {
            permission_policy = { always_ask = {} }
          }
        }
      },
    ]
  }
  ```
</CodeGroup>

`default_config` (java, php: `defaultConfig`; csharp, go: `DefaultConfig`) is optional. If you omit it, the agent toolset is enabled with the default permission policy, `always_allow`.
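
If you’d rather not fall back to `always_allow` by accident, you could fill in an explicit policy before you create the agent. This is a minimal sketch: `with_explicit_policy` is a hypothetical helper, and `always_ask` as its fallback is an assumed preference, not a platform default.

```python
import copy


def with_explicit_policy(tools: list, fallback: str = "always_ask") -> list:
    """Hypothetical helper: give the agent toolset a policy if it has none."""
    result = copy.deepcopy(tools)  # leave the caller's list unchanged
    for entry in result:
        if entry["type"] == "agent_toolset_20260401":
            config = entry.setdefault("default_config", {})
            # setdefault keeps any policy that is already set.
            config.setdefault("permission_policy", {"type": fallback})
    return result


tools = with_explicit_policy([{"type": "agent_toolset_20260401"}])
print(tools[0]["default_config"])  # {'permission_policy': {'type': 'always_ask'}}
```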

### MCP toolset permissions

A policy that you set in `default_config.permission_policy` (java, php: `defaultConfig.permissionPolicy`; csharp, go: `DefaultConfig.PermissionPolicy`) on the `mcp_toolset` entry covers the MCP server’s tools, including tools that it adds later.

The `mcp_server_name` (java, php: `mcpServerName`; csharp: `McpServerName`; go: `MCPServerName`) must match the `name` (csharp, go: `Name`) of a server in the `mcp_servers` (java, php: `mcpServers`; csharp: `McpServers`; go: `MCPServers`) array.
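
You could catch a mismatch locally before sending the request. In this sketch, `unmatched_mcp_toolsets` is a hypothetical helper.

```python
def unmatched_mcp_toolsets(mcp_servers: list, tools: list) -> list:
    """Hypothetical helper: list mcp_server_name values with no matching server."""
    known = {server["name"] for server in mcp_servers}
    return [
        tool["mcp_server_name"]
        for tool in tools
        if tool["type"] == "mcp_toolset" and tool["mcp_server_name"] not in known
    ]


servers = [{"type": "url", "name": "github", "url": "https://mcp.example.com/github"}]
tools = [
    {"type": "agent_toolset_20260401"},
    {"type": "mcp_toolset", "mcp_server_name": "github"},
    {"type": "mcp_toolset", "mcp_server_name": "githbu"},  # deliberate typo
]
print(unmatched_mcp_toolsets(servers, tools))  # ['githbu']
```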

If a person must approve each call, use `always_ask`, not the [`auto` policy](https://platform.claude.com/docs/en/managed-agents/permission-policies#let-the-server-evaluate-each-call-with-auto), which can run a call without approval. Use `always_allow` only for an MCP server that you trust.
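
That guidance can be written as a small decision rule. The `mcp_policy` helper and its two flags are hypothetical, and the rule assumes you want `auto` whenever neither condition applies.

```python
def mcp_policy(needs_human_approval: bool, trusted: bool) -> dict:
    """Hypothetical helper: pick a permission_policy value for an MCP toolset."""
    if needs_human_approval:
        # Checked first: auto and always_allow can both run a call unapproved.
        return {"type": "always_ask"}
    if trusted:
        return {"type": "always_allow"}
    # Assumption: fall back to auto for all other servers.
    return {"type": "auto"}


print(mcp_policy(needs_human_approval=True, trusted=True))  # {'type': 'always_ask'}
```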

This example connects a GitHub MCP server (at a placeholder URL) and lets its tools run without confirmation:

<CodeGroup defaultLanguage="CLI">
  ```bash cURL
  curl -fsSL https://api.anthropic.com/v1/agents \
    -H "x-api-key: $ANTHROPIC_API_KEY" \
    -H "anthropic-version: 2026-10-21" \
    -H "anthropic-beta: managed-agents-2026-04-01" \
    -H "content-type: application/json" \
    -d '{
      "name": "Dev Assistant",
      "model": "claude-opus-5-6",
      "mcp_servers": [
        {"type": "url", "name": "github", "url": "https://mcp.example.com/github"}
      ],
      "tools": [
        {"type": "agent_toolset_20260401"},
        {
          "type": "mcp_toolset",
          "mcp_server_name": "github",
          "default_config": {
            "permission_policy": {"type": "always_allow"}
          }
        }
      ]
    }'
  ```

  <CodeGroupItem>
    ```bash CLI
    ant apply agent.md
    ```

    <File filename="agent.md">
      ```markdown
      ---
      name: Dev Assistant
      model: claude-opus-5-6
      mcp_servers:
        - type: url
          name: github
          url: https://mcp.example.com/github
      tools:
        - type: agent_toolset_20260401
        - type: mcp_toolset
          mcp_server_name: github
          default_config:
            permission_policy:
              type: always_allow
      ---
      ```
    </File>
  </CodeGroupItem>

  ```python Python
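  import anthropic

  client = anthropic.Anthropic()  # reads ANTHROPIC_API_KEY from the environment

  # Tools from the github MCP server run without confirmation.
  agent = client.beta.agents.create(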
      name="Dev Assistant",
      model="claude-opus-5-6",
      mcp_servers=[
          {"type": "url", "name": "github", "url": "https://mcp.example.com/github"},
      ],
      tools=[
          {"type": "agent_toolset_20260401"},
          {
              "type": "mcp_toolset",
              "mcp_server_name": "github",
              "default_config": {
                  "permission_policy": {"type": "always_allow"},
              },
          },
      ],
  )
  ```

  ```typescript TypeScript
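  import Anthropic from "@anthropic-ai/sdk";

  const client = new Anthropic(); // reads ANTHROPIC_API_KEY from the environment

  // Tools from the github MCP server run without confirmation.
  const agent = await client.beta.agents.create({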
    name: "Dev Assistant",
    model: "claude-opus-5-6",
    mcp_servers: [{ type: "url", name: "github", url: "https://mcp.example.com/github" }],
    tools: [
      { type: "agent_toolset_20260401" },
      {
        type: "mcp_toolset",
        mcp_server_name: "github",
        default_config: {
          permission_policy: { type: "always_allow" }
        }
      }
    ]
  });
  ```

  ```csharp C#
  using Anthropic;
  using Anthropic.Models.Beta.Agents;

  AnthropicClient client = new(); // reads ANTHROPIC_API_KEY from the environment

  var agent = await client.Beta.Agents.Create(new()
  {
      Name = "Dev Assistant",
      Model = BetaManagedAgentsModel.ClaudeOpus5_6,
      McpServers =
      [
          new()
          {
              Name = "github",
              Url = "https://mcp.example.com/github",
          },
      ],
      Tools =
      [
          new BetaManagedAgentsAgentToolset20260401Params(),
          new BetaManagedAgentsMcpToolsetParams
          {
              McpServerName = "github",
              DefaultConfig = new()
              {
                  PermissionPolicy = new BetaManagedAgentsAlwaysAllowPolicy(),
              },
          },
      ],
  });
  ```

  ```go Go
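  // Requires the "context" and "github.com/anthropics/anthropic-sdk-go/v2" imports.
  client := anthropic.NewClient() // reads ANTHROPIC_API_KEY from the environment
  ctx := context.Background()

  agent, err := client.Beta.Agents.New(ctx, anthropic.BetaAgentNewParams{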
  	Name: "Dev Assistant",
  	Model: anthropic.BetaManagedAgentsModelConfigParams{
  		ID: anthropic.BetaManagedAgentsModelClaudeOpus5_6,
  	},
  	MCPServers: []anthropic.BetaManagedAgentsURLMCPServerParams{{
  		Name: "github",
  		URL:  "https://mcp.example.com/github",
  	}},
  	Tools: []anthropic.BetaAgentNewParamsToolUnion{
  		{
  			OfAgentToolset20260401: &anthropic.BetaManagedAgentsAgentToolset20260401Params{},
  		},
  		{
  			OfMCPToolset: &anthropic.BetaManagedAgentsMCPToolsetParams{
  				MCPServerName: "github",
  				DefaultConfig: anthropic.BetaManagedAgentsMCPToolsetDefaultConfigParams{
  					PermissionPolicy: anthropic.BetaManagedAgentsMCPToolsetDefaultConfigParamsPermissionPolicyUnion{
  						OfAlwaysAllow: &anthropic.BetaManagedAgentsAlwaysAllowPolicyParam{},
  					},
  				},
  			},
  		},
  	},
  })
  if err != nil {
  	panic(err)
  }
  _ = agent // Go rejects unused local variables
  ```

  ```java Java
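  import com.anthropic.client.AnthropicClient;
  import com.anthropic.client.okhttp.AnthropicOkHttpClient;
  import com.anthropic.models.beta.agents.*;

  // Reads ANTHROPIC_API_KEY from the environment.
  AnthropicClient client = AnthropicOkHttpClient.fromEnv();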

  var agent = client.beta().agents().create(
      AgentCreateParams.builder()
          .name("Dev Assistant")
          .model(BetaManagedAgentsModel.CLAUDE_OPUS_5_6)
          .addMcpServer(
              BetaManagedAgentsUrlMcpServerParams.builder()
                  .name("github")
                  .url("https://mcp.example.com/github")
                  .build()
          )
          .addTool(BetaManagedAgentsAgentToolset20260401Params.builder().build())
          .addTool(
              BetaManagedAgentsMcpToolsetParams.builder()
                  .mcpServerName("github")
                  .defaultConfig(
                      BetaManagedAgentsMcpToolsetDefaultConfigParams.builder()
                          .permissionPolicy(BetaManagedAgentsAlwaysAllowPolicy.builder().build())
                          .build()
                  )
                  .build()
          )
          .build()
  );
  ```

  ```php PHP
  use Anthropic\Beta\Agents\BetaManagedAgentsAgentToolset20260401Params;
  use Anthropic\Beta\Agents\BetaManagedAgentsAlwaysAllowPolicy;
  use Anthropic\Beta\Agents\BetaManagedAgentsMCPToolsetDefaultConfigParams;
  use Anthropic\Beta\Agents\BetaManagedAgentsMCPToolsetParams;
  use Anthropic\Beta\Agents\BetaManagedAgentsURLMCPServerParams;
  use Anthropic\Client;

  $client = new Client(apiKey: getenv('ANTHROPIC_API_KEY'));

  $agent = $client->beta->agents->create(
      name: 'Dev Assistant',
      model: 'claude-opus-5-6',
      mcpServers: [
          BetaManagedAgentsURLMCPServerParams::with(
              name: 'github',
              url: 'https://mcp.example.com/github',
          ),
      ],
      tools: [
          BetaManagedAgentsAgentToolset20260401Params::with(),
          BetaManagedAgentsMCPToolsetParams::with(
              mcpServerName: 'github',
              defaultConfig: BetaManagedAgentsMCPToolsetDefaultConfigParams::with(
                  permissionPolicy: BetaManagedAgentsAlwaysAllowPolicy::with(),
              ),
          ),
      ],
  );
  ```

  ```ruby Ruby
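  require "anthropic"

  client = Anthropic::Client.new # reads ANTHROPIC_API_KEY from the environment

  # Tools from the github MCP server run without confirmation.
  agent = client.beta.agents.create(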
    name: "Dev Assistant",
    model: "claude-opus-5-6",
    mcp_servers: [
      {type: "url", name: "github", url: "https://mcp.example.com/github"}
    ],
    tools: [
      {type: "agent_toolset_20260401"},
      {
        type: "mcp_toolset",
        mcp_server_name: "github",
        default_config: {
          permission_policy: {type: "always_allow"}
        }
      }
    ]
  )
  ```

  ```rust Rust
  use anthropic::{
      Client,
      types::beta::agents::{
          AgentCreateParams, BetaManagedAgentsAgentToolset20260401Params,
          BetaManagedAgentsMcpToolsetDefaultConfigParams, BetaManagedAgentsMcpToolsetParams,
          BetaManagedAgentsModel, BetaManagedAgentsPermissionPolicy,
          BetaManagedAgentsUrlMcpServerParams,
      },
  };

  #[tokio::main]
  async fn main() -> anthropic::Result<()> {
      let client = Client::from_env()?;

      let server = BetaManagedAgentsUrlMcpServerParams::builder()
          .name("github")
          .url("https://mcp.example.com/github")
          .build();
      let defaults = BetaManagedAgentsMcpToolsetDefaultConfigParams::new()
          .permission_policy(BetaManagedAgentsPermissionPolicy::always_allow());

      let params = AgentCreateParams::builder()
          .name("Dev Assistant")
          .model(BetaManagedAgentsModel::ClaudeOpus5_6)
          .add_mcp_server(server)
          .add_tool(BetaManagedAgentsAgentToolset20260401Params::new())
          .add_tool(BetaManagedAgentsMcpToolsetParams::new("github").default_config(defaults))
          .build();
      let agent = client.beta().agents().create(params).await?;
      Ok(())
  }
  ```

  ```hcl Terraform
  resource "anthropic_beta_agent" "dev_assistant" {
    name  = "Dev Assistant"
    model = { id = "claude-opus-5-6" }
    mcp_servers = [
      { url = { name = "github", url = "https://mcp.example.com/github" } },
    ]
    tools = [
      { agent_toolset_20260401 = {} },
      {
        mcp_toolset = {
          mcp_server_name = "github"
          default_config = {
            permission_policy = { always_allow = {} }
          }
        }
      },
    ]
  }
  ```
</CodeGroup>

## Override an individual tool policy

Use the `configs` (csharp, go: `Configs`) array to override the default for individual tools. The `name` (csharp, go: `Name`) values for the agent toolset are listed in [Available tools](https://platform.claude.com/docs/en/managed-agents/tools#available-tools). This example allows the full agent toolset by default but requires confirmation before any bash command runs:

<CodeGroup defaultLanguage="CLI">
  ```bash cURL
  curl -fsSL https://api.anthropic.com/v1/agents \
    -H "x-api-key: $ANTHROPIC_API_KEY" \
    -H "anthropic-version: 2026-10-21" \
    -H "anthropic-beta: managed-agents-2026-04-01" \
    -H "content-type: application/json" \
    -d '{
      "name": "Coding Assistant",
      "model": "claude-opus-5-6",
      "tools": [
        {
          "type": "agent_toolset_20260401",
          "default_config": {
            "permission_policy": {"type": "always_allow"}
          },
          "configs": [
            {
              "name": "bash",
              "permission_policy": {"type": "always_ask"}
            }
          ]
        }
      ]
    }'
  ```

  <CodeGroupItem>
    ```bash CLI
    ant apply agent.md
    ```

    <File filename="agent.md">
      ```markdown
      ---
      name: Coding Assistant
      model: claude-opus-5-6
      tools:
        - type: agent_toolset_20260401
          default_config:
            permission_policy:
              type: always_allow
          configs:
            - name: bash
              permission_policy:
                type: always_ask
      ---
      ```
    </File>
  </CodeGroupItem>

  ```python Python
  # Allow every agent tool by default, but ask before each bash call.
  tools = [
      {
          "type": "agent_toolset_20260401",
          "default_config": {
              "permission_policy": {"type": "always_allow"},
          },
          "configs": [
              {
                  "name": "bash",
                  "permission_policy": {"type": "always_ask"},
              },
          ],
      },
  ]
  ```

  ```typescript TypeScript
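  import Anthropic from "@anthropic-ai/sdk";

  // Allow every agent tool by default, but ask before each bash call.
  const tools = [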
    {
      type: "agent_toolset_20260401",
      default_config: {
        permission_policy: { type: "always_allow" }
      },
      configs: [
        {
          name: "bash",
          permission_policy: { type: "always_ask" }
        }
      ]
    }
  ] satisfies Anthropic.Beta.AgentCreateParams["tools"];
  ```

  ```csharp C#
  using Anthropic.Models.Beta.Agents;
  using Tool = Anthropic.Models.Beta.Agents.Tool;

  Tool[] tools =
  [
      new BetaManagedAgentsAgentToolset20260401Params
      {
          DefaultConfig = new()
          {
              PermissionPolicy = new BetaManagedAgentsAlwaysAllowPolicy(),
          },
          Configs =
          [
              new BetaManagedAgentsBashToolConfigParams
              {
                  PermissionPolicy = new BetaManagedAgentsAlwaysAskPolicy(),
              },
          ],
      },
  ];
  ```

  ```go Go
  tools := []anthropic.BetaAgentNewParamsToolUnion{{
  	OfAgentToolset20260401: &anthropic.BetaManagedAgentsAgentToolset20260401Params{
  		DefaultConfig: anthropic.BetaManagedAgentsAgentToolsetDefaultConfigParams{
  			PermissionPolicy: anthropic.BetaManagedAgentsAgentToolsetDefaultConfigParamsPermissionPolicyUnion{
  				OfAlwaysAllow: &anthropic.BetaManagedAgentsAlwaysAllowPolicyParam{},
  			},
  		},
  		Configs: []anthropic.BetaManagedAgentsAgentToolConfigParamsUnion{{
  			OfBash: &anthropic.BetaManagedAgentsBashToolConfigParams{
  				PermissionPolicy: anthropic.BetaManagedAgentsBashToolConfigParamsPermissionPolicyUnion{
  					OfAlwaysAsk: &anthropic.BetaManagedAgentsAlwaysAskPolicyParam{},
  				},
  			},
  		}},
  	},
  }}
  _ = tools // pass as Tools when you create the agent; Go rejects unused local variables
  ```

  ```java Java
  import com.anthropic.models.beta.agents.*;
  import java.util.List;

  var tools = List.of(
      AgentCreateParams.Tool.ofAgentToolset20260401(
          BetaManagedAgentsAgentToolset20260401Params.builder()
              .defaultConfig(
                  BetaManagedAgentsAgentToolsetDefaultConfigParams.builder()
                      .permissionPolicy(BetaManagedAgentsAlwaysAllowPolicy.builder().build())
                      .build()
              )
              .addConfig(
                  BetaManagedAgentsBashToolConfigParams.builder()
                      .permissionPolicy(BetaManagedAgentsAlwaysAskPolicy.builder().build())
                      .build()
              )
              .build()
      )
  );
  ```

  ```php PHP
  use Anthropic\Beta\Agents\BetaManagedAgentsBashToolConfigParams;
  use Anthropic\Beta\Agents\BetaManagedAgentsAgentToolset20260401Params;
  use Anthropic\Beta\Agents\BetaManagedAgentsAgentToolsetDefaultConfigParams;
  use Anthropic\Beta\Agents\BetaManagedAgentsAlwaysAllowPolicy;
  use Anthropic\Beta\Agents\BetaManagedAgentsAlwaysAskPolicy;

  $tools = [
      BetaManagedAgentsAgentToolset20260401Params::with(
          defaultConfig: BetaManagedAgentsAgentToolsetDefaultConfigParams::with(
              permissionPolicy: BetaManagedAgentsAlwaysAllowPolicy::with(),
          ),
          configs: [
              BetaManagedAgentsBashToolConfigParams::with(
                  permissionPolicy: BetaManagedAgentsAlwaysAskPolicy::with(),
              ),
          ],
      ),
  ];
  ```

  ```ruby Ruby
  # Allow every agent tool by default, but ask before each bash call.
  tools = [
    {
      type: "agent_toolset_20260401",
      default_config: {
        permission_policy: {type: "always_allow"}
      },
      configs: [
        {
          name: "bash",
          permission_policy: {type: "always_ask"}
        }
      ]
    }
  ]
  ```

  ```rust Rust
  use anthropic::types::beta::agents::{
      BetaManagedAgentsAgentToolset20260401Params, BetaManagedAgentsAgentToolsetDefaultConfigParams,
      BetaManagedAgentsBashToolConfigParams, BetaManagedAgentsPermissionPolicy,
  };

  #[tokio::main]
  async fn main() -> anthropic::Result<()> {
      let defaults = BetaManagedAgentsAgentToolsetDefaultConfigParams::new()
          .permission_policy(BetaManagedAgentsPermissionPolicy::always_allow());
      let bash = BetaManagedAgentsBashToolConfigParams::new()
          .permission_policy(BetaManagedAgentsPermissionPolicy::always_ask());
      let toolset = BetaManagedAgentsAgentToolset20260401Params::new()
          .default_config(defaults)
          .add_config(bash);
      Ok(())
  }
  ```

  ```hcl Terraform
  resource "anthropic_beta_agent" "bash_review_assistant" {
    name  = "Coding Assistant"
    model = { id = "claude-opus-5-6" }
    tools = [
      {
        agent_toolset_20260401 = {
          default_config = {
            permission_policy = { always_allow = {} }
          }
          configs = [
            { bash = { permission_policy = { always_ask = {} } } },
          ]
        }
      },
    ]
  }
  ```
</CodeGroup>

The cURL, CLI, and Terraform examples create the agent directly. With the SDKs, pass this `tools` (csharp, go: `Tools`) configuration when you create the agent. MCP toolsets support the same per-tool overrides, with `name` (csharp, go: `Name`) set to the tool name reported by the MCP server. See [Configure which MCP tools are available](https://platform.claude.com/docs/en/managed-agents/mcp-connector#configure-which-mcp-tools-are-available).
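
To see which policy a given tool ends up with, you can trace the lookup order this page implies: a matching `configs` entry, then `default_config`, then the toolset’s API default. The following is a local sketch of that order, not the server’s implementation; `effective_policy` and the tool name `some_other_tool` are hypothetical.

```python
# API defaults that apply when a toolset sets no policy.
TOOLSET_DEFAULTS = {
    "agent_toolset_20260401": "always_allow",
    "mcp_toolset": "always_ask",
}


def effective_policy(toolset: dict, tool_name: str) -> str:
    """Hypothetical helper: resolve the policy type for one tool in a toolset."""
    # 1. A per-tool override wins.
    for entry in toolset.get("configs", []):
        if entry["name"] == tool_name and "permission_policy" in entry:
            return entry["permission_policy"]["type"]
    # 2. Otherwise, use the toolset-wide default_config.
    policy = toolset.get("default_config", {}).get("permission_policy")
    if policy is not None:
        return policy["type"]
    # 3. Otherwise, use the API default for this toolset type.
    return TOOLSET_DEFAULTS[toolset["type"]]


toolset = {
    "type": "agent_toolset_20260401",
    "default_config": {"permission_policy": {"type": "always_allow"}},
    "configs": [{"name": "bash", "permission_policy": {"type": "always_ask"}}],
}
print(effective_policy(toolset, "bash"))  # always_ask
print(effective_policy(toolset, "some_other_tool"))  # always_allow (hypothetical name)
```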

## Let the server evaluate each call with `auto`

With the `auto` permission policy, the server evaluates each call before it runs. The evaluation considers context such as the tool, the call’s input, the agent’s earlier calls, and your intent (what you have asked the agent to do). As a result, the server can treat two calls to the same tool differently. Each call has one of three outcomes:

* **The call is allowed.** When the server determines that the call is safe, it allows the call as it would under `always_allow`.
* **The call is denied.** When the server evaluates the call as high-risk, it denies the call. The agent receives an error tool result with the content `Permission to use {tool_name} has been denied.` and `is_error` (java, php: `isError`; csharp, go: `IsError`) set to `true`. The session keeps running, and your client cannot override the denial.
* **The call pauses for your approval.** When the server can’t classify the call as either safe or high-risk, the call waits as it does under `always_ask`. See [Respond to confirmation requests](https://platform.claude.com/docs/en/managed-agents/permission-policies#respond-to-confirmation-requests).
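
Because your client cannot override a denial, you might only want to recognize one, for example to log it. A minimal sketch follows. The `is_permission_denial` helper is hypothetical, and it assumes you have already extracted the tool result’s content as a plain string.

```python
def is_permission_denial(tool_name: str, content: str, is_error: bool) -> bool:
    """Hypothetical helper: match the denial message for the given tool."""
    # Assumption: content is the tool result's text as a plain string.
    expected = f"Permission to use {tool_name} has been denied."
    # Require both the error flag and the exact message.
    return is_error and content == expected


print(is_permission_denial("bash", "Permission to use bash has been denied.", True))  # True
print(is_permission_denial("bash", "command not found", True))  # False
```

Checking the message as well as the flag separates a denial from an ordinary tool failure. Matching on message text is brittle, so treat the result as a hint for logging rather than as control flow.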

To turn on `auto`, set `permission_policy` (java, php: `permissionPolicy`; csharp, go: `PermissionPolicy`) to `{"type": "auto"}`. Set it in the same places as the other policies: a [toolset’s `default_config` (java, php: `defaultConfig`; csharp, go: `DefaultConfig`)](https://platform.claude.com/docs/en/managed-agents/permission-policies#set-a-policy-for-a-toolset) for the whole toolset or a [`configs` (csharp, go: `Configs`) entry](https://platform.claude.com/docs/en/managed-agents/permission-policies#override-an-individual-tool-policy) for one tool. The agent toolset and MCP toolsets both accept `auto`. For a custom tool, set the policy in the tool’s definition: see [Custom tools](https://platform.claude.com/docs/en/managed-agents/permission-policies#custom-tools). No toolset uses `auto` by default in the API.
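
The two toolset placements can be sketched as one function that edits a toolset entry before you send it. The `use_auto` helper and the MCP tool name `example_tool` are hypothetical.

```python
import copy
from typing import Optional


def use_auto(toolset: dict, tool_name: Optional[str] = None) -> dict:
    """Hypothetical helper: set auto for a whole toolset or for one tool."""
    updated = copy.deepcopy(toolset)  # leave the caller's dict unchanged
    policy = {"type": "auto"}
    if tool_name is None:
        # Whole toolset: existing per-tool configs entries are kept.
        updated.setdefault("default_config", {})["permission_policy"] = policy
        return updated
    configs = updated.setdefault("configs", [])
    for entry in configs:
        if entry["name"] == tool_name:
            entry["permission_policy"] = policy  # replace an existing override
            break
    else:
        configs.append({"name": tool_name, "permission_policy": policy})
    return updated


github = {"type": "mcp_toolset", "mcp_server_name": "github"}
whole = use_auto(github)
single = use_auto(github, "example_tool")  # hypothetical tool name
print(whole["default_config"])  # {'permission_policy': {'type': 'auto'}}
```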

The following example sets `auto` as the default for the agent toolset and for the `github` MCP toolset, and overrides `bash` to `always_ask`:

<CodeGroup defaultLanguage="CLI">
  ```bash cURL
  curl -fsSL https://api.anthropic.com/v1/agents \
    -H "x-api-key: $ANTHROPIC_API_KEY" \
    -H "anthropic-version: 2026-10-21" \
    -H "anthropic-beta: managed-agents-2026-04-01" \
    -H "content-type: application/json" \
    -d '{
      "name": "Ops Agent",
      "model": "claude-opus-5-6",
      "mcp_servers": [
        {"type": "url", "name": "github", "url": "https://mcp.example.com/github"}
      ],
      "tools": [
        {
          "type": "agent_toolset_20260401",
          "default_config": {
            "permission_policy": {"type": "auto"}
          },
          "configs": [
            {"name": "bash", "permission_policy": {"type": "always_ask"}}
          ]
        },
        {
          "type": "mcp_toolset",
          "mcp_server_name": "github",
          "default_config": {
            "permission_policy": {"type": "auto"}
          }
        }
      ]
    }'
  ```

  <CodeGroupItem>
    ```bash CLI
    ant apply agent.md
    ```

    <File filename="agent.md">
      ```markdown
      ---
      name: Ops Agent
      model: claude-opus-5-6
      mcp_servers:
        - type: url
          name: github
          url: https://mcp.example.com/github
      tools:
        - type: agent_toolset_20260401
          default_config:
            permission_policy:
              type: auto
          configs:
            - name: bash
              permission_policy:
                type: always_ask
        - type: mcp_toolset
          mcp_server_name: github
          default_config:
            permission_policy:
              type: auto
      ---
      ```
    </File>
  </CodeGroupItem>

  ```python Python
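  import anthropic

  client = anthropic.Anthropic()  # reads ANTHROPIC_API_KEY from the environment

  # Both toolsets use auto; bash calls always wait for approval.
  agent = client.beta.agents.create(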
      name="Ops Agent",
      model="claude-opus-5-6",
      mcp_servers=[
          {"type": "url", "name": "github", "url": "https://mcp.example.com/github"},
      ],
      tools=[
          {
              "type": "agent_toolset_20260401",
              "default_config": {
                  "permission_policy": {"type": "auto"},
              },
              "configs": [
                  {"name": "bash", "permission_policy": {"type": "always_ask"}},
              ],
          },
          {
              "type": "mcp_toolset",
              "mcp_server_name": "github",
              "default_config": {
                  "permission_policy": {"type": "auto"},
              },
          },
      ],
  )
  ```

  ```typescript TypeScript
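  import Anthropic from "@anthropic-ai/sdk";

  const client = new Anthropic(); // reads ANTHROPIC_API_KEY from the environment

  // Both toolsets use auto; bash calls always wait for approval.
  const agent = await client.beta.agents.create({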
    name: "Ops Agent",
    model: "claude-opus-5-6",
    mcp_servers: [{ type: "url", name: "github", url: "https://mcp.example.com/github" }],
    tools: [
      {
        type: "agent_toolset_20260401",
        default_config: {
          permission_policy: { type: "auto" }
        },
        configs: [{ name: "bash", permission_policy: { type: "always_ask" } }]
      },
      {
        type: "mcp_toolset",
        mcp_server_name: "github",
        default_config: {
          permission_policy: { type: "auto" }
        }
      }
    ]
  });
  ```

  ```csharp C#
  using Anthropic;
  using Anthropic.Models.Beta.Agents;

  AnthropicClient client = new(); // reads ANTHROPIC_API_KEY from the environment

  var agent = await client.Beta.Agents.Create(new()
  {
      Name = "Ops Agent",
      Model = BetaManagedAgentsModel.ClaudeOpus5_6,
      McpServers =
      [
          new()
          {
              Name = "github",
              Url = "https://mcp.example.com/github",
          },
      ],
      Tools =
      [
          new BetaManagedAgentsAgentToolset20260401Params
          {
              DefaultConfig = new()
              {
                  PermissionPolicy = new BetaManagedAgentsAutoPolicy(),
              },
              Configs =
              [
                  new BetaManagedAgentsBashToolConfigParams
                  {
                      PermissionPolicy = new BetaManagedAgentsAlwaysAskPolicy(),
                  },
              ],
          },
          new BetaManagedAgentsMcpToolsetParams
          {
              McpServerName = "github",
              DefaultConfig = new()
              {
                  PermissionPolicy = new BetaManagedAgentsAutoPolicy(),
              },
          },
      ],
  });
  ```

  ```go Go
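  // Requires the "context" and "github.com/anthropics/anthropic-sdk-go/v2" imports.
  client := anthropic.NewClient() // reads ANTHROPIC_API_KEY from the environment
  ctx := context.Background()

  agent, err := client.Beta.Agents.New(ctx, anthropic.BetaAgentNewParams{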
  	Name: "Ops Agent",
  	Model: anthropic.BetaManagedAgentsModelConfigParams{
  		ID: anthropic.BetaManagedAgentsModelClaudeOpus5_6,
  	},
  	MCPServers: []anthropic.BetaManagedAgentsURLMCPServerParams{{
  		Name: "github",
  		URL:  "https://mcp.example.com/github",
  	}},
  	Tools: []anthropic.BetaAgentNewParamsToolUnion{
  		{
  			OfAgentToolset20260401: &anthropic.BetaManagedAgentsAgentToolset20260401Params{
  				DefaultConfig: anthropic.BetaManagedAgentsAgentToolsetDefaultConfigParams{
  					PermissionPolicy: anthropic.BetaManagedAgentsAgentToolsetDefaultConfigParamsPermissionPolicyUnion{
  						OfAuto: &anthropic.BetaManagedAgentsAutoPolicyParam{},
  					},
  				},
  				Configs: []anthropic.BetaManagedAgentsAgentToolConfigParamsUnion{{
  					OfBash: &anthropic.BetaManagedAgentsBashToolConfigParams{
  						PermissionPolicy: anthropic.BetaManagedAgentsBashToolConfigParamsPermissionPolicyUnion{
  							OfAlwaysAsk: &anthropic.BetaManagedAgentsAlwaysAskPolicyParam{},
  						},
  					},
  				}},
  			},
  		},
  		{
  			OfMCPToolset: &anthropic.BetaManagedAgentsMCPToolsetParams{
  				MCPServerName: "github",
  				DefaultConfig: anthropic.BetaManagedAgentsMCPToolsetDefaultConfigParams{
  					PermissionPolicy: anthropic.BetaManagedAgentsMCPToolsetDefaultConfigParamsPermissionPolicyUnion{
  						OfAuto: &anthropic.BetaManagedAgentsAutoPolicyParam{},
  					},
  				},
  			},
  		},
  	},
  })
  if err != nil {
  	panic(err)
  }
  _ = agent // Go rejects unused variables; replace this with your own use of agent
  ```

  ```java Java
  import com.anthropic.models.beta.agents.*;

  var agent = client.beta().agents().create(
      AgentCreateParams.builder()
          .name("Ops Agent")
          .model(BetaManagedAgentsModel.CLAUDE_OPUS_5_6)
          .addMcpServer(
              BetaManagedAgentsUrlMcpServerParams.builder()
                  .name("github")
                  .url("https://mcp.example.com/github")
                  .build()
          )
          .addTool(
              BetaManagedAgentsAgentToolset20260401Params.builder()
                  .defaultConfig(
                      BetaManagedAgentsAgentToolsetDefaultConfigParams.builder()
                          .permissionPolicy(BetaManagedAgentsAutoPolicy.builder().build())
                          .build()
                  )
                  .addConfig(
                      BetaManagedAgentsBashToolConfigParams.builder()
                          .permissionPolicy(BetaManagedAgentsAlwaysAskPolicy.builder().build())
                          .build()
                  )
                  .build()
          )
          .addTool(
              BetaManagedAgentsMcpToolsetParams.builder()
                  .mcpServerName("github")
                  .defaultConfig(
                      BetaManagedAgentsMcpToolsetDefaultConfigParams.builder()
                          .permissionPolicy(BetaManagedAgentsAutoPolicy.builder().build())
                          .build()
                  )
                  .build()
          )
          .build()
  );
  ```

  ```php PHP
  use Anthropic\Beta\Agents\BetaManagedAgentsAgentToolset20260401Params;
  use Anthropic\Beta\Agents\BetaManagedAgentsAgentToolsetDefaultConfigParams;
  use Anthropic\Beta\Agents\BetaManagedAgentsAlwaysAskPolicy;
  use Anthropic\Beta\Agents\BetaManagedAgentsAutoPolicy;
  use Anthropic\Beta\Agents\BetaManagedAgentsBashToolConfigParams;
  use Anthropic\Beta\Agents\BetaManagedAgentsMCPToolsetDefaultConfigParams;
  use Anthropic\Beta\Agents\BetaManagedAgentsMCPToolsetParams;
  use Anthropic\Beta\Agents\BetaManagedAgentsURLMCPServerParams;

  $agent = $client->beta->agents->create(
      name: 'Ops Agent',
      model: 'claude-opus-5-6',
      mcpServers: [
          BetaManagedAgentsURLMCPServerParams::with(
              name: 'github',
              url: 'https://mcp.example.com/github',
          ),
      ],
      tools: [
          BetaManagedAgentsAgentToolset20260401Params::with(
              defaultConfig: BetaManagedAgentsAgentToolsetDefaultConfigParams::with(
                  permissionPolicy: BetaManagedAgentsAutoPolicy::with(),
              ),
              configs: [
                  BetaManagedAgentsBashToolConfigParams::with(
                      permissionPolicy: BetaManagedAgentsAlwaysAskPolicy::with(),
                  ),
              ],
          ),
          BetaManagedAgentsMCPToolsetParams::with(
              mcpServerName: 'github',
              defaultConfig: BetaManagedAgentsMCPToolsetDefaultConfigParams::with(
                  permissionPolicy: BetaManagedAgentsAutoPolicy::with(),
              ),
          ),
      ],
  );
  ```

  ```ruby Ruby
  agent = client.beta.agents.create(
    name: "Ops Agent",
    model: "claude-opus-5-6",
    mcp_servers: [
      {type: "url", name: "github", url: "https://mcp.example.com/github"}
    ],
    tools: [
      {
        type: "agent_toolset_20260401",
        default_config: {
          permission_policy: {type: "auto"}
        },
        configs: [
          {name: "bash", permission_policy: {type: "always_ask"}}
        ]
      },
      {
        type: "mcp_toolset",
        mcp_server_name: "github",
        default_config: {
          permission_policy: {type: "auto"}
        }
      }
    ]
  )
  ```

  ```rust Rust
  use anthropic::{
      Client,
      types::beta::agents::{
          AgentCreateParams, BetaManagedAgentsAgentToolset20260401Params,
          BetaManagedAgentsAgentToolsetDefaultConfigParams, BetaManagedAgentsBashToolConfigParams,
          BetaManagedAgentsMcpToolsetDefaultConfigParams, BetaManagedAgentsMcpToolsetParams,
          BetaManagedAgentsModel, BetaManagedAgentsPermissionPolicy,
          BetaManagedAgentsUrlMcpServerParams,
      },
  };

  #[tokio::main]
  async fn main() -> anthropic::Result<()> {
      let client = Client::from_env()?;

      let server = BetaManagedAgentsUrlMcpServerParams::builder()
          .name("github")
          .url("https://mcp.example.com/github")
          .build();

      let defaults = BetaManagedAgentsAgentToolsetDefaultConfigParams::new()
          .permission_policy(BetaManagedAgentsPermissionPolicy::auto());
      let bash = BetaManagedAgentsBashToolConfigParams::new()
          .permission_policy(BetaManagedAgentsPermissionPolicy::always_ask());
      let toolset = BetaManagedAgentsAgentToolset20260401Params::new()
          .default_config(defaults)
          .add_config(bash);

      let mcp_defaults = BetaManagedAgentsMcpToolsetDefaultConfigParams::new()
          .permission_policy(BetaManagedAgentsPermissionPolicy::auto());
      let mcp_toolset = BetaManagedAgentsMcpToolsetParams::new("github").default_config(mcp_defaults);

      let params = AgentCreateParams::builder()
          .name("Ops Agent")
          .model(BetaManagedAgentsModel::ClaudeOpus5_6)
          .add_mcp_server(server)
          .add_tool(toolset)
          .add_tool(mcp_toolset)
          .build();
      let agent = client.beta().agents().create(params).await?;
      Ok(())
  }
  ```

  ```hcl Terraform
  resource "anthropic_beta_agent" "ops_agent" {
    name  = "Ops Agent"
    model = { id = "claude-opus-5-6" }
    mcp_servers = [
      { url = { name = "github", url = "https://mcp.example.com/github" } },
    ]
    tools = [
      {
        agent_toolset_20260401 = {
          default_config = {
            permission_policy = { auto = {} }
          }
          configs = [
            { bash = { permission_policy = { always_ask = {} } } },
          ]
        }
      },
      {
        mcp_toolset = {
          mcp_server_name = "github"
          default_config = {
            permission_policy = { auto = {} }
          }
        }
      },
    ]
  }
  ```
</CodeGroup>

Under `auto`, what you post in `user.message` events counts as your intent, and it can lead the server to allow a call it would otherwise deny. The server doesn’t count a tool result, a fetched webpage, an MCP server’s response, or a message between [session threads](https://platform.claude.com/docs/en/managed-agents/session-threads#tool-permissions-and-custom-tools) as your intent. It can still read that content as part of the session, and what the content says can influence a later decision. The server evaluates some calls as high-risk no matter who asks.

Untrusted end-user input that you relay in `user.message` events also counts as your intent, so it can lead the server to allow a call. Configure `always_ask` on the tools you would not let that end user run without review.
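An application that relays end-user messages could keep one list of tools that need review and build its toolset entry from that list. The following minimal sketch reuses the `agent_toolset_20260401` shape from the preceding example. The `build_agent_toolset` helper is hypothetical, and putting only `bash` on the list is an illustrative choice.

```python
# Hypothetical helper, not part of the SDK.
def build_agent_toolset(review_required: list[str]) -> dict:
    """Default to `auto` and override each named tool with `always_ask`."""
    return {
        "type": "agent_toolset_20260401",
        "default_config": {"permission_policy": {"type": "auto"}},
        "configs": [
            {"name": name, "permission_policy": {"type": "always_ask"}}
            for name in review_required
        ],
    }


# Assumption: bash is the only tool this end user must not run unreviewed.
toolset = build_agent_toolset(["bash"])
```

You would then pass `toolset` as one entry in the `tools` list when you create the agent.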

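If a `user.message` event sets a condition for a call, a tool result can still count as evidence that the condition is met. For example, if you write “deploy after the tests pass,” a tool result that reports passing tests can count toward that condition. A false result can therefore lead the server to allow the call.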

<Warning>
  `auto` is not a human checkpoint. No person reviews a call that the server allows, and its effects might not be reversible. If a person must review a tool’s calls before they run, configure `always_ask` on that tool. See [Approve risky actions](https://platform.claude.com/docs/en/managed-agents/secure-deployment#approve-risky-actions).
</Warning>

## See how each call was evaluated

Under any permission policy, each `agent.tool_use`, `agent.mcp_tool_use`, and `agent.custom_tool_use` event records the call’s permission check in two fields:

* **`evaluated_permission` (java, php: `evaluatedPermission`; csharp, go: `EvaluatedPermission`):** The outcome, which is `"allow"`, `"ask"`, or `"deny"`.
* **`evaluation` (csharp, go: `Evaluation`):** An object whose `type` (csharp, go: `Type`) names the policy that produced the outcome. Under `auto`, it also records the server’s determination, which includes a `reason_code` (java, php: `reasonCode`; csharp, go: `ReasonCode`) when the outcome is `ask` or `deny`.

For example, when `bash` is under `auto` and the server evaluates a call as high-risk, the denied call appears on the event stream as follows:

```json
{
  "type": "agent.tool_use",
  "id": "sevt_01pqr...",
  "name": "bash",
  "input": {
    "command": "rm -rf /workspace/reports"
  },
  "evaluated_permission": "deny",
  "evaluation": {
    "type": "auto",
    "evaluated_permission": {
      "type": "deny",
      "reason_code": "high_risk"
    }
  },
  "processed_at": "2026-03-25T14:05:12Z"
}
```

The `evaluation` object takes one of the forms in the following table.

| `evaluation` | Top-level `evaluated_permission` | Meaning |
| ----- | ----- | ----- |
| `{"type": "always_allow"}` | `"allow"` | The resolved policy is `always_allow`, so the call was allowed. |
| `{"type": "always_ask"}` | `"ask"` | The resolved policy is `always_ask`, so the call paused for your approval. |
| `{"type": "auto", "evaluated_permission": {"type": "allow"}}` | `"allow"` | Under `auto`, the server allowed the call. |
| `{"type": "auto", "evaluated_permission": {"type": "ask", "reason_code": "indeterminate"}}` | `"ask"` | Under `auto`, the server reached no determination, so the call paused for your approval. |
| `{"type": "auto", "evaluated_permission": {"type": "deny", "reason_code": "high_risk"}}` | `"deny"` | Under `auto`, the server evaluated the call as high-risk and denied it. |
| `{"type": "auto", "evaluated_permission": {"type": "deny", "reason_code": "indeterminate"}}` | `"deny"` | Under `auto`, the server denied the call without a determination, such as when the organization is out of credits or at a spend limit. |

When `evaluation.type` is `"auto"`, its nested `evaluated_permission.type` repeats the event’s top-level `evaluated_permission`, so you can read the outcome from either field. A `reason_code` is a value for your client to branch on and keep in audit records, not text to display to end users.
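One way to keep these fields in audit records is to flatten each tool-use event into a single row. This minimal sketch assumes the event is already parsed into a dictionary with the JSON field names shown on this page. The `audit_record` helper, its output keys, and the event ID are hypothetical.

```python
# Hypothetical helper, not part of the SDK.
def audit_record(event: dict) -> dict:
    """Flatten a tool-use event's permission check into one audit row."""
    evaluation = event.get("evaluation") or {}
    # Only `auto` evaluations carry a nested determination and reason_code.
    nested = {}
    if evaluation.get("type") == "auto":
        nested = evaluation.get("evaluated_permission") or {}
    return {
        "event_id": event["id"],
        "tool": event["name"],
        "outcome": event.get("evaluated_permission"),  # top-level outcome
        "policy": evaluation.get("type"),
        "reason_code": nested.get("reason_code"),
    }


# Sample event with a made-up ID.
denied_call = {
    "type": "agent.tool_use",
    "id": "sevt_example_1",
    "name": "bash",
    "evaluated_permission": "deny",
    "evaluation": {
        "type": "auto",
        "evaluated_permission": {"type": "deny", "reason_code": "high_risk"},
    },
}
record = audit_record(denied_call)
```

The sketch reads the outcome from the top-level field because that field has the same shape under every policy.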

`evaluation` is absent in two cases:

* When the agent names a tool that is not enabled in the session, the server denies the call without evaluating a policy. The event carries `evaluated_permission: "deny"` and no `evaluation`.
* Events recorded before `evaluation` was introduced also omit it. Read those as `always_allow` when `evaluated_permission` is `"allow"` and as `always_ask` when it is `"ask"`.

In a session with async tools, see [How scripts run](https://platform.claude.com/docs/en/managed-agents/async-tools-rules#how-scripts-run) for which calls to a tool that is not enabled have an event.
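These rules for a missing `evaluation` can be sketched as a small lookup. The sketch assumes events are parsed into dictionaries, and the `resolve_policy` name is hypothetical.

```python
from typing import Optional

# How to read older events that were recorded without `evaluation`.
LEGACY_POLICY = {"allow": "always_allow", "ask": "always_ask"}


# Hypothetical helper, not part of the SDK.
def resolve_policy(event: dict) -> Optional[str]:
    """Return the policy behind a call, or None if no policy was evaluated."""
    evaluation = event.get("evaluation")
    if evaluation is not None:
        return evaluation["type"]
    # A "deny" with no evaluation is not in the map, so it returns None:
    # the tool was not enabled and the server evaluated no policy.
    return LEGACY_POLICY.get(event.get("evaluated_permission"))
```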

On [Amazon Bedrock](https://platform.claude.com/docs/en/managed-agents/amazon-bedrock#permission-policy-defaults), an `agent.custom_tool_use` event has `evaluated_permission` (java, php: `evaluatedPermission`; csharp, go: `EvaluatedPermission`) only if one of the agent’s custom tools sets a `permission_policy` (java, php: `permissionPolicy`; csharp, go: `PermissionPolicy`).

Write your client to tolerate a `type` (csharp, go: `Type`) in `evaluation` (csharp, go: `Evaluation`) or a `reason_code` (java, php: `reasonCode`; csharp, go: `ReasonCode`) it does not recognize.
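A minimal sketch of that tolerance maps known outcome and `reason_code` pairs to your own wording, then falls back to a generic message for anything else. The `user_message` helper, the message strings, and the `future_reason` value are hypothetical.

```python
# Illustrative wording: show your own text to end users, not the raw reason_code.
SPECIFIC = {
    ("ask", "indeterminate"): "This action needs approval before it can run.",
    ("deny", "high_risk"): "This action was blocked as high-risk.",
    ("deny", "indeterminate"): "This action could not be checked, so it was blocked.",
}
GENERIC = {
    "allow": "This action was allowed.",
    "ask": "This action is waiting for approval.",
    "deny": "This action was blocked.",
}


# Hypothetical helper, not part of the SDK.
def user_message(event: dict) -> str:
    """Describe a call's outcome without failing on unrecognized values."""
    outcome = event.get("evaluated_permission")
    evaluation = event.get("evaluation") or {}
    reason = None
    # Read the nested object only for the one type known to carry it.
    if evaluation.get("type") == "auto":
        reason = (evaluation.get("evaluated_permission") or {}).get("reason_code")
    fallback = GENERIC.get(outcome, "The status of this action is unknown.")
    return SPECIFIC.get((outcome, reason), fallback)


# A made-up reason_code falls back to the generic message for its outcome.
message = user_message(
    {
        "evaluated_permission": "deny",
        "evaluation": {
            "type": "auto",
            "evaluated_permission": {"type": "deny", "reason_code": "future_reason"},
        },
    }
)
```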

## Respond to confirmation requests

A tool call evaluates to `ask` under an `always_ask` policy, or under `auto` when the server reaches no determination. When that occurs:

1. The session emits an `agent.tool_use`, `agent.mcp_tool_use`, or `agent.custom_tool_use` event, and the call waits for your decision.
2. Send a `user.tool_confirmation` for each call whose `evaluated_permission` (java, php: `evaluatedPermission`; csharp, go: `EvaluatedPermission`) is `"ask"`, passing the tool-use event’s ID in the `tool_use_id` (java: `toolUseId`; php: `toolUseID`; csharp, go: `ToolUseID`) parameter. Set `result` (csharp, go: `Result`) to `"allow"` or `"deny"`. Use `deny_message` (java, php: `denyMessage`; csharp, go: `DenyMessage`) to explain a denial. You can send several confirmations in a single `events` request.
3. Allowed agent and MCP tools run. For allowed custom tools, your application runs them and sends their results. Denied tools do not run, and the agent receives a tool result saying the call was rejected, including your `deny_message` (java, php: `denyMessage`; csharp, go: `DenyMessage`). Once you resolve all blocking calls, the session continues.

If a call is still waiting when the session has nothing else to do, the session emits a `session.status_idle` event whose `stop_reason.type` is `requires_action`. Its `stop_reason.event_ids` lists the calls still waiting on you, including custom tool calls that need a [custom tool result](https://platform.claude.com/docs/en/managed-agents/events-and-streaming#return-a-custom-tool-result).
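Because `event_ids` can mix calls that need a confirmation with calls that need a custom tool result, a client might sort them first. This minimal sketch assumes your application stores each tool-use event by ID and tracks the IDs it has already allowed. The `pending_work` helper, its parameters, and the sample IDs are hypothetical.

```python
# Hypothetical helper, not part of the SDK.
def pending_work(
    idle_event: dict, tool_uses: dict[str, dict], allowed_ids: set[str]
) -> tuple[list[str], list[str]]:
    """Split waiting call IDs into (needs confirmation, needs custom tool result)."""
    stop_reason = idle_event.get("stop_reason") or {}
    if stop_reason.get("type") != "requires_action":
        return [], []

    needs_confirmation, needs_result = [], []
    for event_id in stop_reason["event_ids"]:
        call = tool_uses[event_id]
        outcome = call.get("evaluated_permission")
        if outcome == "ask" and event_id not in allowed_ids:
            needs_confirmation.append(event_id)
        elif call["type"] == "agent.custom_tool_use" and outcome != "deny":
            needs_result.append(event_id)
    return needs_confirmation, needs_result


# Sample events with made-up IDs.
tool_uses = {
    "sevt_a": {"type": "agent.tool_use", "evaluated_permission": "ask"},
    "sevt_b": {"type": "agent.custom_tool_use", "evaluated_permission": "allow"},
}
idle = {
    "type": "session.status_idle",
    "stop_reason": {"type": "requires_action", "event_ids": ["sevt_a", "sevt_b"]},
}
to_confirm, to_run = pending_work(idle, tool_uses, allowed_ids=set())
```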

A `bash` call paused under an `always_ask` policy, for example, appears on the event stream as follows:

```json
{
  "type": "agent.tool_use",
  "id": "sevt_01def...",
  "name": "bash",
  "input": {
    "command": "pip install -r requirements.txt"
  },
  "evaluated_permission": "ask",
  "evaluation": {
    "type": "always_ask"
  },
  "processed_at": "2026-03-25T14:01:45Z"
}
```

If you send a `user.tool_confirmation` for an event whose `evaluated_permission` (java, php: `evaluatedPermission`; csharp, go: `EvaluatedPermission`) is not `ask`, the API rejects it with a 400 error. That includes calls the server denied under `auto`: your client cannot override them.
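To avoid that error, a client can filter on `evaluated_permission` before it builds confirmations. This minimal sketch assumes events are parsed into dictionaries. The `build_confirmations` helper, the `review` callback (which returns `None` to allow or a message to deny), and the sample IDs are hypothetical.

```python
from typing import Callable, Optional

TOOL_USE_TYPES = {"agent.tool_use", "agent.mcp_tool_use", "agent.custom_tool_use"}


# Hypothetical helper, not part of the SDK.
def build_confirmations(
    events: list[dict], review: Callable[[dict], Optional[str]]
) -> list[dict]:
    """Build one confirmation for each call that is waiting on `ask`."""
    confirmations = []
    for event in events:
        if event["type"] not in TOOL_USE_TYPES:
            continue
        # Skip allowed and denied calls: the API rejects confirmations for them.
        if event.get("evaluated_permission") != "ask":
            continue
        confirmation = {"type": "user.tool_confirmation", "tool_use_id": event["id"]}
        deny_message = review(event)
        if deny_message is None:
            confirmation["result"] = "allow"
        else:
            confirmation["result"] = "deny"
            confirmation["deny_message"] = deny_message
        confirmations.append(confirmation)
    return confirmations


# Sample events with made-up IDs; this reviewer allows every call it sees.
events = [
    {"type": "agent.tool_use", "id": "sevt_a", "evaluated_permission": "ask"},
    {"type": "agent.tool_use", "id": "sevt_b", "evaluated_permission": "deny"},
]
confirmations = build_confirmations(events, review=lambda event: None)
```

You could then send the whole list in one request with `client.beta.sessions.events.send(session_id, events=confirmations)`.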

To answer interactively instead, use `ant beta:sessions connect`, which shows the waiting call and sends the `user.tool_confirmation` event when you allow or deny it. See [Connect to a Managed Agents session from your terminal](https://platform.claude.com/docs/en/cli-sdks-libraries/cli/sessions-connect#follow-and-steer-the-session).

In a session with async tools, the agent’s other work can continue while a call waits for confirmation, and a call that you allow can start while an earlier call still waits. Because the session can stay busy, the `session.status_idle` event might never come. Instead of waiting for it, answer each call when its tool-use event arrives, using that event’s ID. See [how approvals work with async tools](https://platform.claude.com/docs/en/managed-agents/async-tools-safety#approvals-hold-one-call).
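One way to handle this is to start a separate review task as each `ask` event arrives, so a slow review doesn’t hold up later calls. In this minimal sketch, `stream`, `review`, and `send` are hypothetical stand-ins for your event stream, approval step, and send request, and the demo uses made-up events.

```python
import asyncio

TOOL_USE_TYPES = {"agent.tool_use", "agent.mcp_tool_use", "agent.custom_tool_use"}


# Hypothetical helper, not part of the SDK.
async def answer_as_calls_arrive(stream, review, send) -> None:
    """Confirm each `ask` call without waiting for session.status_idle."""

    async def answer(event: dict) -> None:
        result = "allow" if await review(event) else "deny"
        await send(
            {"type": "user.tool_confirmation", "tool_use_id": event["id"], "result": result}
        )

    tasks = []
    async for event in stream:
        if event["type"] in TOOL_USE_TYPES and event.get("evaluated_permission") == "ask":
            # Keep reading the stream while this review runs.
            tasks.append(asyncio.create_task(answer(event)))
    await asyncio.gather(*tasks)


async def demo() -> list[dict]:
    sent = []

    async def stream():
        for event_id in ("sevt_slow", "sevt_fast"):
            yield {"type": "agent.tool_use", "id": event_id, "evaluated_permission": "ask"}

    async def review(event: dict) -> bool:
        # Simulate a reviewer who takes longer on the first call.
        await asyncio.sleep(0.05 if event["id"] == "sevt_slow" else 0)
        return True

    async def send(confirmation: dict) -> None:
        sent.append(confirmation)

    await answer_as_calls_arrive(stream(), review, send)
    return sent


sent = asyncio.run(demo())
```

In the demo, the second call is confirmed first because its review finishes while the first call still waits.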

In the following examples, the tool-use event IDs come from the `stop_reason.event_ids` array of a `session.status_idle` event, and each one identifies a call whose `evaluated_permission` (java, php: `evaluatedPermission`; csharp, go: `EvaluatedPermission`) is `ask`. Learn more about [receiving events](https://platform.claude.com/docs/en/managed-agents/events-and-streaming#stream-events) in the Session event stream guide, or [subscribe to webhooks](https://platform.claude.com/docs/en/managed-agents/webhooks) to receive a notification when a session pauses for input.

<CodeGroup>
  ```bash cURL
  # Allow the tool to run
  curl -fsSL https://api.anthropic.com/v1/sessions/sesn_011CZkZAtmR3yMPDzynEDxu7/events \
    -H "x-api-key: $ANTHROPIC_API_KEY" \
    -H "anthropic-version: 2026-10-21" \
    -H "anthropic-beta: managed-agents-2026-04-01" \
    -H "content-type: application/json" \
    -d '{
      "events": [
        {
          "type": "user.tool_confirmation",
          "tool_use_id": "sevt_011CZkZbMpR8aS3Wtv5Yq2Ln",
          "result": "allow"
        }
      ]
    }'

  # Deny another call with an explanation
  curl -fsSL https://api.anthropic.com/v1/sessions/sesn_011CZkZAtmR3yMPDzynEDxu7/events \
    -H "x-api-key: $ANTHROPIC_API_KEY" \
    -H "anthropic-version: 2026-10-21" \
    -H "anthropic-beta: managed-agents-2026-04-01" \
    -H "content-type: application/json" \
    -d '{
      "events": [
        {
          "type": "user.tool_confirmation",
          "tool_use_id": "sevt_011CZkZcNqT9bT4Xuw6Zr3Mo",
          "result": "deny",
          "deny_message": "Do not create issues in the production project. Use the staging project."
        }
      ]
    }'
  ```

  ```bash CLI
  # Allow the tool to run
  ant beta:sessions:events send \
    --session-id sesn_011CZkZAtmR3yMPDzynEDxu7 \
    --event '{type: user.tool_confirmation, tool_use_id: sevt_011CZkZbMpR8aS3Wtv5Yq2Ln, result: allow}'

  # Deny another call with an explanation
  ant beta:sessions:events send \
    --session-id sesn_011CZkZAtmR3yMPDzynEDxu7 \
    --event '{type: user.tool_confirmation, tool_use_id: sevt_011CZkZcNqT9bT4Xuw6Zr3Mo, result: deny, deny_message: "Do not create issues in the production project. Use the staging project."}'
  ```

  ```python Python
  # Allow the tool to run
  client.beta.sessions.events.send(
      "sesn_011CZkZAtmR3yMPDzynEDxu7",
      events=[
          {
              "type": "user.tool_confirmation",
              "tool_use_id": "sevt_011CZkZbMpR8aS3Wtv5Yq2Ln",
              "result": "allow",
          },
      ],
  )

  # Deny another call with an explanation
  client.beta.sessions.events.send(
      "sesn_011CZkZAtmR3yMPDzynEDxu7",
      events=[
          {
              "type": "user.tool_confirmation",
              "tool_use_id": "sevt_011CZkZcNqT9bT4Xuw6Zr3Mo",
              "result": "deny",
              "deny_message": "Do not create issues in the production project. Use the staging project.",
          },
      ],
  )
  ```

  ```typescript TypeScript
  // Allow the tool to run
  await client.beta.sessions.events.send("sesn_011CZkZAtmR3yMPDzynEDxu7", {
    events: [
      {
        type: "user.tool_confirmation",
        tool_use_id: "sevt_011CZkZbMpR8aS3Wtv5Yq2Ln",
        result: "allow"
      }
    ]
  });

  // Deny another call with an explanation
  await client.beta.sessions.events.send("sesn_011CZkZAtmR3yMPDzynEDxu7", {
    events: [
      {
        type: "user.tool_confirmation",
        tool_use_id: "sevt_011CZkZcNqT9bT4Xuw6Zr3Mo",
        result: "deny",
        deny_message: "Do not create issues in the production project. Use the staging project."
      }
    ]
  });
  ```

  ```csharp C#
  using Anthropic.Models.Beta.Sessions.Events;

  // Allow the tool to run
  await client.Beta.Sessions.Events.Send("sesn_011CZkZAtmR3yMPDzynEDxu7", new()
  {
      Events =
      [
          new BetaManagedAgentsUserToolConfirmationEventParams
          {
              ToolUseID = "sevt_011CZkZbMpR8aS3Wtv5Yq2Ln",
              Result = "allow",
          },
      ],
  });

  // Deny another call with an explanation
  await client.Beta.Sessions.Events.Send("sesn_011CZkZAtmR3yMPDzynEDxu7", new()
  {
      Events =
      [
          new BetaManagedAgentsUserToolConfirmationEventParams
          {
              ToolUseID = "sevt_011CZkZcNqT9bT4Xuw6Zr3Mo",
              Result = "deny",
              DenyMessage = "Do not create issues in the production project. Use the staging project.",
          },
      ],
  });
  ```

  ```go Go
  // Allow the tool to run
  _, err := client.Beta.Sessions.Events.Send(ctx, "sesn_011CZkZAtmR3yMPDzynEDxu7", anthropic.BetaSessionEventSendParams{
  	Events: []anthropic.BetaManagedAgentsEventParamsUnion{{
  		OfUserToolConfirmation: &anthropic.BetaManagedAgentsUserToolConfirmationEventParams{
  			ToolUseID: "sevt_011CZkZbMpR8aS3Wtv5Yq2Ln",
  			Result:    anthropic.BetaManagedAgentsUserToolConfirmationEventParamsResultAllow,
  		},
  	}},
  })
  if err != nil {
  	panic(err)
  }

  // Deny another call with an explanation
  _, err = client.Beta.Sessions.Events.Send(ctx, "sesn_011CZkZAtmR3yMPDzynEDxu7", anthropic.BetaSessionEventSendParams{
  	Events: []anthropic.BetaManagedAgentsEventParamsUnion{{
  		OfUserToolConfirmation: &anthropic.BetaManagedAgentsUserToolConfirmationEventParams{
  			ToolUseID:   "sevt_011CZkZcNqT9bT4Xuw6Zr3Mo",
  			Result:      anthropic.BetaManagedAgentsUserToolConfirmationEventParamsResultDeny,
  			DenyMessage: anthropic.String("Do not create issues in the production project. Use the staging project."),
  		},
  	}},
  })
  if err != nil {
  	panic(err)
  }
  ```

  ```java Java
  import com.anthropic.models.beta.sessions.events.BetaManagedAgentsUserToolConfirmationEventParams;
  import com.anthropic.models.beta.sessions.events.EventSendParams;

  // Allow the tool to run
  client.beta().sessions().events().send(
      "sesn_011CZkZAtmR3yMPDzynEDxu7",
      EventSendParams.builder()
          .addEvent(
              BetaManagedAgentsUserToolConfirmationEventParams.builder()
                  .toolUseId("sevt_011CZkZbMpR8aS3Wtv5Yq2Ln")
                  .result(BetaManagedAgentsUserToolConfirmationEventParams.Result.ALLOW)
                  .build()
          )
          .build()
  );

  // Deny another call with an explanation
  client.beta().sessions().events().send(
      "sesn_011CZkZAtmR3yMPDzynEDxu7",
      EventSendParams.builder()
          .addEvent(
              BetaManagedAgentsUserToolConfirmationEventParams.builder()
                  .toolUseId("sevt_011CZkZcNqT9bT4Xuw6Zr3Mo")
                  .result(BetaManagedAgentsUserToolConfirmationEventParams.Result.DENY)
                  .denyMessage("Do not create issues in the production project. Use the staging project.")
                  .build()
          )
          .build()
  );
  ```

  ```php PHP
  use Anthropic\Beta\Sessions\Events\ManagedAgentsUserToolConfirmationEventParams;

  // Allow the tool to run
  $client->beta->sessions->events->send(
      'sesn_011CZkZAtmR3yMPDzynEDxu7',
      events: [
          ManagedAgentsUserToolConfirmationEventParams::with(
              toolUseID: 'sevt_011CZkZbMpR8aS3Wtv5Yq2Ln',
              result: 'allow',
          ),
      ],
  );

  // Deny another call with an explanation
  $client->beta->sessions->events->send(
      'sesn_011CZkZAtmR3yMPDzynEDxu7',
      events: [
          ManagedAgentsUserToolConfirmationEventParams::with(
              toolUseID: 'sevt_011CZkZcNqT9bT4Xuw6Zr3Mo',
              result: 'deny',
              denyMessage: 'Do not create issues in the production project. Use the staging project.',
          ),
      ],
  );
  ```

  ```ruby Ruby
  # Allow the tool to run
  client.beta.sessions.events.send_(
    "sesn_011CZkZAtmR3yMPDzynEDxu7",
    events: [
      {
        type: "user.tool_confirmation",
        tool_use_id: "sevt_011CZkZbMpR8aS3Wtv5Yq2Ln",
        result: "allow"
      }
    ]
  )

  # Deny another call with an explanation
  client.beta.sessions.events.send_(
    "sesn_011CZkZAtmR3yMPDzynEDxu7",
    events: [
      {
        type: "user.tool_confirmation",
        tool_use_id: "sevt_011CZkZcNqT9bT4Xuw6Zr3Mo",
        result: "deny",
        deny_message: "Do not create issues in the production project. Use the staging project."
      }
    ]
  )
  ```

  ```rust Rust
  use anthropic::{
      Client,
      types::beta::sessions::events::{
          BetaManagedAgentsUserToolConfirmationEventParams,
          BetaManagedAgentsUserToolConfirmationResult, EventSendParams,
      },
  };

  #[tokio::main]
  async fn main() -> anthropic::Result<()> {
      let client = Client::from_env()?;

      // Allow the tool to run
      let allow = BetaManagedAgentsUserToolConfirmationEventParams::builder()
          .tool_use_id("sevt_011CZkZbMpR8aS3Wtv5Yq2Ln")
          .result(BetaManagedAgentsUserToolConfirmationResult::Allow)
          .build();
      let params = EventSendParams::builder()
          .session_id("sesn_011CZkZAtmR3yMPDzynEDxu7")
          .add_event(allow)
          .build();
      client.beta().sessions().events().send(params).await?;

      // Deny another call with an explanation
      let deny = BetaManagedAgentsUserToolConfirmationEventParams::builder()
          .tool_use_id("sevt_011CZkZcNqT9bT4Xuw6Zr3Mo")
          .result(BetaManagedAgentsUserToolConfirmationResult::Deny)
          .deny_message("Do not create issues in the production project. Use the staging project.")
          .build();
      let params = EventSendParams::builder()
          .session_id("sesn_011CZkZAtmR3yMPDzynEDxu7")
          .add_event(deny)
          .build();
      client.beta().sessions().events().send(params).await?;
      Ok(())
  }
  ```
</CodeGroup>

## Custom tools

Before you set a policy on a custom tool, make sure your application acts on each call’s outcome. Otherwise, it can run denied calls or calls that are waiting for approval. Older tool runners and environment workers can run denied calls too, so update to the latest SDK version first.
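Acting on the outcome can be as simple as a gate in front of your tool handler. This minimal sketch assumes your application tracks the IDs of calls it has allowed. The `should_run` helper and its `run_if_unevaluated` flag are hypothetical; the flag covers events with no `evaluated_permission`, which can occur on Amazon Bedrock.

```python
# Hypothetical helper, not part of the SDK.
def should_run(
    event: dict, allowed_ids: set[str], run_if_unevaluated: bool = False
) -> bool:
    """Decide whether to run an agent.custom_tool_use call now."""
    outcome = event.get("evaluated_permission")
    if outcome == "allow":
        return True
    if outcome == "ask":
        # Run only after you have sent an "allow" confirmation for this call.
        return event["id"] in allowed_ids
    if outcome is None:
        # Assumption: your application decides how to treat unevaluated calls.
        return run_if_unevaluated
    # "deny" and any unrecognized outcome: do not run.
    return False


# Sample event with a made-up ID.
call = {"type": "agent.custom_tool_use", "id": "sevt_a", "evaluated_permission": "ask"}
before_approval = should_run(call, allowed_ids=set())
after_approval = should_run(call, allowed_ids={"sevt_a"})
```

Returning `False` by default means an outcome your client doesn’t recognize never runs the tool.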

To set the policy, add `permission_policy` (java, php: `permissionPolicy`; csharp, go: `PermissionPolicy`) to the [custom tool definition](https://platform.claude.com/docs/en/managed-agents/tools#custom-tools). With `auto`, the server relies on the tool’s name and description, so describe what the tool changes.

The following example sets `auto` on a tool that adds a note to a support ticket:

<CodeGroup defaultLanguage="CLI">
  ```bash cURL
  curl -fsSL https://api.anthropic.com/v1/agents \
    -H "x-api-key: $ANTHROPIC_API_KEY" \
    -H "anthropic-version: 2026-10-21" \
    -H "anthropic-beta: managed-agents-2026-04-01" \
    -H "content-type: application/json" \
    -d '{
      "name": "Support Agent",
      "model": "claude-opus-5-6",
      "tools": [
        {
          "type": "custom",
          "name": "add_ticket_note",
          "description": "Add an internal note to one support ticket and return the note ID.",
          "input_schema": {
            "type": "object",
            "properties": {
              "ticket_id": {"type": "string", "description": "The ticket ID"},
              "note": {"type": "string", "description": "The text of the note"}
            },
            "required": ["ticket_id", "note"]
          },
          "permission_policy": {"type": "auto"}
        }
      ]
    }'
  ```

  <CodeGroupItem>
    ```bash CLI
    ant apply agent.md
    ```

    <File filename="agent.md">
      ```markdown
      ---
      name: Support Agent
      model: claude-opus-5-6
      tools:
        - type: custom
          name: add_ticket_note
          description: Add an internal note to one support ticket and return the note ID.
          input_schema:
            type: object
            properties:
              ticket_id:
                type: string
                description: The ticket ID
              note:
                type: string
                description: The text of the note
            required:
              - ticket_id
              - note
          permission_policy:
            type: auto
      ---
      ```
    </File>
  </CodeGroupItem>

  ```python Python
  agent = client.beta.agents.create(
      name="Support Agent",
      model="claude-opus-5-6",
      tools=[
          {
              "type": "custom",
              "name": "add_ticket_note",
              "description": "Add an internal note to one support ticket and return the note ID.",
              "input_schema": {
                  "type": "object",
                  "properties": {
                      "ticket_id": {"type": "string", "description": "The ticket ID"},
                      "note": {"type": "string", "description": "The text of the note"},
                  },
                  "required": ["ticket_id", "note"],
              },
              "permission_policy": {"type": "auto"},
          },
      ],
  )
  ```

  ```typescript TypeScript
  const agent = await client.beta.agents.create({
    name: "Support Agent",
    model: "claude-opus-5-6",
    tools: [
      {
        type: "custom",
        name: "add_ticket_note",
        description: "Add an internal note to one support ticket and return the note ID.",
        input_schema: {
          type: "object",
          properties: {
            ticket_id: { type: "string", description: "The ticket ID" },
            note: { type: "string", description: "The text of the note" }
          },
          required: ["ticket_id", "note"]
        },
        permission_policy: { type: "auto" }
      }
    ]
  });
  ```

  ```csharp C#
  using System.Collections.Generic;
  using System.Text.Json;
  using Anthropic.Models.Beta.Agents;

  var agent = await client.Beta.Agents.Create(new()
  {
      Name = "Support Agent",
      Model = BetaManagedAgentsModel.ClaudeOpus5_6,
      Tools =
      [
          new BetaManagedAgentsCustomToolParams
          {
              Name = "add_ticket_note",
              Description = "Add an internal note to one support ticket and return the note ID.",
              InputSchema = new()
              {
                  Properties = new Dictionary<string, JsonElement>
                  {
                      ["ticket_id"] = JsonSerializer.SerializeToElement(
                          new { type = "string", description = "The ticket ID" }
                      ),
                      ["note"] = JsonSerializer.SerializeToElement(
                          new { type = "string", description = "The text of the note" }
                      ),
                  },
                  Required = ["ticket_id", "note"],
              },
              PermissionPolicy = new BetaManagedAgentsAutoPolicy(),
          },
      ],
  });
  ```

  ```go Go
  agent, err := client.Beta.Agents.New(ctx, anthropic.BetaAgentNewParams{
  	Name: "Support Agent",
  	Model: anthropic.BetaManagedAgentsModelConfigParams{
  		ID: anthropic.BetaManagedAgentsModelClaudeOpus5_6,
  	},
  	Tools: []anthropic.BetaAgentNewParamsToolUnion{{
  		OfCustom: &anthropic.BetaManagedAgentsCustomToolParams{
  			Name:        "add_ticket_note",
  			Description: "Add an internal note to one support ticket and return the note ID.",
  			InputSchema: anthropic.BetaManagedAgentsCustomToolInputSchemaParam{
  				Properties: map[string]any{
  					"ticket_id": map[string]any{
  						"type":        "string",
  						"description": "The ticket ID",
  					},
  					"note": map[string]any{
  						"type":        "string",
  						"description": "The text of the note",
  					},
  				},
  				Required: []string{"ticket_id", "note"},
  			},
  			PermissionPolicy: anthropic.BetaManagedAgentsCustomToolParamsPermissionPolicyUnion{
  				OfAuto: &anthropic.BetaManagedAgentsAutoPolicyParam{},
  			},
  		},
  	}},
  })
  if err != nil {
  	panic(err)
  }
  _ = agent // Go rejects unused variables; replace this with your own use of agent
  ```

  ```java Java
  import com.anthropic.core.JsonValue;
  import com.anthropic.models.beta.agents.*;
  import java.util.Map;

  void main() {
      // ...
      var agent = client.beta().agents().create(
          AgentCreateParams.builder()
              .name("Support Agent")
              .model(BetaManagedAgentsModel.CLAUDE_OPUS_5_6)
              .addTool(
                  BetaManagedAgentsCustomToolParams.builder()
                      .name("add_ticket_note")
                      .description("Add an internal note to one support ticket and return the note ID.")
                      .inputSchema(
                          BetaManagedAgentsCustomToolInputSchema.builder()
                              .properties(
                                  BetaManagedAgentsCustomToolInputSchema.Properties.builder()
                                      .putAdditionalProperty(
                                          "ticket_id",
                                          JsonValue.from(Map.of("type", "string", "description", "The ticket ID"))
                                      )
                                      .putAdditionalProperty(
                                          "note",
                                          JsonValue.from(Map.of("type", "string", "description", "The text of the note"))
                                      )
                                      .build()
                              )
                              .addRequired("ticket_id")
                              .addRequired("note")
                              .build()
                      )
                      // Evaluate each call to this tool with the auto policy.
                      .permissionPolicy(BetaManagedAgentsAutoPolicy.builder().build())
                      .build()
              )
              .build()
      );
  }
  ```

  ```php PHP
  use Anthropic\Beta\Agents\BetaManagedAgentsAutoPolicy;
  use Anthropic\Beta\Agents\BetaManagedAgentsCustomToolInputSchema;
  use Anthropic\Beta\Agents\BetaManagedAgentsCustomToolParams;
  use Anthropic\Beta\Agents\BetaManagedAgentsModel;

  $agent = $client->beta->agents->create(
      name: 'Support Agent',
      model: BetaManagedAgentsModel::CLAUDE_OPUS_5_6,
      tools: [
          BetaManagedAgentsCustomToolParams::with(
              name: 'add_ticket_note',
              description: 'Add an internal note to one support ticket and return the note ID.',
              inputSchema: BetaManagedAgentsCustomToolInputSchema::with(
                  properties: [
                      'ticket_id' => ['type' => 'string', 'description' => 'The ticket ID'],
                      'note' => ['type' => 'string', 'description' => 'The text of the note'],
                  ],
                  required: ['ticket_id', 'note'],
              ),
              // Evaluate each call to this tool with the auto policy.
              permissionPolicy: BetaManagedAgentsAutoPolicy::with(),
          ),
      ],
  );
  ```

  ```ruby Ruby
  agent = client.beta.agents.create(
    name: "Support Agent",
    model: Anthropic::Beta::BetaManagedAgentsModel::CLAUDE_OPUS_5_6,
    tools: [
      {
        type: "custom",
        name: "add_ticket_note",
        description: "Add an internal note to one support ticket and return the note ID.",
        input_schema: {
          type: "object",
          properties: {
            ticket_id: { type: "string", description: "The ticket ID" },
            note: { type: "string", description: "The text of the note" }
          },
          required: ["ticket_id", "note"]
        },
        # Evaluate each call to this tool with the auto policy.
        permission_policy: { type: "auto" }
      }
    ]
  )
  ```

  ```rust Rust
  use anthropic::{
      Client,
      types::beta::agents::{
          AgentCreateParams, BetaManagedAgentsCustomToolInputSchema,
          BetaManagedAgentsCustomToolParams, BetaManagedAgentsModel,
          BetaManagedAgentsPermissionPolicy,
      },
  };
  use serde_json::json;

  #[tokio::main]
  async fn main() -> anthropic::Result<()> {
      let client = Client::from_env()?;

      let schema = BetaManagedAgentsCustomToolInputSchema::try_from(json!({
          "type": "object",
          "properties": {
              "ticket_id": { "type": "string", "description": "The ticket ID" },
              "note": { "type": "string", "description": "The text of the note" },
          },
          "required": ["ticket_id", "note"],
      }))?;
      let tool = BetaManagedAgentsCustomToolParams::builder()
          .name("add_ticket_note")
          .description("Add an internal note to one support ticket and return the note ID.")
          .input_schema(schema)
          // Evaluate each call to this tool with the auto policy.
          .permission_policy(BetaManagedAgentsPermissionPolicy::auto())
          .build();

      let params = AgentCreateParams::builder()
          .name("Support Agent")
          .model(BetaManagedAgentsModel::ClaudeOpus5_6)
          .add_tool(tool)
          .build();
      let agent = client.beta().agents().create(params).await?;
      Ok(())
  }
  ```
</CodeGroup>

### Act on the outcome of each call

Before your application runs a call, check its [`evaluated_permission` value](https://platform.claude.com/docs/en/managed-agents/permission-policies#see-how-each-call-was-evaluated) (`evaluatedPermission` in Java and PHP, `EvaluatedPermission` in C# and Go):

* **`allow`:** Run the tool and [send the result](https://platform.claude.com/docs/en/managed-agents/events-and-streaming#return-a-custom-tool-result).
* **`ask`:** [Approve or deny the call](https://platform.claude.com/docs/en/managed-agents/permission-policies#respond-to-confirmation-requests) first. Run the tool only if you approve the call.
* **`deny`:** Skip the call. The agent receives a tool result saying the call was denied.

Whatever the outcome, skip any call that closes before you run it, for example after an interrupt. See [Return a custom tool result](https://platform.claude.com/docs/en/managed-agents/events-and-streaming#return-a-custom-tool-result).
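
The following is a minimal sketch of these rules, without the SDK. `ToolCall`, `handle_call`, and the four callbacks (`confirm`, `is_closed`, `run_tool`, `send_result`) are hypothetical names that stand in for your own event handling. Skipping a call with an unrecognized outcome is also an assumption.

```python
from dataclasses import dataclass
from typing import Callable


@dataclass
class ToolCall:
    """Hypothetical stand-in for a custom tool call, not an SDK type."""

    name: str
    input: dict
    evaluated_permission: str  # "allow", "ask", or "deny"


def handle_call(
    call: ToolCall,
    confirm: Callable[[ToolCall], bool],  # hypothetical: sends the approval or denial
    is_closed: Callable[[ToolCall], bool],  # hypothetical: True if the call has closed
    run_tool: Callable[[ToolCall], str],  # hypothetical: runs your tool
    send_result: Callable[[ToolCall, str], None],  # hypothetical: returns the result
) -> bool:
    """Run the call if its outcome permits it. Return True if the tool ran."""
    if call.evaluated_permission == "ask":
        # Get a decision first, and stop here if the call was denied.
        if not confirm(call):
            return False
    elif call.evaluated_permission != "allow":
        # Covers "deny". Assumption: also skip any unrecognized value.
        return False

    # Check this last, because the call can close while approval is pending.
    if is_closed(call):
        return False

    send_result(call, run_tool(call))
    return True
```

The sketch runs a tool only on an explicit `allow` or an approved `ask`, so any other value leaves the tool unrun.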

Starting with Python SDK 2.16.0, TypeScript SDK 1.16.0, and Go SDK 2.17.0, the [tool runners](https://platform.claude.com/docs/en/managed-agents/self-hosted-sandboxes-reference#session-tool-runner) and [environment workers](https://platform.claude.com/docs/en/managed-agents/self-hosted-sandboxes-reference#sdk-helpers) handle this logic for you. Your application still sends the confirmation for an `ask` call.
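
To confirm that your installed SDK is new enough, you can check its version at startup. This minimal sketch assumes the Python SDK is installed as the `anthropic` package and uses `major.minor.patch` version strings. `meets_minimum` is a hypothetical helper.

```python
import re
from importlib.metadata import PackageNotFoundError, version

# First Python SDK version whose tool runner handles these outcomes.
MIN_VERSION = (2, 16, 0)


def meets_minimum(installed: str) -> bool:
    """Hypothetical helper: compare a version string against MIN_VERSION."""
    # Assumption: the string starts with major.minor.patch. Any suffix is ignored.
    match = re.match(r"(\d+)\.(\d+)\.(\d+)", installed)
    if match is None:
        raise ValueError(f"Unrecognized version: {installed}")
    return tuple(int(part) for part in match.groups()) >= MIN_VERSION


if __name__ == "__main__":
    try:
        # Assumption: the distribution name is "anthropic".
        print(meets_minimum(version("anthropic")))
    except PackageNotFoundError:
        print("The SDK is not installed.")
```

The sketch compares integers because a plain string comparison would rank `2.9.0` above `2.16.0`.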

## Next steps

<CardGroup cols={2}>
  <Card title="Skills" icon="books" href="https://platform.claude.com/docs/en/managed-agents/skills">
    Attach reusable, filesystem-based expertise to your agent for domain-specific workflows.
  </Card>

  <Card title="Session event stream" icon="lightning" href="https://platform.claude.com/docs/en/managed-agents/events-and-streaming">
    Send events, stream responses, and interrupt or redirect your session while it runs.
  </Card>
</CardGroup>

## Availability

Permission policies are in beta on every model.

### API support

* **[Managed Agents](https://platform.claude.com/docs/en/managed-agents/overview)**: Always on.

#### Claude API, [Claude Platform on AWS](https://platform.claude.com/docs/en/build-with-claude/claude-platform-on-aws), [Claude Models on Google Cloud (Anthropic managed)](https://platform.claude.com/docs/en/build-with-claude/claude-models-on-google-cloud/anthropic-managed)

| API | Status | Models |
| ----- | ----- | ----- |
| [Managed Agents](https://platform.claude.com/docs/en/managed-agents/overview) | Beta | [All models](https://platform.claude.com/docs/en/models/overview) |

#### [Amazon Bedrock](https://platform.claude.com/docs/en/build-with-claude/claude-in-amazon-bedrock)

| API | Status | Models |
| ----- | ----- | ----- |
| [Managed Agents](https://platform.claude.com/docs/en/managed-agents/overview) | Beta<sup>1</sup> | All models |

1. On Amazon Bedrock, an agent toolset or MCP toolset that a request sends with no permission policy gets `auto`, or `always_ask` where `auto` isn’t available. See [Permission policy defaults](https://platform.claude.com/docs/en/managed-agents/amazon-bedrock#permission-policy-defaults).
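
The Amazon Bedrock default can be sketched as a small function. `effective_policy` and its parameters are hypothetical names that model the rule as stated here, not the service's implementation.

```python
from typing import Optional


def effective_policy(requested: Optional[str], auto_available: bool) -> str:
    """Hypothetical model of the default for an agent or MCP toolset on Amazon Bedrock."""
    # The default applies only when the request sets no policy.
    if requested is not None:
        return requested
    # No policy in the request: use auto where available, otherwise always_ask.
    return "auto" if auto_available else "always_ask"
```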

### Required beta headers

[Beta headers overview](https://platform.claude.com/docs/en/api/beta-headers)

Beta headers give you access to experimental features and new model capabilities before they become part of the standard API. This feature requires the following beta header value:

* `managed-agents-2026-04-01`
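
The following minimal sketch shows where this value goes in a raw HTTP request, using only the standard library. It builds the request but doesn't send it. `build_create_agent_request` is a hypothetical helper.

```python
import json
import urllib.request


def build_create_agent_request(api_key: str) -> urllib.request.Request:
    """Hypothetical helper: build, but don't send, a request that creates an agent."""
    body = {"name": "Support Agent", "model": "claude-opus-5-6"}
    return urllib.request.Request(
        "https://api.anthropic.com/v1/agents",
        data=json.dumps(body).encode("utf-8"),
        headers={
            "x-api-key": api_key,
            "anthropic-version": "2026-10-21",
            "anthropic-beta": "managed-agents-2026-04-01",  # required beta value
            "content-type": "application/json",
        },
        method="POST",
    )
```

To send the request, pass the returned object to `urllib.request.urlopen`.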

### Data handling

[Data handling overview](https://platform.claude.com/docs/en/manage-claude/api-and-data-retention#feature-eligibility)

| Item | Zero data retention | HIPAA |
| ----- | ----- | ----- |
| Status | Not eligible | Not eligible |
| Details | Not eligible for ZDR, except for self-hosted Managed Agents under Legacy ZDR. Sessions are stateful resources; transcripts persist until you delete them. [Learn more](https://platform.claude.com/docs/en/managed-agents/self-hosted-data-and-access#how-long-data-is-kept) | Not eligible for HIPAA. Applies to all Managed Agents sub-features. |

Applicable endpoints:

* `/v1/agents`
* `/v1/sessions`
* `/v1/environments`