---
title: Restrict web search and web fetch domains
url: https://platform.claude.com/docs/en/managed-agents/tools-web-restrictions
description: Control which sites an agent's web search and web fetch tools can reach, cap fetched content, and localize search results.
featureMetadata:
  topic:
    title: Managed Agents
    url: https://platform.claude.com/docs/en/managed-agents/overview
  betaHeader: managed-agents-2026-04-01
  supportedModels:
    - claude-fable-5-2
    - claude-mythos-5-2
    - claude-fable-5-1
    - claude-mythos-5-1
    - claude-fable-5
    - claude-mythos-5
    - claude-mythos-preview
    - claude-opus-5-6
    - claude-opus-5-5
    - claude-opus-5
    - claude-sonnet-5-6
    - claude-sonnet-5-5
    - claude-sonnet-5
    - claude-haiku-5-5
    - claude-haiku-4-5-20251001
    - claude-opus-4-8
    - claude-opus-4-7
    - claude-opus-4-6
    - claude-sonnet-4-6
    - claude-opus-4-5-20251101
  supportedPlatforms:
    Claude API: stable
    Claude Platform on AWS: stable
    Claude Models on Google Cloud (Anthropic managed): stable
    Claude Models on Google Cloud (Google managed): stable
    Microsoft Foundry: stable
---

**API support**: Usage differs by product.

* **Messages API**: Set `allowed_domains` or `blocked_domains` on the `web_search` or `web_fetch` tool in the request.
* **Managed Agents**: Set the same fields on the agent toolset; each list holds at most 64 domains.

To control which sites the agent’s web tools can reach, set a domain list on the `web_search` and `web_fetch` entries of the [agent toolset](https://platform.claude.com/docs/en/managed-agents/tools#configuring-the-toolset). Each of these `configs` (csharp, go: `Configs`) entries takes one of two lists:

* **`allowed_domains` (java, php: `allowedDomains`; csharp, go: `AllowedDomains`):** The tool can reach only these hosts.
* **`blocked_domains` (java, php: `blockedDomains`; csharp, go: `BlockedDomains`):** The tool can never reach these hosts.

Each tool carries its own list, so `web_search` and `web_fetch` can have different restrictions.

<Note>
  `web_search` and `web_fetch` run on Anthropic’s servers, not in the sandbox. A cloud environment with `limited` [networking](https://platform.claude.com/docs/en/managed-agents/environments#networking) also applies its `allowed_hosts` (java, php: `allowedHosts`; csharp, go: `AllowedHosts`) to them; see [Set domain lists on an agent](https://platform.claude.com/docs/en/managed-agents/tools-web-restrictions#set-domain-lists-on-an-agent). `unrestricted` networking and self-hosted environments do not limit them. The per-tool lists restrict these tools further.
</Note>

Your organization’s web search settings on the [**Capabilities**](https://platform.claude.com/settings/capabilities) page of the Claude Console also apply to `web_search` in a session. If an administrator disables web search, `web_search` calls return an error result to the agent, and the session continues. If the organization restricts web search domains, the agent receives only the search results that both the organization’s domain restrictions and the agent’s per-tool lists allow.

Your organization’s web fetch settings on the same page also apply to `web_fetch` in a session. If an administrator turns off web fetch, `web_fetch` calls return an error result to the agent, and the session continues. If the organization sets allowed or blocked domains for web fetch, a URL must pass the organization’s list and the agent’s per-tool lists, and so must any URL a redirect leads to. A `web_fetch` call for a URL that any of them excludes also returns an error result to the agent.
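
The following minimal sketch models this rule locally: every URL in a redirect chain must pass every list. It is not the server’s implementation. The helper names and sample lists are hypothetical.

```python
from urllib.parse import urlsplit


def covers(domain, host):
    """Return True if host is the listed domain or one of its subdomains."""
    return host == domain or host.endswith("." + domain)


def passes(host, policy):
    """Check one host against one allowed or blocked list."""
    if "allowed_domains" in policy:
        return any(covers(d, host) for d in policy["allowed_domains"])
    return not any(covers(d, host) for d in policy.get("blocked_domains", []))


def fetch_permitted(hops, policies):
    """Hypothetical helper: hops is the requested URL plus each redirect target."""
    # urlsplit(...).hostname drops the scheme, port, and path, and lowercases the host.
    hosts = [urlsplit(url).hostname for url in hops]
    return all(passes(host, policy) for host in hosts for policy in policies)


# Hypothetical lists.
org = {"allowed_domains": ["docs.example.com", "ads.example.com"]}
tool = {"blocked_domains": ["ads.example.com"]}

print(fetch_permitted(["https://docs.example.com/a"], [org, tool]))  # True
# The first URL passes, but the redirect lands on a blocked host.
redirected = ["https://docs.example.com/a", "https://ads.example.com/b"]
print(fetch_permitted(redirected, [org, tool]))  # False
```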

## Set domain lists on an agent

The following example creates an agent that limits `web_search` to two sites and blocks one host for `web_fetch`. It also sets `user_location` (java, php: `userLocation`; csharp, go: `UserLocation`) and `max_content_tokens` (java, php: `maxContentTokens`; csharp, go: `MaxContentTokens`). [Settings](https://platform.claude.com/docs/en/managed-agents/tools-web-restrictions#settings) describes both.

<CodeGroup defaultLanguage="CLI">
  ```bash cURL
  curl -fsSL https://api.anthropic.com/v1/agents \
    -H "x-api-key: $ANTHROPIC_API_KEY" \
    -H "anthropic-version: 2026-10-21" \
    -H "anthropic-beta: managed-agents-2026-04-01" \
    -H "content-type: application/json" \
    -d '{
      "name": "Research Agent",
      "model": "claude-opus-5-6",
      "tools": [
        {
          "type": "agent_toolset_20260401",
          "configs": [
            {
              "type": "web_search",
              "name": "web_search",
              "allowed_domains": ["docs.example.com", "arxiv.org"],
              "user_location": {
                "type": "approximate",
                "country": "US",
                "timezone": "America/Los_Angeles"
              }
            },
            {
              "type": "web_fetch",
              "name": "web_fetch",
              "blocked_domains": ["ads.example.com"],
              "max_content_tokens": 50000
            }
          ]
        }
      ]
    }'
  ```

  <CodeGroupItem>
    ```bash CLI
    ant apply agent.md
    ```

    <File filename="agent.md">
      ```markdown
      ---
      name: Research Agent
      model: claude-opus-5-6
      tools:
        - type: agent_toolset_20260401
          configs:
            - type: web_search
              name: web_search
              allowed_domains: [docs.example.com, arxiv.org]
              user_location:
                type: approximate
                country: US
                timezone: America/Los_Angeles
            - type: web_fetch
              name: web_fetch
              blocked_domains: [ads.example.com]
              max_content_tokens: 50000
      ---
      ```
    </File>

    [`ant apply`](https://platform.claude.com/docs/en/cli-sdks-libraries/cli/apply) creates the agent and prints its ID.
  </CodeGroupItem>

  ```python Python
  import json

  from anthropic import Anthropic

  client = Anthropic()

  agent = client.beta.agents.create(
      name="Research Agent",
      model="claude-opus-5-6",
      tools=[
          {
              "type": "agent_toolset_20260401",
              "configs": [
                  {
                      "name": "web_search",
                      "allowed_domains": ["docs.example.com", "arxiv.org"],
                      "user_location": {
                          "type": "approximate",
                          "country": "US",
                          "timezone": "America/Los_Angeles",
                      },
                  },
                  {
                      "name": "web_fetch",
                      "blocked_domains": ["ads.example.com"],
                      "max_content_tokens": 50_000,
                  },
              ],
          }
      ],
  )

  for tool in agent.tools:
      if tool.type == "agent_toolset_20260401":
          print(json.dumps([config.to_dict() for config in tool.configs], indent=2))
  ```

  ```typescript TypeScript
  import Anthropic from "@anthropic-ai/sdk";

  const client = new Anthropic();

  const agent = await client.beta.agents.create({
    name: "Research Agent",
    model: "claude-opus-5-6",
    tools: [
      {
        type: "agent_toolset_20260401",
        configs: [
          {
            name: "web_search",
            allowed_domains: ["docs.example.com", "arxiv.org"],
            user_location: {
              type: "approximate",
              country: "US",
              timezone: "America/Los_Angeles"
            }
          },
          {
            name: "web_fetch",
            blocked_domains: ["ads.example.com"],
            max_content_tokens: 50_000
          }
        ]
      }
    ]
  });

  for (const tool of agent.tools) {
    if (tool.type === "agent_toolset_20260401") {
      console.log(JSON.stringify(tool.configs, null, 2));
    }
  }
  ```

  ```csharp C#
  using System;
  using System.Text.Json;
  using Anthropic;
  using Anthropic.Models.Beta.Agents;

  AnthropicClient client = new();

  var agent = await client.Beta.Agents.Create(new()
  {
      Name = "Research Agent",
      Model = BetaManagedAgentsModel.ClaudeOpus5_6,
      Tools =
      [
          new BetaManagedAgentsAgentToolset20260401Params
          {
              Configs =
              [
                  new BetaManagedAgentsWebSearchToolConfigParams
                  {
                      AllowedDomains = ["docs.example.com", "arxiv.org"],
                      UserLocation = new()
                      {
                          Country = "US",
                          Timezone = "America/Los_Angeles",
                      },
                  },
                  new BetaManagedAgentsWebFetchToolConfigParams
                  {
                      BlockedDomains = ["ads.example.com"],
                      MaxContentTokens = 50_000,
                  },
              ],
          },
      ],
  });

  JsonSerializerOptions jsonOptions = new() { WriteIndented = true };
  foreach (var tool in agent.Tools)
  {
      if (tool.TryPickBetaManagedAgentsAgentToolset20260401(out var toolset))
      {
          Console.WriteLine(JsonSerializer.Serialize(toolset.Configs, jsonOptions));
      }
  }
  ```

  ```go Go
  package main

  import (
  	"context"
  	"encoding/json"
  	"fmt"

  	"github.com/anthropics/anthropic-sdk-go/v2"
  )

  func main() {
  	client := anthropic.NewClient()
  	ctx := context.Background()

  	agent, err := client.Beta.Agents.New(ctx, anthropic.BetaAgentNewParams{
  		Name: "Research Agent",
  		Model: anthropic.BetaManagedAgentsModelConfigParams{
  			ID: anthropic.BetaManagedAgentsModelClaudeOpus5_6,
  		},
  		Tools: []anthropic.BetaAgentNewParamsToolUnion{{
  			OfAgentToolset20260401: &anthropic.BetaManagedAgentsAgentToolset20260401Params{
  				Configs: []anthropic.BetaManagedAgentsAgentToolConfigParamsUnion{
  					{OfWebSearch: &anthropic.BetaManagedAgentsWebSearchToolConfigParams{
  						AllowedDomains: []string{"docs.example.com", "arxiv.org"},
  						UserLocation: anthropic.BetaManagedAgentsUserLocationParam{
  							Country:  anthropic.String("US"),
  							Timezone: anthropic.String("America/Los_Angeles"),
  						},
  					}},
  					{OfWebFetch: &anthropic.BetaManagedAgentsWebFetchToolConfigParams{
  						BlockedDomains:   []string{"ads.example.com"},
  						MaxContentTokens: anthropic.Int(50000),
  					}},
  				},
  			},
  		}},
  	})
  	if err != nil {
  		panic(err)
  	}

  	// Print the toolset's configs as indented JSON.
  	for _, tool := range agent.Tools {
  		switch toolset := tool.AsAny().(type) {
  		case anthropic.BetaManagedAgentsAgentToolset20260401:
  			configs := make([]json.RawMessage, len(toolset.Configs))
  			for i, config := range toolset.Configs {
  				configs[i] = json.RawMessage(config.RawJSON())
  			}
  			output, err := json.MarshalIndent(configs, "", "  ")
  			if err != nil {
  				panic(err)
  			}
  			fmt.Println(string(output))
  		}
  	}
  }
  ```

  ```java Java
  import com.anthropic.client.okhttp.AnthropicOkHttpClient;
  import com.anthropic.core.ObjectMappers;
  import com.anthropic.models.beta.agents.AgentCreateParams;
  import com.anthropic.models.beta.agents.BetaManagedAgentsAgentToolset20260401Params;
  import com.anthropic.models.beta.agents.BetaManagedAgentsModel;
  import com.anthropic.models.beta.agents.BetaManagedAgentsUserLocation;
  import com.anthropic.models.beta.agents.BetaManagedAgentsWebFetchToolConfigParams;
  import com.anthropic.models.beta.agents.BetaManagedAgentsWebSearchToolConfigParams;

  void main() {
      var client = AnthropicOkHttpClient.fromEnv();

      var agent = client.beta().agents().create(AgentCreateParams.builder()
          .name("Research Agent")
          .model(BetaManagedAgentsModel.CLAUDE_OPUS_5_6)
          .addTool(BetaManagedAgentsAgentToolset20260401Params.builder()
              .addConfig(BetaManagedAgentsWebSearchToolConfigParams.builder()
                  .allowedDomains(List.of("docs.example.com", "arxiv.org"))
                  .userLocation(BetaManagedAgentsUserLocation.builder()
                      .country("US")
                      .timezone("America/Los_Angeles")
                      .build())
                  .build())
              .addConfig(BetaManagedAgentsWebFetchToolConfigParams.builder()
                  .blockedDomains(List.of("ads.example.com"))
                  .maxContentTokens(50_000)
                  .build())
              .build())
          .build());

      for (var tool : agent.tools()) {
          if (tool.isAgentToolset20260401()) {
              var configs = tool.asAgentToolset20260401().configs();
              IO.println(ObjectMappers.jsonMapper().valueToTree(configs));
          }
      }
  }
  ```

  ```php PHP
  use Anthropic\Beta\Agents\BetaManagedAgentsAgentToolset20260401;
  use Anthropic\Beta\Agents\BetaManagedAgentsAgentToolset20260401Params;
  use Anthropic\Beta\Agents\BetaManagedAgentsModel;
  use Anthropic\Beta\Agents\BetaManagedAgentsUserLocation;
  use Anthropic\Beta\Agents\BetaManagedAgentsWebFetchToolConfigParams;
  use Anthropic\Beta\Agents\BetaManagedAgentsWebSearchToolConfigParams;
  use Anthropic\Client;
  // ...

  $client = new Client();

  $agent = $client->beta->agents->create(
      name: 'Research Agent',
      model: BetaManagedAgentsModel::CLAUDE_OPUS_5_6,
      tools: [
          BetaManagedAgentsAgentToolset20260401Params::with(
              configs: [
                  BetaManagedAgentsWebSearchToolConfigParams::with(
                      allowedDomains: ['docs.example.com', 'arxiv.org'],
                      userLocation: BetaManagedAgentsUserLocation::with(
                          country: 'US',
                          timezone: 'America/Los_Angeles',
                      ),
                  ),
                  BetaManagedAgentsWebFetchToolConfigParams::with(
                      blockedDomains: ['ads.example.com'],
                      maxContentTokens: 50_000,
                  ),
              ],
          ),
      ],
  );

  foreach ($agent->tools as $tool) {
      if ($tool instanceof BetaManagedAgentsAgentToolset20260401) {
          echo json_encode($tool->configs, JSON_PRETTY_PRINT | JSON_UNESCAPED_SLASHES), PHP_EOL;
      }
  }
  ```

  ```ruby Ruby
  require "anthropic"
  require "json"

  client = Anthropic::Client.new

  agent = client.beta.agents.create(
    name: "Research Agent",
    model: Anthropic::Beta::BetaManagedAgentsModel::CLAUDE_OPUS_5_6,
    tools: [
      {
        type: :agent_toolset_20260401,
        configs: [
          {
            name: :web_search,
            allowed_domains: ["docs.example.com", "arxiv.org"],
            user_location: {type: :approximate, country: "US", timezone: "America/Los_Angeles"}
          },
          {
            name: :web_fetch,
            blocked_domains: ["ads.example.com"],
            max_content_tokens: 50_000
          }
        ]
      }
    ]
  )

  agent.tools.each do |tool|
    if tool.is_a?(Anthropic::Beta::BetaManagedAgentsAgentToolset20260401)
      puts JSON.pretty_generate(tool.configs.map(&:to_h))
    end
  end
  ```

  ```rust Rust
  use anthropic::{
      Client,
      types::beta::agents::{
          AgentCreateParams, BetaManagedAgentsAgentTool, BetaManagedAgentsAgentToolset20260401Params,
          BetaManagedAgentsModel, BetaManagedAgentsUserLocation,
          BetaManagedAgentsWebFetchToolConfigParams, BetaManagedAgentsWebSearchToolConfigParams,
      },
  };

  #[tokio::main]
  async fn main() -> anthropic::Result<()> {
      let client = Client::from_env()?;

      let location = BetaManagedAgentsUserLocation::new()
          .country("US")
          .timezone("America/Los_Angeles");
      let web_search = BetaManagedAgentsWebSearchToolConfigParams::new()
          .allowed_domains(["docs.example.com", "arxiv.org"])
          .user_location(location);
      let web_fetch = BetaManagedAgentsWebFetchToolConfigParams::new()
          .blocked_domains(["ads.example.com"])
          .max_content_tokens(50_000);
      let toolset = BetaManagedAgentsAgentToolset20260401Params::new()
          .add_config(web_search)
          .add_config(web_fetch);

      let params = AgentCreateParams::builder()
          .name("Research Agent")
          .model(BetaManagedAgentsModel::ClaudeOpus5_6)
          .add_tool(toolset)
          .build();
      let agent = client.beta().agents().create(params).await?;

      for tool in &agent.tools {
          if let BetaManagedAgentsAgentTool::AgentToolset20260401(toolset) = tool {
              println!("{}", serde_json::to_string_pretty(&toolset.configs)?);
          }
      }
      Ok(())
  }
  ```

  ```hcl Terraform
  resource "anthropic_beta_agent" "research_agent" {
    name  = "Research Agent"
    model = { id = "claude-opus-5-6" }
    tools = [
      {
        agent_toolset_20260401 = {
          configs = [
            {
              web_search = {
                allowed_domains = ["docs.example.com", "arxiv.org"]
                user_location = {
                  country  = "US"
                  timezone = "America/Los_Angeles"
                }
              }
            },
            {
              web_fetch = {
                blocked_domains    = ["ads.example.com"]
                max_content_tokens = 50000
              }
            },
          ]
        }
      },
    ]
  }
  ```
</CodeGroup>

In a cloud environment with `limited` [networking](https://platform.claude.com/docs/en/managed-agents/environments#networking), the environment’s `allowed_hosts` (java, php: `allowedHosts`; csharp, go: `AllowedHosts`) also applies to `web_search` and `web_fetch`.

Creating a session fails with a 400 error when an enabled web tool’s `allowed_domains` (java, php: `allowedDomains`; csharp, go: `AllowedDomains`) has an entry that is not within `allowed_hosts` (java, php: `allowedHosts`; csharp, go: `AllowedHosts`). So does a session update that adds such an entry. To fix it, add the host to `allowed_hosts` (java, php: `allowedHosts`; csharp, go: `AllowedHosts`) or remove the entry from `allowed_domains` (java, php: `allowedDomains`; csharp, go: `AllowedDomains`).

At runtime, a `web_fetch` call for a URL on a host that `allowed_hosts` (java, php: `allowedHosts`; csharp, go: `AllowedHosts`) does not match returns a `url_not_allowed` error result. `web_search` omits results from such hosts.

The two lists match differently: a tool’s entry covers its subdomains, but an `allowed_hosts` (java, php: `allowedHosts`; csharp, go: `AllowedHosts`) entry matches one exact host unless it starts with `*.`. For example, the tool entry `docs.example.com` is not within an `allowed_hosts` (java, php: `allowedHosts`; csharp, go: `AllowedHosts`) of `["example.com"]`, but it is within `["docs.example.com"]` or `["*.example.com"]`.
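
The following minimal sketch finds `allowed_domains` entries that fall outside `allowed_hosts` before you create a session. The helper names are hypothetical. `*.example.com` matches every subdomain, and the check at session creation also counts `example.com` as within it, but the tool returns nothing from `example.com` itself.

```python
def host_allowed(host, allowed_hosts):
    """Match one host against allowed_hosts: exact match, or a "*." wildcard."""
    host = host.lower()
    for entry in allowed_hosts:
        entry = entry.lower()
        if entry.startswith("*."):
            # The wildcard covers every subdomain. The check at session creation
            # also counts the bare domain as within it.
            if host.endswith(entry[1:]) or host == entry[2:]:
                return True
        elif host == entry:
            return True
    return False


def entries_outside(allowed_domains, allowed_hosts):
    """Hypothetical helper: list the tool entries that are not within allowed_hosts."""
    return [
        domain
        for domain in allowed_domains
        if not host_allowed(domain, allowed_hosts)
    ]


print(entries_outside(["docs.example.com"], ["example.com"]))  # ['docs.example.com']
print(entries_outside(["docs.example.com"], ["docs.example.com"]))  # []
print(entries_outside(["docs.example.com"], ["*.example.com"]))  # []
```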

In the Claude Console, set allowed or blocked domains from the `web_search` and `web_fetch` rows of the **Built-in tools** card on the agent form. Set `max_content_tokens` and `user_location` in the **Raw** view of the agent’s configuration.

## Settings

In addition to `enabled` (csharp, go: `Enabled`) and `permission_policy` (java, php: `permissionPolicy`; csharp, go: `PermissionPolicy`), the web tool entries accept the following settings:

| Setting | Applies to | Description |
| ----- | ----- | ----- |
| `allowed_domains` (java, php: `allowedDomains`; csharp, go: `AllowedDomains`) | `web_search`, `web_fetch` | The only hosts the tool can reach. See [Domain list rules](https://platform.claude.com/docs/en/managed-agents/tools-web-restrictions#domain-list-rules). |
| `blocked_domains` (java, php: `blockedDomains`; csharp, go: `BlockedDomains`) | `web_search`, `web_fetch` | Hosts the tool cannot reach. See [Domain list rules](https://platform.claude.com/docs/en/managed-agents/tools-web-restrictions#domain-list-rules). |
| `max_content_tokens` (java, php: `maxContentTokens`; csharp, go: `MaxContentTokens`) | `web_fetch` | Caps, in tokens, the fetched page content included in the context. Must be a positive integer. See [content limits](https://platform.claude.com/docs/en/agents-and-tools/tool-use/web-fetch-tool#content-limits). |
| `user_location` (java, php: `userLocation`; csharp, go: `UserLocation`) | `web_search` | Localizes search results. An object with the same fields as the Messages API [`user_location`](https://platform.claude.com/docs/en/agents-and-tools/tool-use/web-search-tool#localization) parameter. |

For the types the SDKs use for these entries, see [Config entry types in the SDKs](https://platform.claude.com/docs/en/managed-agents/tools#config-entry-types-in-the-sdks).

## When a domain is not allowed

`web_search` omits results that its domain list does not allow. A `web_fetch` call for a URL that its domain list does not allow returns an error result to the agent. The `agent.tool_result` event has `is_error: true`, and its content names the error code `url_not_allowed`.
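
The following minimal sketch detects these results in an event you have parsed into a dictionary. The helper name is hypothetical. The sketch searches the serialized form of `content` for the error code.

```python
import json


def is_url_not_allowed(event):
    """Hypothetical helper: True for an error result that names url_not_allowed."""
    if event.get("type") != "agent.tool_result" or not event.get("is_error"):
        return False
    # The content names the error code.
    return "url_not_allowed" in json.dumps(event.get("content"))
```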

## Domain list rules

These rules apply to both `allowed_domains` (java, php: `allowedDomains`; csharp, go: `AllowedDomains`) and `blocked_domains` (java, php: `blockedDomains`; csharp, go: `BlockedDomains`). The API rejects a request that breaks any of them, as [Validation errors](https://platform.claude.com/docs/en/managed-agents/tools-web-restrictions#validation-errors) describes.

* **At most one list on an entry:** Set either `allowed_domains` (java, php: `allowedDomains`; csharp, go: `AllowedDomains`) or `blocked_domains` (java, php: `blockedDomains`; csharp, go: `BlockedDomains`) on an entry, not both.
* **List size:** Each list holds 1 to 64 domains, each 1 to 255 characters.
* **No empty lists:** To apply no restriction, omit the field or send `null`.
* **No duplicates:** A domain can appear only once in a list. `www.example.com` and `example.com` count as different domains.
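
The following minimal sketch checks these four rules on one config entry before you send it. The helper name and its messages are hypothetical, not the API’s.

```python
def check_lists(entry):
    """Hypothetical helper: return a list of rule violations for one config entry."""
    allowed = entry.get("allowed_domains")
    blocked = entry.get("blocked_domains")
    problems = []
    if allowed is not None and blocked is not None:
        problems.append("set only one list")
    for name, domains in (("allowed_domains", allowed), ("blocked_domains", blocked)):
        if domains is None:
            continue  # An omitted or null list means no restriction.
        if not 1 <= len(domains) <= 64:
            problems.append(f"{name}: must hold 1 to 64 domains")
        if any(not 1 <= len(domain) <= 255 for domain in domains):
            problems.append(f"{name}: each domain must be 1 to 255 characters")
        if len(set(domains)) != len(domains):
            problems.append(f"{name}: duplicate domain")
    return problems


print(check_lists({"allowed_domains": ["example.com", "www.example.com"]}))  # []
print(check_lists({"blocked_domains": []}))  # ['blocked_domains: must hold 1 to 64 domains']
```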

### What a listed domain matches

A listed domain matches that host and all of its subdomains. `example.com` covers `docs.example.com`, but `docs.example.com` does not cover `example.com` or `api.example.com`.

A leading `www.` is a subdomain like any other, so `www.example.com` does not cover `example.com`. List the bare domain to cover both.

Hostnames are compared without regard to case.
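
The following minimal sketch restates the matching rule as code. The function name is hypothetical, and the sketch handles plain hostnames only, not path suffixes.

```python
def matches(listed, host):
    """Hypothetical helper: True if the listed domain covers host."""
    listed, host = listed.lower(), host.lower()
    # The leading dot keeps the match on a label boundary.
    return host == listed or host.endswith("." + listed)


print(matches("example.com", "docs.example.com"))  # True
print(matches("docs.example.com", "example.com"))  # False
print(matches("www.example.com", "example.com"))  # False
print(matches("example.com", "WWW.Example.com"))  # True
print(matches("example.com", "notexample.com"))  # False
```

Without the leading dot, a plain suffix test would wrongly treat `notexample.com` as a subdomain of `example.com`.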

### Domain format

Each domain is a registrable domain name, or a subdomain of one, written as a plain hostname. It can contain ASCII letters, digits, hyphens, underscores, and dots. A single trailing `/` is ignored. A `web_search` domain can also carry a path, as [Path suffixes on web search domains](https://platform.claude.com/docs/en/managed-agents/tools-web-restrictions#path-suffixes-on-web-search-domains) describes.

| Not accepted | Example | Use instead |
| ----- | ----- | ----- |
| A scheme | `https://example.com` | `example.com` |
| A port | `example.com:443` | `example.com` |
| A wildcard | `*.example.com` | `example.com` |
| A path on a `web_fetch` domain | `example.com/*` | `example.com` |
| An IP address in any form, whether IPv4, IPv6, bracketed, or numeric shorthand | `127.1` | The site’s domain name |
| A bare top-level domain or registry suffix | `com`, `co.uk`, `gov.uk` | A full domain such as `example.co.uk` |
| A single-label name | `intranet` | A full domain such as `example.co.uk` |
| Non-ASCII characters, as in an internationalized domain name | `bücher.example` | The `xn--` (Punycode) form, such as `xn--bcher-kva.example` |

The API also rejects a domain that contains credentials or whitespace, or that has a label starting or ending with a hyphen. `localhost` and hosts ending in `.localhost`, `.local`, `.internal`, `.localdomain`, or `.invalid` are not accepted either.
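
The following minimal sketch approximates these format rules for a domain with no path. The names are hypothetical. It makes two simplifying assumptions: a numeric last label stands in for full IP address detection, and a two-entry set stands in for a full list of registry suffixes.

```python
import re

# One label: letters, digits, underscores, and hyphens, with no hyphen at either end.
LABEL = re.compile(r"[a-z0-9_](?:[a-z0-9_-]*[a-z0-9_])?")
# Assumption: a decimal or hexadecimal last label signals an IPv4 form such as 127.1.
NUMERIC = re.compile(r"[0-9]+|0x[0-9a-f]*")
RESERVED = {"localhost", "local", "internal", "localdomain", "invalid"}
# Assumption: a sample only. A real check needs a complete suffix list.
SAMPLE_SUFFIXES = {"co.uk", "gov.uk"}


def is_plain_hostname(domain):
    """Hypothetical helper: True if domain looks like an accepted plain hostname."""
    if not domain.isascii():
        return False
    host = domain.removesuffix("/").lower()  # A single trailing "/" is ignored.
    labels = host.split(".")
    if len(labels) < 2:
        return False  # Single-label names and bare top-level domains.
    if not all(LABEL.fullmatch(label) for label in labels):
        return False  # Schemes, ports, wildcards, paths, credentials, whitespace, IPv6.
    if NUMERIC.fullmatch(labels[-1]):
        return False
    return labels[-1] not in RESERVED and host not in SAMPLE_SUFFIXES


print(is_plain_hostname("example.co.uk"))  # True
print(is_plain_hostname("https://example.com"))  # False
print(is_plain_hostname("127.1"))  # False
```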

### Path suffixes on web search domains

A `web_search` domain can carry a path suffix, such as `example.com/blog`. The path cannot contain spaces, `?`, `#`, or any of the characters `$ , | ^ !`.

Prefer plain hostnames for `web_search` where you can, because the search provider matches path suffixes as URL patterns rather than as strict host rules.
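
If you do use a path suffix, the following minimal sketch splits an entry and checks the path for the characters listed in this section. The function name and error text are hypothetical, and the sketch does not validate the host part.

```python
# Characters the path suffix cannot contain.
FORBIDDEN = set(" ?#$,|^!")


def split_search_domain(entry):
    """Hypothetical helper: return (host, path), or raise on a forbidden character."""
    host, _, path = entry.partition("/")
    bad = sorted(FORBIDDEN & set(path))
    if bad:
        raise ValueError(f"path contains forbidden characters: {bad}")
    return host, path


print(split_search_domain("example.com/blog"))  # ('example.com', 'blog')
print(split_search_domain("example.com"))  # ('example.com', '')
```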

## Validation errors

The API validates these settings when you [create an agent](https://platform.claude.com/docs/en/managed-agents/agent-setup#create-an-agent) or [update an agent](https://platform.claude.com/docs/en/managed-agents/agent-setup#update-an-agent). It also validates them when you create or update a session that supplies `tools` (csharp, go: `Tools`).

The API rejects format and limit violations with a 400 `invalid_request_error`:

| Violation | Error message |
| ----- | ----- |
| An entry sets both lists. | Includes `Only one of allowed_domains or blocked_domains may be set.` |
| A list is empty. | Includes `allowed_domains: Empty list of domains is ambiguous. Provide at least one domain or null.` |
| A domain breaks a format rule. | Names the domain’s list and zero-based position, as in `allowed_domains.0: IP addresses are not supported; provide a plain hostname like "example.com"` |
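
Because a format error names the list and the position, you can map it back to the domain you sent. The following minimal sketch assumes the message contains the `list.index:` pattern from the table. The helper name and sample entry are hypothetical.

```python
import re

# Assumption: the message contains "<list>.<zero-based index>:" somewhere.
POSITION = re.compile(r"(allowed_domains|blocked_domains)\.(\d+):")


def offending_domain(message, entry):
    """Hypothetical helper: return the domain the message points at, or None."""
    match = POSITION.search(message)
    if match is None:
        return None
    return entry[match.group(1)][int(match.group(2))]


entry = {"allowed_domains": ["127.1", "example.com"]}
message = (
    "allowed_domains.0: IP addresses are not supported; "
    'provide a plain hostname like "example.com"'
)

print(offending_domain(message, entry))  # 127.1
```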

On the same requests, the API also rejects three settings that depend on the search and fetch providers:

* A domain in `allowed_domains` (java, php: `allowedDomains`; csharp, go: `AllowedDomains`) that Anthropic’s crawler is not allowed to access.
* A `user_location.country` (java, php: `userLocation.country`; csharp, go: `UserLocation.Country`) that the search provider does not support. The message ends in `user_location.country: not a country the search provider supports`.
* A `user_location.timezone` (java, php: `userLocation.timezone`; csharp, go: `UserLocation.Timezone`) that is not a valid IANA time zone name.

In a cloud environment with `limited` [networking](https://platform.claude.com/docs/en/managed-agents/environments#networking), session create and update also check `allowed_domains` (java, php: `allowedDomains`; csharp, go: `AllowedDomains`) against the environment’s `allowed_hosts` (java, php: `allowedHosts`; csharp, go: `AllowedHosts`). See the rule in [Set domain lists on an agent](https://platform.claude.com/docs/en/managed-agents/tools-web-restrictions#set-domain-lists-on-an-agent).

### When an accepted setting is no longer valid

The session checks the configuration again when it first initializes the tool. If a setting that was accepted earlier is no longer valid at that point, the session emits a [`session.error`](https://platform.claude.com/docs/en/managed-agents/events-and-streaming) event. It then returns to `idle` without retrying.

To continue the session:

1. Fix the setting by [updating the session’s tools](https://platform.claude.com/docs/en/managed-agents/session-operations#updating-the-agent-configuration).
2. Update the agent as well, so that new sessions start with the corrected configuration.
3. Send a new `user.message`.

## Multiagent and outcome-driven sessions

In a [multiagent session](https://platform.claude.com/docs/en/managed-agents/multiagent-orchestration), every domain list that applies to a thread is enforced at the same time. An agent listed in the `predefined_agents` (java, php: `predefinedAgents`; csharp, go: `PredefinedAgents`) list of `subagents` (csharp, go: `Subagents`) is bound by three sets of per-tool lists:

* Its own `allowed_domains` (java, php: `allowedDomains`; csharp, go: `AllowedDomains`) and `blocked_domains` (java, php: `blockedDomains`; csharp, go: `BlockedDomains`)
* Those of any agent that called it
* The current lists of the agent that the session runs

The settings combine as follows:

| Setting | How it combines |
| ----- | ----- |
| `allowed_domains` | The tool can reach a host only if every list covers it. |
| `blocked_domains` | The lists add together. |
| `max_content_tokens`, `user_location` | Not combined. A thread uses the value from its own tool configuration if set. Otherwise it uses the value from the agent that called it, and otherwise the current configuration of the session’s agent. |

A listed agent can therefore narrow what a tool reaches but never widen it:

* A listed agent that sets `blocked_domains` (java, php: `blockedDomains`; csharp, go: `BlockedDomains`) keeps the `allowed_domains` (java, php: `allowedDomains`; csharp, go: `AllowedDomains`) of the session’s agent and blocks those hosts within it.
* A listed agent that sets its own `allowed_domains` (java, php: `allowedDomains`; csharp, go: `AllowedDomains`) can reach only the hosts that both its list and the list of the session’s agent cover.
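
The following minimal sketch models both combination rules for one tool: domain lists are all enforced, while other settings fall back in order. It is not the server’s implementation. The helper names and sample configurations are hypothetical, and it assumes lowercase plain hostnames.

```python
def covers(domain, host):
    """Return True if host is the listed domain or one of its subdomains."""
    return host == domain or host.endswith("." + domain)


def can_reach(host, layers):
    """Hypothetical helper: every allowed list must cover host; no blocked list may."""
    for layer in layers:
        allowed = layer.get("allowed_domains")
        if allowed is not None and not any(covers(d, host) for d in allowed):
            return False
        if any(covers(d, host) for d in layer.get("blocked_domains") or []):
            return False
    return True


def first_set(name, layers):
    """Hypothetical helper: return the first value set, or None if no layer sets it."""
    return next((layer[name] for layer in layers if layer.get(name) is not None), None)


# Hypothetical web_fetch configurations, ordered: own, calling agent, session's agent.
own = {"blocked_domains": ["ads.example.com"]}
caller = {"max_content_tokens": 20_000}
session_agent = {"allowed_domains": ["example.com"], "max_content_tokens": 50_000}
layers = [own, caller, session_agent]

print(can_reach("docs.example.com", layers))  # True
print(can_reach("ads.example.com", layers))  # False
print(can_reach("arxiv.org", layers))  # False
print(first_set("max_content_tokens", layers))  # 20000
```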

A `{"type": "self"}` entry in the `predefined_agents` (java, php: `predefinedAgents`; csharp, go: `PredefinedAgents`) list of `subagents` (csharp, go: `Subagents`) has no web settings of its own and follows the current settings of the session’s agent.

If the combined `allowed_domains` (java, php: `allowedDomains`; csharp, go: `AllowedDomains`) lists have no domain in common, the tool stays available to that agent, but every call fails. Each call returns a `url_not_allowed` error whose text includes `no domain is permitted`. The tool description tells the model the same. To avoid this, keep each listed agent’s `allowed_domains` (java, php: `allowedDomains`; csharp, go: `AllowedDomains`) inside the `allowed_domains` (java, php: `allowedDomains`; csharp, go: `AllowedDomains`) of the session’s agent.
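
The following minimal sketch computes what several `allowed_domains` lists have in common, so you can spot an empty result early. The helper names are hypothetical, and it assumes lowercase plain hostnames with no path suffixes.

```python
from functools import reduce


def covers(domain, host):
    """Return True if host is the listed domain or one of its subdomains."""
    return host == domain or host.endswith("." + domain)


def intersect(first, second):
    """Keep the narrower domain of each pair in which one covers the other."""
    common = set()
    for a in first:
        for b in second:
            if covers(a, b):
                common.add(b)
            elif covers(b, a):
                common.add(a)
    return sorted(common)


def common_domains(lists):
    """Hypothetical helper: intersect one or more allowed_domains lists."""
    return reduce(intersect, lists)


print(common_domains([["example.com"], ["docs.example.com", "arxiv.org"]]))  # ['docs.example.com']
print(common_domains([["example.com"], ["arxiv.org"]]))  # []
```

A plain set intersection would miss the first case, because `example.com` and `docs.example.com` are different strings that share hosts.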

The grader in [outcome-driven sessions](https://platform.claude.com/docs/en/managed-agents/define-outcomes) runs without `web_search` and `web_fetch`, regardless of these settings.

## Change the lists mid-session

You can change the lists on an idle session by [updating its tools](https://platform.claude.com/docs/en/managed-agents/session-operations#updating-the-agent-configuration). The new lists apply to the rest of the session.

In a multiagent session, every thread applies the new lists from its next turn. For an agent listed in the `predefined_agents` (java, php: `predefinedAgents`; csharp, go: `PredefinedAgents`) list of `subagents` (csharp, go: `Subagents`), the update does not change the agent’s own lists. Those stay as the agent’s definition set them when the session was created.

## Differences from the Messages API tools

These settings use the same `allowed_domains` (java, php: `allowedDomains`; csharp, go: `AllowedDomains`) and `blocked_domains` (java, php: `blockedDomains`; csharp, go: `BlockedDomains`) fields as [domain filtering](https://platform.claude.com/docs/en/agents-and-tools/tool-use/server-tools#domain-filtering) on the Messages API server tools. Managed Agents differs in four ways:

* Each list is [capped at 64 domains](https://platform.claude.com/docs/en/managed-agents/tools-web-restrictions#domain-list-rules).
* Domains listed for `web_fetch` [cannot include a path](https://platform.claude.com/docs/en/managed-agents/tools-web-restrictions#domain-format).
* Domains [must be ASCII](https://platform.claude.com/docs/en/managed-agents/tools-web-restrictions#domain-format). The Messages API accepts Unicode entries, though it recommends against them.
* `max_uses` (java, php: `maxUses`; csharp, go: `MaxUses`), `citations` (csharp, go: `Citations`), and `cache_control` (java, php: `cacheControl`; csharp, go: `CacheControl`) are not available on the toolset.
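
The following minimal sketch applies these four differences when you port a Messages API tool definition to a toolset config entry. The function name and sample tool are hypothetical. It uses Python’s built-in `idna` codec (IDNA 2003) for Punycode and passes any other field through unchecked.

```python
# Fields that are not available on the toolset.
UNSUPPORTED = {"max_uses", "citations", "cache_control"}


def to_toolset_config(tool):
    """Hypothetical helper: convert a web tool definition to a configs entry."""
    config = {key: value for key, value in tool.items() if key not in UNSUPPORTED}
    config["type"] = tool["name"]  # The config entry's type matches its name.
    for key in ("allowed_domains", "blocked_domains"):
        domains = tool.get(key)
        if domains is None:
            continue
        if len(domains) > 64:
            raise ValueError(f"{key}: more than 64 domains")
        converted = []
        for domain in domains:
            host, slash, path = domain.partition("/")
            if path and tool["name"] == "web_fetch":
                # Raise rather than drop the path, which would change what the entry covers.
                raise ValueError(f"{key}: web_fetch domains cannot include a path")
            # Assumption: IDNA 2003 encoding gives the intended xn-- form.
            converted.append(host.encode("idna").decode("ascii") + slash + path)
        config[key] = converted
    return config


tool = {"name": "web_fetch", "allowed_domains": ["bücher.example"], "max_uses": 5}
print(to_toolset_config(tool)["allowed_domains"])  # ['xn--bcher-kva.example']
```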

## Next steps

<CardGroup cols={2}>
  <Card title="Tools" icon="tool" href="https://platform.claude.com/docs/en/managed-agents/tools">
    See the built-in tools, enable or disable them, and define custom tools.
  </Card>

  <Card title="Permission policies" icon="lock" href="https://platform.claude.com/docs/en/managed-agents/permission-policies">
    Control when agent and MCP tools run.
  </Card>

  <Card title="Cloud environment setup" icon="settings" href="https://platform.claude.com/docs/en/managed-agents/environments">
    Control the sandbox’s own outbound network access.
  </Card>

  <Card title="Multiagent orchestration" icon="sitemap" href="https://platform.claude.com/docs/en/managed-agents/multiagent-orchestration">
    Coordinate multiple agents within a single session.
  </Card>
</CardGroup>

## Availability

Web domain restrictions are available on the Messages API and in beta on Managed Agents.

### API support

* **[Messages API](https://platform.claude.com/docs/en/build-with-claude/working-with-messages)**: Set `allowed_domains` or `blocked_domains` on the `web_search` or `web_fetch` tool in the request.
* **[Managed Agents](https://platform.claude.com/docs/en/managed-agents/overview)**: Set the same fields on the `web_search` and `web_fetch` entries of the agent toolset. Unlike the Messages API, each list holds at most 64 ASCII domains, and `web_fetch` domains cannot include a path.

#### Claude API, [Claude Platform on AWS](https://platform.claude.com/docs/en/build-with-claude/claude-platform-on-aws), [Claude Models on Google Cloud (Anthropic managed)](https://platform.claude.com/docs/en/build-with-claude/claude-models-on-google-cloud/anthropic-managed)

| API | Status | Models |
| ----- | ----- | ----- |
| [Messages API](https://platform.claude.com/docs/en/build-with-claude/working-with-messages) | Available | [All models](https://platform.claude.com/docs/en/models/overview) |
| [Managed Agents](https://platform.claude.com/docs/en/managed-agents/overview) | Beta | All models |

#### [Claude Models on Google Cloud (Google managed)](https://platform.claude.com/docs/en/build-with-claude/claude-models-on-google-cloud/google-managed), [Microsoft Foundry](https://platform.claude.com/docs/en/build-with-claude/claude-in-microsoft-foundry)

| API | Status | Models |
| ----- | ----- | ----- |
| [Messages API](https://platform.claude.com/docs/en/build-with-claude/working-with-messages) | Available | All models |

### Required beta headers

Beta headers give you access to experimental features and new model capabilities before they become part of the standard API. See the [Beta headers overview](https://platform.claude.com/docs/en/api/beta-headers).

| Header | APIs |
| ----- | ----- |
| `managed-agents-2026-04-01` | [Managed Agents](https://platform.claude.com/docs/en/managed-agents/overview) |