---
title: Skills
url: https://platform.claude.com/docs/en/managed-agents/skills
description: Attach pre-built or custom skills to an agent in Claude Managed Agents to give it reusable, filesystem-based expertise for domain-specific workflows.
featureMetadata:
  topic:
    title: Managed Agents
    url: https://platform.claude.com/docs/en/managed-agents/overview
  status: beta
  betaHeader: managed-agents-2026-04-01
  zdr:
    eligibility: not-eligible
    note: Not eligible for ZDR, except for self-hosted Managed Agents under Legacy ZDR. Sessions are stateful resources; transcripts persist until you delete them.
  supportedModels:
    - claude-fable-5-2
    - claude-mythos-5-2
    - claude-fable-5-1
    - claude-mythos-5-1
    - claude-fable-5
    - claude-mythos-5
    - claude-mythos-preview
    - claude-opus-5-6
    - claude-opus-5-5
    - claude-opus-5
    - claude-sonnet-5-6
    - claude-sonnet-5-5
    - claude-sonnet-5
    - claude-haiku-5-5
    - claude-haiku-4-5-20251001
    - claude-opus-4-8
    - claude-opus-4-7
    - claude-opus-4-6
    - claude-sonnet-4-6
    - claude-opus-4-5-20251101
  supportedPlatforms:
    Claude API: beta
    Amazon Bedrock: beta
    Claude Platform on AWS: beta
    Claude Models on Google Cloud (Anthropic managed): beta
---

Skills are reusable, filesystem-based resources that give your agent domain-specific expertise: workflows, context, and best practices that turn a general-purpose agent into a specialist. Each skill you add consumes a modest amount of the session’s context window, because it adds instructions and metadata that help the model use the skill. Learn more in the [Agent Skills](https://platform.claude.com/docs/en/agents-and-tools/agent-skills/overview) overview.

Skills reach your agent in two ways: attach them through the agent’s `skills` (csharp, go: `Skills`) array, or [load them from a GitHub repository](https://platform.claude.com/docs/en/managed-agents/skills#load-skills-from-a-github-repository) mounted on the session. All skills work the same way: your agent uses them automatically when they are relevant to the task. Attached skills come in two types:

* **Pre-built Anthropic skills:** Common document tasks such as PowerPoint, Excel, Word, and PDF handling (`pptx`, `xlsx`, `docx`, `pdf`).
* **Custom skills:** Skills you author and upload to your workspace.

To learn how to author custom skills, see [Agent Skills](https://platform.claude.com/docs/en/agents-and-tools/agent-skills/overview) and [Skill authoring best practices](https://platform.claude.com/docs/en/agents-and-tools/agent-skills/best-practices). To upload a custom skill to your workspace, see [Create a custom skill](https://platform.claude.com/docs/en/managed-agents/skills#create-a-custom-skill).

On Amazon Bedrock, agents get skills from folders instead of the Skills API or a GitHub repository. For details, see [Claude Managed Agents for Amazon Bedrock](https://platform.claude.com/docs/en/managed-agents/amazon-bedrock#what-differs-from-the-other-guides).

## Create a custom skill

A custom skill is a directory containing a `SKILL.md` file plus any supporting files. You upload it to your workspace as a zip archive or as individual files. Creating the skill returns the `skill_*` ID you reference when attaching it to an agent. Pre-built Anthropic skills are already available in every workspace and don’t require this step. To use only pre-built skills, skip to [Attach skills to an agent](https://platform.claude.com/docs/en/managed-agents/skills#attach-skills-to-an-agent).
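
If you upload a zip archive, you first need to package the directory. The following minimal sketch uses only the Python standard library. The `zip_skill` helper is hypothetical, and it assumes the archive should keep the skill directory as its top-level folder, as the Terraform example on this page does.

```python Python
from pathlib import Path
from zipfile import ZIP_DEFLATED, ZipFile


def zip_skill(skill_dir, zip_path):
    """Hypothetical helper: package a skill directory as a zip archive."""
    skill_dir = Path(skill_dir).resolve()
    if not (skill_dir / "SKILL.md").is_file():
        raise FileNotFoundError(f"{skill_dir} has no SKILL.md")

    files = sorted(path for path in skill_dir.rglob("*") if path.is_file())
    with ZipFile(zip_path, "w", compression=ZIP_DEFLATED) as archive:
        for path in files:
            # Assumption: entries keep the skill directory as the top-level
            # folder, for example pr-summary/SKILL.md.
            archive.write(path, path.relative_to(skill_dir.parent).as_posix())
    return Path(zip_path)
```

For example, `zip_skill("example_skill", "example_skill.zip")` writes the archive next to the directory. Keep the output path outside the skill directory so a later run doesn’t package the previous archive.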

The following examples omit the optional `display_name` (java, php: `displayName`; csharp, go: `DisplayName`) field, so the skill’s display name comes from the `name` field in `SKILL.md`. If you set the display name explicitly, it can be up to 255 characters and doesn’t need to be unique within your workspace.

<CodeGroup defaultLanguage="CLI">
  ```bash cURL
  curl -X POST "https://api.anthropic.com/v1/skills" \
    -H "x-api-key: $ANTHROPIC_API_KEY" \
    -H "anthropic-version: 2026-10-21" \
    -F "files[]=@example_skill.zip"
  ```

  <CodeGroupItem>
    ```bash CLI
    ant apply skills/pr-summary
    ```

    <File filename="skills/pr-summary/SKILL.md">
      ```markdown
      ---
      name: pr-summary
      description: Summarize a pull request's changes and risks in the team's review format.
      ---

      # PR summary

      List what changed, why, and anything a reviewer should look at closely, in three short sections.
      ```
    </File>

    [`ant apply`](https://platform.claude.com/docs/en/cli-sdks-libraries/cli/apply) uploads the `skills/pr-summary` directory, prints the new skill’s ID, and records it in `claude-lock.json`. Commit `claude-lock.json` so the next `ant apply` uploads your edits as a new version instead of creating a second skill.
  </CodeGroupItem>

  ```python Python
  import anthropic
  from anthropic.lib import files_from_dir

  client = anthropic.Anthropic()

  skill = client.skills.create(
      files=files_from_dir("example_skill"),
  )

  print(f"Created skill: {skill.id}")
  print(f"Latest version: {skill.latest_version_id}")
  ```

  ```typescript TypeScript
  import Anthropic from "@anthropic-ai/sdk";
  import { toFile } from "@anthropic-ai/sdk";
  import fs from "node:fs";

  const client = new Anthropic();

  const skill = await client.skills.create({
    files: [await toFile(fs.createReadStream("example_skill.zip"), "example_skill.zip")]
  });

  console.log(`Created skill: ${skill.id}`);
  console.log(`Latest version: ${skill.latest_version_id}`);
  ```

  ```csharp C#
  using System.IO;
  using Anthropic;
  using Anthropic.Models.Skills;

  AnthropicClient client = new();

  var parameters = new SkillCreateParams
  {
      Files = [
          new FileStream("example_skill.zip", FileMode.Open, FileAccess.Read)
      ],
  };

  var skill = await client.Skills.Create(parameters);

  Console.WriteLine($"Created skill: {skill.ID}");
  Console.WriteLine($"Latest version: {skill.LatestVersionID}");
  ```

  ```go Go
  package main

  import (
  	"context"
  	"fmt"
  	"io"
  	"log"
  	"os"

  	"github.com/anthropics/anthropic-sdk-go/v2"
  )

  func main() {
  	client := anthropic.NewClient()

  	zipFile, err := os.Open("example_skill.zip")
  	if err != nil {
  		log.Fatal(err)
  	}
  	defer zipFile.Close()

  	skill, err := client.Skills.New(context.TODO(), anthropic.SkillNewParams{
  		Files: []io.Reader{zipFile},
  	})
  	if err != nil {
  		log.Fatal(err)
  	}

  	fmt.Printf("Created skill: %s\n", skill.ID)
  	fmt.Printf("Latest version: %s\n", skill.LatestVersionID)
  }
  ```

  ```java Java
  import com.anthropic.client.AnthropicClient;
  import com.anthropic.client.okhttp.AnthropicOkHttpClient;
  import com.anthropic.core.MultipartField;
  import com.anthropic.models.skills.Skill;
  import com.anthropic.models.skills.SkillCreateParams;
  import java.io.IOException;
  import java.io.InputStream;
  import java.nio.file.Files;
  import java.nio.file.Path;

  void main() throws IOException {
      AnthropicClient client = AnthropicOkHttpClient.fromEnv();

      SkillCreateParams params = SkillCreateParams.builder()
          .addFile(MultipartField.<InputStream>builder()
              .value(Files.newInputStream(Path.of("example_skill.zip")))
              .filename("example_skill.zip")
              .contentType("application/zip")
              .build())
          .build();

      Skill skill = client.skills().create(params);

      IO.println("Created skill: " + skill.id());
      IO.println("Latest version: " + skill.latestVersionId());
  }
  ```

  ```php PHP
  use Anthropic\Client;
  use Anthropic\Core\FileParam;

  $client = new Client();

  $skill = $client->skills->create(
      files: [
          FileParam::fromResource(fopen('example_skill.zip', 'r')),
      ],
  );

  echo "Created skill: {$skill->id}\n";
  echo "Latest version: {$skill->latestVersionID}\n";
  ```

  ```ruby Ruby
  require "anthropic"

  client = Anthropic::Client.new

  skill = client.skills.create(
    files: [
      File.open("example_skill.zip", "rb")
    ]
  )

  puts "Created skill: #{skill.id}"
  puts "Latest version: #{skill.latest_version_id}"
  ```

  ```rust Rust
  use anthropic::{Client, Upload};

  #[tokio::main]
  async fn main() -> anthropic::Result<()> {
      let client = Client::from_env()?;

      let files = Upload::from_dir("example_skill").await?;
      let skill = client.skills().create(files).await?;

      println!("Created skill: {}", skill.id);
      println!("Latest version: {}", skill.latest_version_id);
      Ok(())
  }
  ```

  ```hcl Terraform
  # Publishes skills/pr-summary/ (SKILL.md at its root) as one skill.
  # Paths are relative to skills/, so the skill's top-level directory
  # is pr-summary/, matching the `name` in SKILL.md's frontmatter.
  resource "anthropic_skill" "pr_summary" {
    # ...
    dynamic "file" {
      for_each = fileset("${path.module}/skills", "pr-summary/**")
      content {
        path   = file.value
        source = "${path.module}/skills/${file.value}"
      }
    }
  }
  ```
</CodeGroup>

To list, retrieve, delete, and version custom skills, see [Managing custom skills](https://platform.claude.com/docs/en/build-with-claude/skills-guide#managing-custom-skills). For the full request and response schemas, see the [Create Skill](https://platform.claude.com/docs/en/api/skills/create) API reference. Skill bundles upload directly to the Skills API rather than through the [Files API](https://platform.claude.com/docs/en/build-with-claude/files).

## Attach skills to an agent

Attach skills when creating an agent. Each [session](https://platform.claude.com/docs/en/managed-agents/sessions) supports up to 500 skills, counted as the deduplicated set across every agent in the session (see [Multiagent orchestration](https://platform.claude.com/docs/en/managed-agents/multiagent-orchestration)).

<Note>
  Mounting more skills increases the time it takes for the session’s sandbox to start. Attach only the skills each agent needs for its task.
</Note>
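
Because the limit applies to the deduplicated set, a skill shared by several agents counts once. The following sketch estimates that count before you create a session. The `unique_skills` helper and the sample agents are hypothetical.

```python Python
MAX_SKILLS_PER_SESSION = 500


def unique_skills(agents):
    """Hypothetical helper: collect the distinct skills across all agents."""
    return {
        (skill["type"], skill["skill_id"])
        for agent in agents
        for skill in agent.get("skills", [])
    }


# Hypothetical agents: four entries in total, with xlsx attached twice.
agents = [
    {
        "skills": [
            {"type": "anthropic", "skill_id": "xlsx"},
            {"type": "custom", "skill_id": "skill_01AbCdEfGhIjKlMnOpQrStUv"},
        ]
    },
    {
        "skills": [
            {"type": "anthropic", "skill_id": "xlsx"},
            {"type": "anthropic", "skill_id": "pdf"},
        ]
    },
]

count = len(unique_skills(agents))
if count > MAX_SKILLS_PER_SESSION:
    raise ValueError(f"{count} skills exceeds the limit of {MAX_SKILLS_PER_SESSION}")
print(count)  # 3
```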

Each entry in the `skills` (csharp, go: `Skills`) array uses the following fields:

| Field | Description |
| ----- | ----- |
| `type` (csharp, go: `Type`) | Either `anthropic` for pre-built skills or `custom` for workspace-authored skills. |
| `skill_id` (java: `skillId`; php: `skillID`; csharp, go: `SkillID`) | The skill identifier. For Anthropic skills, use the short name (for example, `xlsx`). For custom skills, use the `skill_*` ID returned at creation (see [Create a custom skill](https://platform.claude.com/docs/en/managed-agents/skills#create-a-custom-skill)). |
| `version` (csharp, go: `Version`) | Optional. A specific version to pin, or `latest`. Defaults to `latest` when omitted. Applies to both Anthropic and custom skills. |

<CodeGroup defaultLanguage="CLI">
  ```bash cURL
  curl -sS https://api.anthropic.com/v1/agents \
    -H "x-api-key: $ANTHROPIC_API_KEY" \
    -H "anthropic-version: 2026-10-21" \
    -H "anthropic-beta: managed-agents-2026-04-01" \
    --json '{
      "name": "Financial Analyst",
      "model": "claude-opus-5-6",
      "system": "You are a financial analysis agent.",
      "skills": [
        {"type": "anthropic", "skill_id": "xlsx"},
        {"type": "custom", "skill_id": "skill_01AbCdEfGhIjKlMnOpQrStUv", "version": "latest"}
      ]
    }'
  ```

  <CodeGroupItem>
    ```bash CLI
    ant apply agent.md
    ```

    <File filename="agent.md">
      ```markdown
      ---
      name: Financial Analyst
      model: claude-opus-5-6
      skills:
        - type: anthropic
          skill_id: xlsx
        - type: custom
          skill_id: skill_01AbCdEfGhIjKlMnOpQrStUv
          version: latest
      ---

      You are a financial analysis agent.
      ```
    </File>
  </CodeGroupItem>

  ```python Python
  agent = client.beta.agents.create(
      name="Financial Analyst",
      model="claude-opus-5-6",
      system="You are a financial analysis agent.",
      skills=[
          {
              "type": "anthropic",
              "skill_id": "xlsx",
          },
          {
              "type": "custom",
              "skill_id": "skill_01AbCdEfGhIjKlMnOpQrStUv",
              "version": "latest",
          },
      ],
  )
  ```

  ```typescript TypeScript
  const agent = await client.beta.agents.create({
    name: "Financial Analyst",
    model: "claude-opus-5-6",
    system: "You are a financial analysis agent.",
    skills: [
      {
        type: "anthropic",
        skill_id: "xlsx"
      },
      {
        type: "custom",
        skill_id: "skill_01AbCdEfGhIjKlMnOpQrStUv",
        version: "latest"
      }
    ]
  });
  ```

  ```csharp C#
  using Anthropic.Models.Beta.Agents;

  var agent = await client.Beta.Agents.Create(new()
  {
      Name = "Financial Analyst",
      Model = BetaManagedAgentsModel.ClaudeOpus5_6,
      System = "You are a financial analysis agent.",
      Skills =
      [
          new BetaManagedAgentsAnthropicSkillParams { SkillID = "xlsx" },
          new BetaManagedAgentsCustomSkillParams { SkillID = "skill_01AbCdEfGhIjKlMnOpQrStUv", Version = "latest" },
      ],
  });
  ```

  ```go Go
  agent, err := client.Beta.Agents.New(ctx, anthropic.BetaAgentNewParams{
  	Name: "Financial Analyst",
  	Model: anthropic.BetaManagedAgentsModelConfigParams{
  		ID: anthropic.BetaManagedAgentsModelClaudeOpus5_6,
  	},
  	System: anthropic.String("You are a financial analysis agent."),
  	Skills: []anthropic.BetaManagedAgentsSkillParamsUnion{
  		{OfAnthropic: &anthropic.BetaManagedAgentsAnthropicSkillParams{
  			SkillID: "xlsx",
  		}},
  		{OfCustom: &anthropic.BetaManagedAgentsCustomSkillParams{
  			SkillID: "skill_01AbCdEfGhIjKlMnOpQrStUv",
  			Version: anthropic.String("latest"),
  		}},
  	},
  })
  if err != nil {
  	panic(err)
  }
  ```

  ```java Java
  import com.anthropic.models.beta.agents.*;

  var agent = client.beta().agents().create(
      AgentCreateParams.builder()
          .name("Financial Analyst")
          .model(BetaManagedAgentsModel.CLAUDE_OPUS_5_6)
          .system("You are a financial analysis agent.")
          .addSkill(
              BetaManagedAgentsAnthropicSkillParams.builder()
                  .skillId("xlsx")
                  .build()
          )
          .addSkill(
              BetaManagedAgentsCustomSkillParams.builder()
                  .skillId("skill_01AbCdEfGhIjKlMnOpQrStUv")
                  .version("latest")
                  .build()
          )
          .build()
  );
  ```

  ```php PHP
  use Anthropic\Beta\Agents\BetaManagedAgentsModel;

  $agent = $client->beta->agents->create(
      name: 'Financial Analyst',
      model: BetaManagedAgentsModel::CLAUDE_OPUS_5_6,
      system: 'You are a financial analysis agent.',
      skills: [
          ['type' => 'anthropic', 'skillID' => 'xlsx'],
          ['type' => 'custom', 'skillID' => 'skill_01AbCdEfGhIjKlMnOpQrStUv', 'version' => 'latest'],
      ],
  );
  ```

  ```ruby Ruby
  agent = client.beta.agents.create(
    name: "Financial Analyst",
    model: Anthropic::Beta::BetaManagedAgentsModel::CLAUDE_OPUS_5_6,
    system_: "You are a financial analysis agent.",
    skills: [
      {type: "anthropic", skill_id: "xlsx"},
      {type: "custom", skill_id: "skill_01AbCdEfGhIjKlMnOpQrStUv", version: "latest"}
    ]
  )
  ```

  ```rust Rust
  use anthropic::{
      Client,
      types::beta::agents::{
          AgentCreateParams, BetaManagedAgentsAnthropicSkillParams,
          BetaManagedAgentsCustomSkillParams, BetaManagedAgentsModel,
      },
  };

  #[tokio::main]
  async fn main() -> anthropic::Result<()> {
      let client = Client::from_env()?;

      let custom_skill =
          BetaManagedAgentsCustomSkillParams::new("skill_01AbCdEfGhIjKlMnOpQrStUv").version("latest");
      let params = AgentCreateParams::builder()
          .name("Financial Analyst")
          .model(BetaManagedAgentsModel::ClaudeOpus5_6)
          .system("You are a financial analysis agent.")
          .add_skill(BetaManagedAgentsAnthropicSkillParams::new("xlsx"))
          .add_skill(custom_skill)
          .build();
      let agent = client.beta().agents().create(params).await?;

      println!("Created agent: {}", agent.id);
      Ok(())
  }
  ```

  ```hcl Terraform
  resource "anthropic_beta_agent" "financial_analyst" {
    name  = "Financial Analyst"
    model = { id = "claude-opus-5-6" }
    skills = [
      {
        anthropic = {
          skill_id = "xlsx"
        }
      },
      {
        custom = {
          skill_id = "skill_01AbCdEfGhIjKlMnOpQrStUv" # or anthropic_skill.pr_summary.id
          version  = "latest"
        }
      },
    ]
    system = "You are a financial analysis agent."
  }
  ```
</CodeGroup>
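
If you build the `skills` array from configuration, a small helper can fill in each entry’s fields. This is a minimal sketch: `skill_entry` is hypothetical, and it assumes that only custom skill IDs start with `skill_`.

```python Python
def skill_entry(skill_id, version=None):
    """Hypothetical helper: build one entry of the skills array."""
    # Assumption: custom skill IDs start with "skill_"; short names such as
    # "xlsx" refer to pre-built Anthropic skills.
    skill_type = "custom" if skill_id.startswith("skill_") else "anthropic"
    entry = {"type": skill_type, "skill_id": skill_id}
    # Leave version out unless set; it then defaults to "latest".
    if version is not None:
        entry["version"] = version
    return entry


skills = [
    skill_entry("xlsx"),
    skill_entry("skill_01AbCdEfGhIjKlMnOpQrStUv", version="latest"),
]
```

The resulting list matches the array in the Python example, so you can pass it as `skills=skills` when creating the agent.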

## Load skills from a GitHub repository

Skills can also live in your code base. When a session mounts a repository through the [`github_repository` resource](https://platform.claude.com/docs/en/managed-agents/github), the platform scans the repository’s root `.claude/skills` directory at session start. Each skill found there becomes available to the agent. You don’t need to upload these skills or add them to the agent’s `skills` (csharp, go: `Skills`) array.

The agent receives each discovered skill’s name, description, and path in the sandbox. When a task matches, the agent reads the skill’s `SKILL.md`, along with any scripts and resources the skill ships. Discovery relies on the agent’s `read` tool from the [agent toolset](https://platform.claude.com/docs/en/managed-agents/tools), which is enabled by default; an agent with `read` disabled doesn’t load repository skills.

<Warning>
  Repository skills are agent instructions, so a mounted repository is part of your agent’s trust boundary. Any commit that reaches the repository (through a merged external pull request, a compromised dependency, or a contributor) can add or change a skill. The platform loads that skill at session start without a review step, and session tools such as `bash` and `web_fetch` let the agent act on its instructions. Mount only repositories you trust, and review `.claude/skills` before mounting a repository that accepts outside contributions.
</Warning>
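
One way to make that review repeatable is to record a hash of every skill file you approve, then compare it against a fresh local checkout. The following is a sketch of such a check, not a platform feature. Both helpers are hypothetical, and they cover only the root `.claude/skills` directory.

```python Python
import hashlib
from pathlib import Path


def fingerprint_skills(repo_root):
    """Hypothetical helper: map each file under .claude/skills to its SHA-256."""
    skills_dir = Path(repo_root) / ".claude" / "skills"
    return {
        path.relative_to(skills_dir).as_posix(): hashlib.sha256(path.read_bytes()).hexdigest()
        for path in sorted(skills_dir.rglob("*"))
        if path.is_file()
    }


def changed_files(approved, current):
    """Hypothetical helper: list files that were added, removed, or modified."""
    # A path missing from one side compares as None, so it counts as changed.
    return sorted(
        path
        for path in approved.keys() | current.keys()
        if approved.get(path) != current.get(path)
    )
```

Save the result of `fingerprint_skills` after each review, and create the session only when `changed_files` returns an empty list. The check is meaningful only if the session mounts the same commit you inspected locally.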

<Note>
  Repository skill discovery runs in cloud sandboxes. [Self-hosted sandboxes](https://platform.claude.com/docs/en/managed-agents/self-hosted-sandboxes) don’t support GitHub repository resources.
</Note>

Discovery finds skills at exactly `.claude/skills/<skill-name>/SKILL.md`, relative to the repository root. Each skill directory sits one level below `.claude/skills`:

* `your-repo/`
  * `.claude/`
    * `skills/`
      * `code-review/`
        * `SKILL.md`
      * `release-process/`
        * `SKILL.md`
        * `scripts/`
          * `run_checks.sh`
  * `src/`

Locations that don’t match this layout aren’t discovered at session start:

* `.claude/skills/SKILL.md`: a `SKILL.md` with no skill directory around it
* `.claude/skills/tools/code-review/SKILL.md`: nested more than one directory level deep
* `skills/code-review/SKILL.md`: a `skills` directory outside `.claude`

Skills in a `.claude/skills` directory elsewhere in the repository, such as inside a package subdirectory, aren’t announced to the agent at session start. They can still surface when the agent reads files under that subtree.
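
To check a repository’s layout locally, you can approximate the path rule with a single glob pattern. This sketch mirrors only the layout rule described on this page, not the platform’s scanner. The `discover_skills` helper and the `packages/api` path are hypothetical.

```python Python
import tempfile
from pathlib import Path


def discover_skills(repo_root):
    """Hypothetical helper: list SKILL.md files that match the discovery layout."""
    root = Path(repo_root)
    # "*" matches exactly one path segment, so deeper nesting doesn't match.
    matches = root.glob(".claude/skills/*/SKILL.md")
    return sorted(path.relative_to(root).as_posix() for path in matches if path.is_file())


layout = [
    ".claude/skills/code-review/SKILL.md",  # matches
    ".claude/skills/release-process/SKILL.md",  # matches
    ".claude/skills/SKILL.md",  # no skill directory
    ".claude/skills/tools/code-review/SKILL.md",  # nested too deep
    "skills/code-review/SKILL.md",  # outside .claude
    "packages/api/.claude/skills/lint/SKILL.md",  # not at the root (hypothetical path)
]

# Build the layout in a temporary directory and scan it.
with tempfile.TemporaryDirectory() as repo:
    for relative_path in layout:
        path = Path(repo) / relative_path
        path.parent.mkdir(parents=True, exist_ok=True)
        path.touch()
    found = discover_skills(repo)

print(found)
# ['.claude/skills/code-review/SKILL.md', '.claude/skills/release-process/SKILL.md']
```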

Repository skills use the same `SKILL.md` format as the custom skills you upload. For the format and authoring guidance, see [Agent Skills](https://platform.claude.com/docs/en/agents-and-tools/agent-skills/overview) and [Skill authoring best practices](https://platform.claude.com/docs/en/agents-and-tools/agent-skills/best-practices).

To load skills from a repository, create a session that mounts it. This is the same request shown in [Accessing GitHub](https://platform.claude.com/docs/en/managed-agents/github); `mount_path` (java, php: `mountPath`; csharp, go: `MountPath`) is optional and defaults to `/workspace/<repo-name>`:

<CodeGroup>
  ```bash cURL
  curl -fsS https://api.anthropic.com/v1/sessions \
    -H "x-api-key: $ANTHROPIC_API_KEY" \
    -H "anthropic-version: 2026-10-21" \
    -H "anthropic-beta: managed-agents-2026-04-01" \
    -H "content-type: application/json" \
    -d @- <<JSON
  {
    "agent": "$agent_id",
    "environment_id": "$environment_id",
    "resources": [
      {
        "type": "github_repository",
        "url": "https://github.com/org/repo",
        "mount_path": "/workspace/repo",
        "authorization_token": "ghp_your_github_token"
      }
    ]
  }
  JSON
  ```

  ```bash CLI
  ant beta:sessions create \
    --agent "$AGENT_ID" \
    --environment-id "$ENVIRONMENT_ID" <<'EOF'
  resources:
    - type: github_repository
      url: https://github.com/org/repo
      mount_path: /workspace/repo
      authorization_token: ghp_your_github_token
  EOF
  ```

  ```python Python
  session = client.beta.sessions.create(
      agent=agent.id,
      environment_id=environment.id,
      resources=[
          {
              "type": "github_repository",
              "url": "https://github.com/org/repo",
              "mount_path": "/workspace/repo",
              "authorization_token": "ghp_your_github_token",
          },
      ],
  )
  ```

  ```typescript TypeScript
  const session = await client.beta.sessions.create({
    agent: agent.id,
    environment_id: environment.id,
    resources: [
      {
        type: "github_repository",
        url: "https://github.com/org/repo",
        mount_path: "/workspace/repo",
        authorization_token: "ghp_your_github_token"
      }
    ]
  });
  ```

  ```csharp C#
  var session = await client.Beta.Sessions.Create(new()
  {
      Agent = agent.ID,
      EnvironmentID = environment.ID,
      Resources =
      [
          new BetaManagedAgentsGitHubRepositoryResourceParams
          {
              Url = "https://github.com/org/repo",
              MountPath = "/workspace/repo",
              AuthorizationToken = "ghp_your_github_token",
          },
      ],
  });
  ```

  ```go Go
  session, err := client.Beta.Sessions.New(ctx, anthropic.BetaSessionNewParams{
  	Agent:         anthropic.BetaSessionNewParamsAgentUnion{OfString: anthropic.String(agent.ID)},
  	EnvironmentID: environment.ID,
  	Resources: []anthropic.BetaSessionNewParamsResourceUnion{
  		{
  			OfGitHubRepository: &anthropic.BetaManagedAgentsGitHubRepositoryResourceParams{
  				URL:                "https://github.com/org/repo",
  				MountPath:          anthropic.String("/workspace/repo"),
  				AuthorizationToken: "ghp_your_github_token",
  			},
  		},
  	},
  })
  if err != nil {
  	panic(err)
  }
  ```

  ```java Java
  var session = client.beta().sessions().create(SessionCreateParams.builder()
      .agent(agent.id())
      .environmentId(environment.id())
      .addResource(BetaManagedAgentsGitHubRepositoryResourceParams.builder()
          .url("https://github.com/org/repo")
          .mountPath("/workspace/repo")
          .authorizationToken("ghp_your_github_token")
          .build())
      .build());
  ```

  ```php PHP
  $session = $client->beta->sessions->create(
      agent: $agent->id,
      environmentID: $environment->id,
      resources: [
          [
              'type' => 'github_repository',
              'url' => 'https://github.com/org/repo',
              'mountPath' => '/workspace/repo',
              'authorizationToken' => 'ghp_your_github_token',
          ],
      ],
  );
  ```

  ```ruby Ruby
  session = client.beta.sessions.create(
    agent: agent.id,
    environment_id: environment.id,
    resources: [
      {
        type: "github_repository",
        url: "https://github.com/org/repo",
        mount_path: "/workspace/repo",
        authorization_token: "ghp_your_github_token"
      }
    ]
  )
  ```

  ```rust Rust
  let repo = BetaManagedAgentsGitHubRepositoryResourceParams::new("https://github.com/org/repo")
      .mount_path("/workspace/repo")
      .authorization_token("ghp_your_github_token");
  let params = SessionCreateParams::builder()
      .agent(&agent.id)
      .environment_id(&environment.id)
      .add_resource(repo)
      .build();
  let session = client.beta().sessions().create(params).await?;
  ```
</CodeGroup>

For private repositories, the resource’s `authorization_token` (java, php: `authorizationToken`; csharp, go: `AuthorizationToken`) must have access to the repository. This is the same personal access token flow used for any repository mount; see [Token permissions](https://platform.claude.com/docs/en/managed-agents/github#token-permissions).
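
The examples on this page use a placeholder token. To keep a real token out of source control, you might read it from the environment instead. In this minimal sketch, the `github_resource` helper and the `GITHUB_TOKEN` variable name are assumptions; the resource fields are the ones shown on this page.

```python Python
import os


def github_resource(url, token_env="GITHUB_TOKEN", mount_path=None):
    """Hypothetical helper: build a github_repository resource entry."""
    resource = {
        "type": "github_repository",
        "url": url,
        # Assumption: the token is stored in GITHUB_TOKEN. A missing variable
        # raises KeyError before any request is sent.
        "authorization_token": os.environ[token_env],
    }
    # Omit mount_path to use the default, /workspace/<repo-name>.
    if mount_path is not None:
        resource["mount_path"] = mount_path
    return resource
```

Pass the result when creating the session, for example `resources=[github_resource("https://github.com/org/repo")]`.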

Discovered skills follow the checked-out state of the repository: the `checkout` (csharp, go: `Checkout`) branch or commit when the resource sets one, otherwise the repository’s default branch. The scan runs once, when the session starts. Commits pushed mid-session are not picked up; to load updated skills, start a new session.

Repository skills work alongside skills attached through the agent’s `skills` (csharp, go: `Skills`) array. If a repository skill shares a name with an attached skill, or with a skill from another mounted repository, both are available. The agent receives each one with its own path.
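
To see which names overlap before you mount several repositories, you can group skills by name across local checkouts. This is a sketch under two assumptions: a skill’s name is the `name` field in its `SKILL.md` frontmatter, written as a plain one-line value, and the directory name is an acceptable fallback. Both helpers are hypothetical.

```python Python
from collections import defaultdict
from pathlib import Path


def read_skill_name(skill_md):
    """Hypothetical helper: read `name` from the SKILL.md frontmatter."""
    lines = skill_md.read_text(encoding="utf-8").splitlines()
    if lines and lines[0].strip() == "---":
        for line in lines[1:]:
            if line.strip() == "---":
                break  # End of frontmatter.
            # Assumption: name is a plain, unquoted, one-line value.
            if line.startswith("name:"):
                return line.split(":", 1)[1].strip()
    # Assumption: fall back to the directory name.
    return skill_md.parent.name


def find_shared_names(repo_roots):
    """Hypothetical helper: map each repeated skill name to its SKILL.md paths."""
    paths_by_name = defaultdict(list)
    for root in repo_roots:
        for skill_md in sorted(Path(root).glob(".claude/skills/*/SKILL.md")):
            paths_by_name[read_skill_name(skill_md)].append(skill_md)
    return {name: paths for name, paths in paths_by_name.items() if len(paths) > 1}
```

The check covers repository skills only, so compare names against attached skills separately.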

## Next steps

<CardGroup cols={2}>
  <Card title="Cloud environment setup" icon="settings" href="https://platform.claude.com/docs/en/managed-agents/environments">
    Customize cloud sandboxes for your sessions.
  </Card>

  <Card title="Using Agent Skills with the API" icon="code" href="https://platform.claude.com/docs/en/build-with-claude/skills-guide">
    Learn how to use Agent Skills to extend Claude’s capabilities through the API.
  </Card>

  <Card title="Files API" icon="file" href="https://platform.claude.com/docs/en/build-with-claude/files">
    Upload files once and reference them across API requests.
  </Card>

  <Card title="Get started with Agent Skills in the API" icon="graduation-cap" href="https://platform.claude.com/docs/en/agents-and-tools/agent-skills/quickstart">
    Learn how to use Agent Skills to create documents with the Claude API in under 10 minutes.
  </Card>
</CardGroup>