---
title: Tools
url: https://platform.claude.com/docs/en/managed-agents/tools
description: Configure tools available to your agent.
featureMetadata:
  topic:
    title: Managed Agents
    url: https://platform.claude.com/docs/en/managed-agents/overview
  status: beta
  betaHeader: managed-agents-2026-04-01
  zdr:
    eligibility: not-eligible
    note: Not eligible for ZDR, except for self-hosted Managed Agents under Legacy ZDR. Sessions are stateful resources; transcripts persist until you delete them.
  supportedModels:
    - claude-fable-5-2
    - claude-mythos-5-2
    - claude-fable-5-1
    - claude-mythos-5-1
    - claude-fable-5
    - claude-mythos-5
    - claude-mythos-preview
    - claude-opus-5-6
    - claude-opus-5-5
    - claude-opus-5
    - claude-sonnet-5-6
    - claude-sonnet-5-5
    - claude-sonnet-5
    - claude-haiku-5-5
    - claude-haiku-4-5-20251001
    - claude-opus-4-8
    - claude-opus-4-7
    - claude-opus-4-6
    - claude-sonnet-4-6
    - claude-opus-4-5-20251101
  supportedPlatforms:
    Claude API: beta
    Amazon Bedrock:
      availability: beta
      note: "On Amazon Bedrock, the web fetch and web search tools are not available. For web search, an agent can use AWS's Web Search Tool through Amazon Bedrock AgentCore Gateway: see [Claude Managed Agents for Amazon Bedrock](https://platform.claude.com/docs/en/managed-agents/amazon-bedrock)."
    Claude Platform on AWS: beta
---

Claude Managed Agents provides a set of built-in tools that Claude can use autonomously within a [session](https://platform.claude.com/docs/en/managed-agents/sessions). You control which tools are available by specifying them in the agent configuration.

Claude Managed Agents also supports custom, user-defined tools. Your application runs these tools separately and returns the results to Claude, which uses them to continue the task. To give the agent tools from an MCP server, use the [MCP connector](https://platform.claude.com/docs/en/managed-agents/mcp-connector) instead.

## Available tools

The agent toolset includes the following tools. All are enabled by default when you include the toolset in the agent configuration.

| Tool | Name | Description |
| ----- | ----- | ----- |
| Bash | `bash` | Run bash commands in a shell session |
| Read | `read` | Read a file from the sandbox filesystem |
| Write | `write` | Write a file to the sandbox filesystem |
| Edit | `edit` | Perform string replacement in a file |
| Glob | `glob` | Perform fast file pattern matching using glob patterns |
| Grep | `grep` | Search text using regex patterns |
| Web fetch | `web_fetch` | Fetch content from a URL |
| Web search | `web_search` | Search the web for information |

When a tool output exceeds 100,000 characters (about 25,000 tokens), it is automatically written to a file in the [sandbox](https://platform.claude.com/docs/en/managed-agents/environments). The model receives a truncated preview with the file path and can read the full content from there.

In a session with [async tools](https://platform.claude.com/docs/en/managed-agents/async-tools), the agent calls its tools from scripts, and several scripts can use the shell. See [Shell commands](https://platform.claude.com/docs/en/managed-agents/async-tools-rules#shell-commands).

## Configuring the toolset

Enable the full toolset with `agent_toolset_20260401` when creating an agent. Use the `configs` (csharp, go: `Configs`) array to disable specific tools or override their settings. Each entry is identified by its `name` (csharp, go: `Name`), which takes a value from the Name column in [Available tools](https://platform.claude.com/docs/en/managed-agents/tools#available-tools). An entry also accepts an optional `type` (csharp, go: `Type`) field with the same value.

Each config entry can also set a `permission_policy` (java, php: `permissionPolicy`; csharp, go: `PermissionPolicy`). The policy controls whether the tool’s calls run without confirmation, require confirmation, or go to the server, which evaluates each call. See [Permission policies](https://platform.claude.com/docs/en/managed-agents/permission-policies) for the available policy types.
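As a minimal sketch, this toolset entry sets a policy on `bash` only and leaves the other tools at their defaults. Built-in tools accept the same `{"type": "auto"}` policy that custom tools use for server evaluation.

```python
import json

toolset = {
    "type": "agent_toolset_20260401",
    "configs": [
        {"name": "bash", "permission_policy": {"type": "auto"}},
    ],
}

# Print the entry as it would appear in the request's `tools` array.
print(json.dumps(toolset, indent=2))
```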

The following example enables the toolset and disables `web_fetch`:

<CodeGroup defaultLanguage="CLI">
  ```bash cURL
  curl -fsSL https://api.anthropic.com/v1/agents \
    -H "x-api-key: $ANTHROPIC_API_KEY" \
    -H "anthropic-version: 2026-10-21" \
    -H "anthropic-beta: managed-agents-2026-04-01" \
    -H "content-type: application/json" \
    -d '{
      "name": "Coding Assistant",
      "model": "claude-opus-5-6",
      "tools": [
        {
          "type": "agent_toolset_20260401",
          "configs": [
            {"name": "web_fetch", "enabled": false}
          ]
        }
      ]
    }'
  ```

  <CodeGroupItem>
    ```bash CLI
    ant apply agent.md
    ```

    <File filename="agent.md">
      ```markdown
      ---
      name: Coding Assistant
      model: claude-opus-5-6
      tools:
        - type: agent_toolset_20260401
          configs:
            - name: web_fetch
              enabled: false
      ---
      ```
    </File>
  </CodeGroupItem>

  ```python Python
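  from anthropic import Anthropic

  client = Anthropic()  # Reads ANTHROPIC_API_KEY from the environment.

  agent = client.beta.agents.create(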
      name="Coding Assistant",
      model="claude-opus-5-6",
      tools=[
          {
              "type": "agent_toolset_20260401",
              "configs": [
                  {"name": "web_fetch", "enabled": False},
              ],
          },
      ],
  )
  ```

  ```typescript TypeScript
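  import Anthropic from "@anthropic-ai/sdk";

  const client = new Anthropic(); // Reads ANTHROPIC_API_KEY from the environment.

  const agent = await client.beta.agents.create({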
    name: "Coding Assistant",
    model: "claude-opus-5-6",
    tools: [
      {
        type: "agent_toolset_20260401",
        configs: [{ name: "web_fetch", enabled: false }]
      }
    ]
  });
  ```

  ```csharp C#
  using Anthropic;
  using Anthropic.Models.Beta.Agents;

  // Reads ANTHROPIC_API_KEY from the environment.
  AnthropicClient client = new();

  var agent = await client.Beta.Agents.Create(new()
  {
      Name = "Coding Assistant",
      Model = BetaManagedAgentsModel.ClaudeOpus5_6,
      Tools =
      [
          new BetaManagedAgentsAgentToolset20260401Params
          {
              Configs =
              [
                  new BetaManagedAgentsWebFetchToolConfigParams { Enabled = false },
              ],
          },
      ],
  });
  ```

  ```go Go
  package main

  import (
  	"context"

  	"github.com/anthropics/anthropic-sdk-go/v2"
  )

  func main() {
  	ctx := context.Background()
  	client := anthropic.NewClient() // Reads ANTHROPIC_API_KEY from the environment.

  	agent, err := client.Beta.Agents.New(ctx, anthropic.BetaAgentNewParams{
  		Name: "Coding Assistant",
  		Model: anthropic.BetaManagedAgentsModelConfigParams{
  			ID: anthropic.BetaManagedAgentsModelClaudeOpus5_6,
  		},
  		Tools: []anthropic.BetaAgentNewParamsToolUnion{{
  			OfAgentToolset20260401: &anthropic.BetaManagedAgentsAgentToolset20260401Params{
  				Configs: []anthropic.BetaManagedAgentsAgentToolConfigParamsUnion{{
  					OfWebFetch: &anthropic.BetaManagedAgentsWebFetchToolConfigParams{
  						Enabled: anthropic.Bool(false),
  					},
  				}},
  			},
  		}},
  	})
  	if err != nil {
  		panic(err)
  	}
  	_ = agent // Go rejects unused variables; use the created agent here.
  }
  ```

  ```java Java
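  import com.anthropic.client.okhttp.AnthropicOkHttpClient;
  import com.anthropic.models.beta.agents.*;

  // Reads ANTHROPIC_API_KEY from the environment.
  var client = AnthropicOkHttpClient.fromEnv();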

  var agent = client.beta().agents().create(AgentCreateParams.builder()
      .name("Coding Assistant")
      .model(BetaManagedAgentsModel.CLAUDE_OPUS_5_6)
      .addTool(BetaManagedAgentsAgentToolset20260401Params.builder()
          .addConfig(BetaManagedAgentsWebFetchToolConfigParams.builder()
              .enabled(false)
              .build())
          .build())
      .build());
  ```

  ```php PHP
  use Anthropic\Beta\Agents\BetaManagedAgentsAgentToolset20260401Params;
  use Anthropic\Beta\Agents\BetaManagedAgentsModel;
  use Anthropic\Beta\Agents\BetaManagedAgentsWebFetchToolConfigParams;
  use Anthropic\Client;

  $client = new Client(apiKey: getenv('ANTHROPIC_API_KEY'));

  $agent = $client->beta->agents->create(
      name: 'Coding Assistant',
      model: BetaManagedAgentsModel::CLAUDE_OPUS_5_6,
      tools: [
          BetaManagedAgentsAgentToolset20260401Params::with(
              configs: [
                  BetaManagedAgentsWebFetchToolConfigParams::with(enabled: false),
              ],
          ),
      ],
  );
  ```

  ```ruby Ruby
  require "anthropic"

  client = Anthropic::Client.new # Reads ANTHROPIC_API_KEY from the environment.

  agent = client.beta.agents.create(
    name: "Coding Assistant",
    model: Anthropic::Beta::BetaManagedAgentsModel::CLAUDE_OPUS_5_6,
    tools: [
      {
        type: :agent_toolset_20260401,
        configs: [
          {name: :web_fetch, enabled: false}
        ]
      }
    ]
  )
  ```

  ```rust Rust
  use anthropic::{
      Client,
      types::beta::agents::{
          AgentCreateParams, BetaManagedAgentsAgentToolset20260401Params, BetaManagedAgentsModel,
          BetaManagedAgentsWebFetchToolConfigParams,
      },
  };

  #[tokio::main]
  async fn main() -> anthropic::Result<()> {
      let client = Client::from_env()?;

      let toolset = BetaManagedAgentsAgentToolset20260401Params::new()
          .add_config(BetaManagedAgentsWebFetchToolConfigParams::new().enabled(false));
      let params = AgentCreateParams::builder()
          .name("Coding Assistant")
          .model(BetaManagedAgentsModel::ClaudeOpus5_6)
          .add_tool(toolset)
          .build();
      let agent = client.beta().agents().create(params).await?;
      Ok(())
  }
  ```

  ```hcl Terraform
  resource "anthropic_beta_agent" "coding_assistant" {
    name  = "Coding Assistant"
    model = { id = "claude-opus-5-6" }
    tools = [
      {
        agent_toolset_20260401 = {
          configs = [
            { web_fetch = { enabled = false } },
          ]
        }
      },
    ]
  }
  ```
</CodeGroup>

### Disabling specific tools

To disable a tool, set `enabled: false` in its `configs` entry:

```json
{
  "type": "agent_toolset_20260401",
  "configs": [
    { "name": "web_fetch", "enabled": false },
    { "name": "web_search", "enabled": false }
  ]
}
```

With the Terraform provider, this entry goes in the `tools` argument of an `anthropic_beta_agent` resource:

```hcl
tools = [
  {
    agent_toolset_20260401 = {
      configs = [
        { web_fetch = { enabled = false } },
        { web_search = { enabled = false } },
      ]
    }
  },
]
```

### Enabling only specific tools

The `default_config` object sets the baseline for every tool in the set, and per-tool `configs` entries override it. To start with everything off and enable only what you need, set `default_config.enabled` to `false`:

```json
{
  "type": "agent_toolset_20260401",
  "default_config": { "enabled": false },
  "configs": [
    { "name": "bash", "enabled": true },
    { "name": "read", "enabled": true },
    { "name": "write", "enabled": true }
  ]
}
```

With the Terraform provider, this entry goes in the `tools` argument of an `anthropic_beta_agent` resource:

```hcl
tools = [
  {
    agent_toolset_20260401 = {
      default_config = { enabled = false }
      configs = [
        { bash = { enabled = true } },
        { read = { enabled = true } },
        { write = { enabled = true } },
      ]
    }
  },
]
```
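The precedence between `default_config` and `configs` can be sketched as a small lookup. The `enabled_tools` helper is hypothetical and only models the rule described above.

```python
# Names from the Available tools table.
BUILTIN_TOOLS = ["bash", "read", "write", "edit", "glob", "grep", "web_fetch", "web_search"]


def enabled_tools(toolset: dict) -> list:
    """Hypothetical helper: list the tools a toolset entry leaves enabled."""
    # All tools are enabled by default unless default_config says otherwise.
    baseline = toolset.get("default_config", {}).get("enabled", True)
    overrides = {
        entry["name"]: entry["enabled"]
        for entry in toolset.get("configs", [])
    }
    return [name for name in BUILTIN_TOOLS if overrides.get(name, baseline)]


allowlist = {
    "type": "agent_toolset_20260401",
    "default_config": {"enabled": False},
    "configs": [
        {"name": "bash", "enabled": True},
        {"name": "read", "enabled": True},
        {"name": "write", "enabled": True},
    ],
}
print(enabled_tools(allowlist))  # ['bash', 'read', 'write']
```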

### Restricting web search and web fetch

The `web_search` and `web_fetch` entries also accept domain lists, a cap on fetched content, and a search location. See [Restrict web search and web fetch domains](https://platform.claude.com/docs/en/managed-agents/tools-web-restrictions).

### Config entry types in the SDKs

The SDKs type each `configs` (csharp, go: `Configs`) entry by tool. The entry type is a union with one member for each built-in tool, discriminated by `type` (csharp, go: `Type`).

If your SDK takes typed values rather than plain dictionaries or hashes, the element type of `configs` (csharp, go: `Configs`) is the union itself. Build each entry from its per-tool member type.

You can omit `type` (csharp, go: `Type`) when you construct an entry, because the server infers it from `name` (csharp, go: `Name`). Responses always include it. This typing does not change the JSON that an entry serializes to. A request whose entries set only `name`, `enabled`, and `permission_policy` is valid with or without `type`.
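A minimal sketch of that equivalence: because `type` takes the same value as `name`, both request forms describe the same entry. The `with_inferred_type` helper is hypothetical and stands in for the inference the server performs.

```python
def with_inferred_type(entry: dict) -> dict:
    """Hypothetical helper: fill in `type` from `name` when it is missing."""
    # An explicit `type` in the entry overwrites the inferred one.
    return {"type": entry["name"], **entry}


short_form = {"name": "web_fetch", "enabled": False}
explicit_form = {"type": "web_fetch", "name": "web_fetch", "enabled": False}

print(with_inferred_type(short_form) == explicit_form)  # True
```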

## Custom tools

Custom tools are analogous to [user-defined client tools](https://platform.claude.com/docs/en/agents-and-tools/tool-use/how-tool-use-works#user-defined-tools-client-executed) in the Messages API. You specify which operations are available and what they return, and Claude determines when and how to call them.

Claude does not run a custom tool itself. It emits a structured request, your code runs the operation, and you return the result to the session.

The following example creates an agent with one custom tool, `get_weather`, and no built-in tools:

<CodeGroup defaultLanguage="CLI">
  ```bash cURL
  curl -fsSL https://api.anthropic.com/v1/agents \
    -H "x-api-key: $ANTHROPIC_API_KEY" \
    -H "anthropic-version: 2026-10-21" \
    -H "anthropic-beta: managed-agents-2026-04-01" \
    -H "content-type: application/json" \
    -d '{
      "name": "Weather Agent",
      "model": "claude-opus-5-6",
      "tools": [
        {
          "type": "custom",
          "name": "get_weather",
          "description": "Get current weather for a location",
          "input_schema": {
            "type": "object",
            "properties": {
              "location": {"type": "string", "description": "City name"}
            },
            "required": ["location"]
          }
        }
      ]
    }'
  ```

  <CodeGroupItem>
    ```bash CLI
    ant apply agent.md
    ```

    <File filename="agent.md">
      ```markdown
      ---
      name: Weather Agent
      model: claude-opus-5-6
      tools:
        - type: custom
          name: get_weather
          description: Get current weather for a location
          input_schema:
            type: object
            properties:
              location:
                type: string
                description: City name
            required:
              - location
      ---
      ```
    </File>
  </CodeGroupItem>

  ```python Python
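  from anthropic import Anthropic

  client = Anthropic()  # Reads ANTHROPIC_API_KEY from the environment.

  agent = client.beta.agents.create(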
      name="Weather Agent",
      model="claude-opus-5-6",
      tools=[
          {
              "type": "custom",
              "name": "get_weather",
              "description": "Get current weather for a location",
              "input_schema": {
                  "type": "object",
                  "properties": {
                      "location": {"type": "string", "description": "City name"},
                  },
                  "required": ["location"],
              },
          },
      ],
  )
  ```

  ```typescript TypeScript
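  import Anthropic from "@anthropic-ai/sdk";

  const client = new Anthropic(); // Reads ANTHROPIC_API_KEY from the environment.

  const agent = await client.beta.agents.create({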
    name: "Weather Agent",
    model: "claude-opus-5-6",
    tools: [
      {
        type: "custom",
        name: "get_weather",
        description: "Get current weather for a location",
        input_schema: {
          type: "object",
          properties: { location: { type: "string", description: "City name" } },
          required: ["location"]
        }
      }
    ]
  });
  ```

  ```csharp C#
  using System.Text.Json;
  using Anthropic;
  using Anthropic.Models.Beta.Agents;

  // Reads ANTHROPIC_API_KEY from the environment.
  AnthropicClient client = new();

  var agent = await client.Beta.Agents.Create(new()
  {
      Name = "Weather Agent",
      Model = BetaManagedAgentsModel.ClaudeOpus5_6,
      Tools =
      [
          new BetaManagedAgentsCustomToolParams
          {
              Name = "get_weather",
              Description = "Get current weather for a location",
              InputSchema = new()
              {
                  Properties = new Dictionary<string, JsonElement>
                  {
                      ["location"] = JsonSerializer.SerializeToElement(
                          new { type = "string", description = "City name" }
                      ),
                  },
                  Required = ["location"],
              },
          },
      ],
  });
  ```

  ```go Go
  package main

  import (
  	"context"

  	"github.com/anthropics/anthropic-sdk-go/v2"
  )

  func main() {
  	ctx := context.Background()
  	client := anthropic.NewClient() // Reads ANTHROPIC_API_KEY from the environment.

  	agent, err := client.Beta.Agents.New(ctx, anthropic.BetaAgentNewParams{
  		Name: "Weather Agent",
  		Model: anthropic.BetaManagedAgentsModelConfigParams{
  			ID: anthropic.BetaManagedAgentsModelClaudeOpus5_6,
  		},
  		Tools: []anthropic.BetaAgentNewParamsToolUnion{{
  			OfCustom: &anthropic.BetaManagedAgentsCustomToolParams{
  				Name:        "get_weather",
  				Description: "Get current weather for a location",
  				InputSchema: anthropic.BetaManagedAgentsCustomToolInputSchemaParam{
  					Properties: map[string]any{
  						"location": map[string]any{
  							"type":        "string",
  							"description": "City name",
  						},
  					},
  					Required: []string{"location"},
  				},
  			},
  		}},
  	})
  	if err != nil {
  		panic(err)
  	}
  	_ = agent // Go rejects unused variables; use the created agent here.
  }
  ```

  ```java Java
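  import com.anthropic.client.okhttp.AnthropicOkHttpClient;
  import com.anthropic.core.JsonValue;
  import com.anthropic.models.beta.agents.*;
  import java.util.Map;

  // Reads ANTHROPIC_API_KEY from the environment.
  var client = AnthropicOkHttpClient.fromEnv();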

  var agent = client.beta().agents().create(AgentCreateParams.builder()
      .name("Weather Agent")
      .model(BetaManagedAgentsModel.CLAUDE_OPUS_5_6)
      .addTool(BetaManagedAgentsCustomToolParams.builder()
          .name("get_weather")
          .description("Get current weather for a location")
          .inputSchema(BetaManagedAgentsCustomToolInputSchema.builder()
              .properties(BetaManagedAgentsCustomToolInputSchema.Properties.builder()
                  .putAdditionalProperty("location", JsonValue.from(Map.of(
                      "type", "string",
                      "description", "City name")))
                  .build())
              .addRequired("location")
              .build())
          .build())
      .build());
  ```

  ```php PHP
  use Anthropic\Beta\Agents\BetaManagedAgentsCustomToolInputSchema;
  use Anthropic\Beta\Agents\BetaManagedAgentsCustomToolParams;
  use Anthropic\Beta\Agents\BetaManagedAgentsModel;
  use Anthropic\Client;

  $client = new Client(apiKey: getenv('ANTHROPIC_API_KEY'));

  $agent = $client->beta->agents->create(
      name: 'Weather Agent',
      model: BetaManagedAgentsModel::CLAUDE_OPUS_5_6,
      tools: [
          BetaManagedAgentsCustomToolParams::with(
              name: 'get_weather',
              description: 'Get current weather for a location',
              inputSchema: BetaManagedAgentsCustomToolInputSchema::with(
                  properties: ['location' => ['type' => 'string', 'description' => 'City name']],
                  required: ['location'],
              ),
          ),
      ],
  );
  ```

  ```ruby Ruby
  require "anthropic"

  client = Anthropic::Client.new # Reads ANTHROPIC_API_KEY from the environment.

  agent = client.beta.agents.create(
    name: "Weather Agent",
    model: Anthropic::Beta::BetaManagedAgentsModel::CLAUDE_OPUS_5_6,
    tools: [
      {
        type: :custom,
        name: "get_weather",
        description: "Get current weather for a location",
        input_schema: {
          type: :object,
          properties: {location: {type: "string", description: "City name"}},
          required: ["location"]
        }
      }
    ]
  )
  ```

  ```rust Rust
  use anthropic::{
      Client,
      types::beta::agents::{
          AgentCreateParams, BetaManagedAgentsCustomToolInputSchema,
          BetaManagedAgentsCustomToolParams, BetaManagedAgentsModel,
      },
  };
  use serde_json::json;

  #[tokio::main]
  async fn main() -> anthropic::Result<()> {
      let client = Client::from_env()?;

      let schema = BetaManagedAgentsCustomToolInputSchema::try_from(json!({
          "type": "object",
          "properties": { "location": { "type": "string", "description": "City name" } },
          "required": ["location"],
      }))?;
      let tool = BetaManagedAgentsCustomToolParams::builder()
          .name("get_weather")
          .description("Get current weather for a location")
          .input_schema(schema)
          .build();

      let params = AgentCreateParams::builder()
          .name("Weather Agent")
          .model(BetaManagedAgentsModel::ClaudeOpus5_6)
          .add_tool(tool)
          .build();
      let agent = client.beta().agents().create(params).await?;
      Ok(())
  }
  ```

  ```hcl Terraform
  resource "anthropic_beta_agent" "weather_agent" {
    name  = "Weather Agent"
    model = { id = "claude-opus-5-6" }
    tools = [
      {
        custom = {
          name        = "get_weather"
          description = "Get current weather for a location"
          input_schema = jsonencode({
            type = "object"
            properties = {
              location = {
                type        = "string"
                description = "City name"
              }
            }
            required = ["location"]
          })
        }
      },
    ]
  }
  ```
</CodeGroup>

New custom tool names can’t start with `mcp__` or `ant__`, and can’t match the name of a built-in agent tool. A request that breaks this rule returns a 400 error.

An existing custom tool might already have a name that starts with `ant__`. An agent with such a tool accepts an update only if the update sends `tools` (csharp, go: `Tools`) without that name, so rename or remove the tool in your next update. A new session is refused with a 400 error if such a tool is on any of these agents:

* The session’s agent, after any [overrides](https://platform.claude.com/docs/en/managed-agents/sessions#override-agent-configuration-for-a-session)
* An agent in the `predefined_agents` (java, php: `predefinedAgents`; csharp, go: `PredefinedAgents`) list of `subagents` (csharp, go: `Subagents`)
* An agent in the `predefined_agents` (java, php: `predefinedAgents`; csharp, go: `PredefinedAgents`) list of `workflows` (csharp, go: `Workflows`)

Sessions that already exist aren’t affected.
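To catch a naming violation before you send a request, you could check names on the client. The following is a minimal sketch: the `custom_tool_name_error` helper is hypothetical, and it covers only the naming rule described here.

```python
from typing import Optional

RESERVED_PREFIXES = ("mcp__", "ant__")
BUILTIN_NAMES = {"bash", "read", "write", "edit", "glob", "grep", "web_fetch", "web_search"}


def custom_tool_name_error(name: str) -> Optional[str]:
    """Hypothetical helper: return why a name is rejected, or None if it passes."""
    if name.startswith(RESERVED_PREFIXES):
        return f"{name!r} starts with a reserved prefix"
    if name in BUILTIN_NAMES:
        return f"{name!r} matches a built-in tool"
    return None


print(custom_tool_name_error("get_weather"))  # None
print(custom_tool_name_error("ant__lookup"))  # 'ant__lookup' starts with a reserved prefix
```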

The agent calls its custom tools during a session. To receive the calls and return results, see [Answer tool calls that pause the session](https://platform.claude.com/docs/en/managed-agents/events-and-streaming#handling-custom-tool-calls).
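On your side, handling a call usually means routing it to a local function by tool name. The following is a minimal sketch of that step. `run_custom_tool` is a hypothetical helper.

```python
def get_weather(location: str) -> str:
    # Placeholder: call your weather service here.
    return f"Weather lookup for {location}"


# Map each custom tool name to the function that implements it.
HANDLERS = {"get_weather": get_weather}


def run_custom_tool(name: str, tool_input: dict) -> tuple:
    """Hypothetical helper: return the result text and whether it is an error."""
    handler = HANDLERS.get(name)
    if handler is None:
        return f"Unknown tool: {name}", True
    try:
        content = handler(**tool_input)
    except Exception as exc:  # Report the failure instead of crashing the application.
        return str(exc), True
    return content, False


content, is_error = run_custom_tool("get_weather", {"location": "Paris"})
print(content)  # Weather lookup for Paris
```

Returning failures as results means every call gets an answer, including calls with unknown names or bad input.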

To have the server check each call to a custom tool, set its `permission_policy` (java, php: `permissionPolicy`; csharp, go: `PermissionPolicy`) to `{"type": "auto"}` and [run only the calls that are allowed](https://platform.claude.com/docs/en/managed-agents/permission-policies#act-on-the-outcome-of-each-call).
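For example, this minimal sketch adds the policy to the `get_weather` definition. It assumes `permission_policy` sits at the top level of the custom tool object, next to `name` and `input_schema`.

```python
import json

weather_tool = {
    "type": "custom",
    "name": "get_weather",
    "description": "Get current weather for a location",
    "input_schema": {
        "type": "object",
        "properties": {"location": {"type": "string", "description": "City name"}},
        "required": ["location"],
    },
    # Assumption: top-level placement. Asks the server to check each call.
    "permission_policy": {"type": "auto"},
}

print(json.dumps(weather_tool["permission_policy"]))  # {"type": "auto"}
```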

For sessions that run in a self-hosted sandbox, the environment worker can [serve custom tools from the sandbox](https://platform.claude.com/docs/en/managed-agents/self-hosted-sandboxes-custom-tools). These can include tools that wrap an MCP server inside your network.

### Best practices for custom tool definitions

* **Provide extremely detailed descriptions.** This is by far the most important factor in tool performance. The more context you can give Claude about your tools, the better it is at determining when and how to use them. Aim for three to four sentences for each tool description, more if the tool is complex. Your descriptions should cover:

  * What the tool does
  * When to use it, and when not to
  * What each parameter means and how it affects the tool’s behavior
  * Any important caveats or limitations

* **Consolidate related operations into fewer tools.** Instead of defining a separate tool for each action, such as `create_pr`, `review_pr`, and `merge_pr`, group them into a single tool with an `action` parameter. Fewer, more capable tools reduce selection ambiguity and make your tool surface easier for Claude to navigate.

* **Use meaningful namespacing in tool names.** When your tools span multiple services or resources, prefix names with the resource (for example, `db_query` or `storage_read`). This keeps tool selection unambiguous as your library grows.

* **Design tool responses to return only high-signal information.** Return semantic, stable identifiers (for example, slugs or UUIDs) rather than opaque internal references. Include only the fields Claude needs to determine its next step. Bloated responses waste context and make it harder for Claude to extract what matters.
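The practices above can be combined in one definition. In this minimal sketch, the `pr_manage` tool, its parameters, the `summarize_pr` helper, and the record fields are all hypothetical.

```python
# Hypothetical tool: resource-prefixed name, one `action` parameter, detailed description.
pr_tool = {
    "type": "custom",
    "name": "pr_manage",
    "description": (
        "Create, review, or merge a pull request in a repository. "
        "Use it when the task changes the state of a pull request; do not use it to read files. "
        "`action` selects the operation, and `pr_slug` identifies the pull request for review or merge. "
        "Merging can't be undone with this tool."
    ),
    "input_schema": {
        "type": "object",
        "properties": {
            "action": {"type": "string", "enum": ["create", "review", "merge"]},
            "repo": {"type": "string", "description": "Repository slug"},
            "pr_slug": {"type": "string", "description": "Required for review and merge"},
        },
        "required": ["action", "repo"],
    },
}


def summarize_pr(record: dict) -> dict:
    """Hypothetical helper: keep only the fields Claude needs for its next step."""
    return {key: record[key] for key in ("slug", "status", "mergeable")}


# Hypothetical backend record that includes internal fields.
record = {"slug": "fix-login", "status": "open", "mergeable": True, "row_id": 88123, "shard": 4}
print(summarize_pr(record))  # {'slug': 'fix-login', 'status': 'open', 'mergeable': True}
```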

## Next steps

<CardGroup cols={2}>
  <Card title="Restrict web search and web fetch domains" icon="shield" href="https://platform.claude.com/docs/en/managed-agents/tools-web-restrictions">
    Control which sites the web tools can reach, cap fetched content, and localize search results.
  </Card>

  <Card title="MCP connector" icon="link" href="https://platform.claude.com/docs/en/managed-agents/mcp-connector">
    Connect MCP servers to your agents for access to external tools and data sources.
  </Card>

  <Card title="Permission policies" icon="lock" href="https://platform.claude.com/docs/en/managed-agents/permission-policies">
    Control when agent and MCP tools run.
  </Card>

  <Card title="Session event stream" icon="lightning" href="https://platform.claude.com/docs/en/managed-agents/events-and-streaming">
    Send events, stream responses, and interrupt or redirect your session while it runs.
  </Card>
</CardGroup>

## Availability

The agent toolset is in beta on every model.

### API support

#### Claude API, [Claude Platform on AWS](https://platform.claude.com/docs/en/build-with-claude/claude-platform-on-aws)

| API | Status | Models |
| ----- | ----- | ----- |
| [Managed Agents](https://platform.claude.com/docs/en/managed-agents/overview) | Beta | [All models](https://platform.claude.com/docs/en/models/overview) |

#### [Amazon Bedrock](https://platform.claude.com/docs/en/build-with-claude/claude-in-amazon-bedrock)

| API | Status | Models |
| ----- | ----- | ----- |
| [Managed Agents](https://platform.claude.com/docs/en/managed-agents/overview) | Beta<sup>1</sup> | All models |

1. On Amazon Bedrock, the web fetch and web search tools are not available. For web search, an agent can use AWS’s Web Search Tool through Amazon Bedrock AgentCore Gateway: see [Claude Managed Agents for Amazon Bedrock](https://platform.claude.com/docs/en/managed-agents/amazon-bedrock).

### Required beta headers

[Beta headers overview](https://platform.claude.com/docs/en/api/beta-headers)

Beta headers allow you to access experimental features and new model capabilities before they become part of the standard API.

* `managed-agents-2026-04-01`

### Data handling

[Data handling overview](https://platform.claude.com/docs/en/manage-claude/api-and-data-retention#feature-eligibility)

| Item | Zero data retention | HIPAA |
| ----- | ----- | ----- |
| Status | Not eligible | Not eligible |
| Details | Not eligible for ZDR, except for self-hosted Managed Agents under Legacy ZDR. Sessions are stateful resources; transcripts persist until you delete them. [Learn more](https://platform.claude.com/docs/en/managed-agents/self-hosted-data-and-access#how-long-data-is-kept) | Not eligible for HIPAA. Applies to all Managed Agents sub-features. |

Applicable endpoints:

* `/v1/agents`
* `/v1/sessions`
* `/v1/environments`
