---
title: Choosing an agent environment
url: https://platform.claude.com/docs/en/managed-agents/choosing-an-environment
description: Decide whether Claude Managed Agents tools and code run in an Anthropic-managed cloud environment or a self-hosted sandbox, and see what changes if you switch.
featureMetadata:
  topic:
    title: Managed Agents
    url: https://platform.claude.com/docs/en/managed-agents/overview
  status: beta
  betaHeader: managed-agents-2026-04-01
  zdr:
    eligibility: not-eligible
    note: Not eligible for ZDR, except for self-hosted Managed Agents under Legacy ZDR. Sessions are stateful resources; transcripts persist until you delete them.
  supportedModels:
    - claude-fable-5-2
    - claude-mythos-5-2
    - claude-fable-5-1
    - claude-mythos-5-1
    - claude-fable-5
    - claude-mythos-5
    - claude-mythos-preview
    - claude-opus-5-6
    - claude-opus-5-5
    - claude-opus-5
    - claude-sonnet-5-6
    - claude-sonnet-5-5
    - claude-sonnet-5
    - claude-haiku-5-5
    - claude-haiku-4-5-20251001
    - claude-opus-4-8
    - claude-opus-4-7
    - claude-opus-4-6
    - claude-sonnet-4-6
    - claude-opus-4-5-20251101
  supportedPlatforms:
    Claude API: beta
    Amazon Bedrock: beta
    Claude Platform on AWS: beta
    Claude Models on Google Cloud (Anthropic managed): beta
---

An environment determines where your agent’s tools and code run. They run in a sandbox: an isolated workspace, such as a container, where the agent runs commands and works on files. You have two options:

* **Cloud environment:** Anthropic runs the sandbox for you. Each session gets its own fresh Linux container on Anthropic-managed infrastructure, with common languages, databases, and utilities already installed. You choose its network rules and any extra packages to install.
* **Self-hosted sandbox:** You run the sandbox on your own infrastructure. Claude still runs on Anthropic’s side and determines which tool to call next. A program that you run, called a worker, carries out the agent’s bash and file tool calls on your machines and sends each result back. It can also serve custom tools.

The agent definition is the same with either option. You set the model, prompt, and tools on the agent, not on the environment, as described in [Define your agent](https://platform.claude.com/docs/en/managed-agents/agent-setup).

## Start with a cloud environment

If you’re new to Claude Managed Agents or not sure which option to choose, start with a [cloud environment](https://platform.claude.com/docs/en/managed-agents/environments). Anthropic runs an isolated container for each session, with common languages and tools already installed, so you have nothing to host. The quickstart, [Get started with Claude Managed Agents](https://platform.claude.com/docs/en/managed-agents/quickstart), uses a cloud environment. Choose a self-hosted sandbox only if tools must run on infrastructure you control.

## Compare the options

The following table shows where tools run, what data reaches Anthropic, and who manages each part of the sandbox with each option.

|  | [Cloud environment](https://platform.claude.com/docs/en/managed-agents/environments) (default) | [Self-hosted sandbox](https://platform.claude.com/docs/en/managed-agents/self-hosted-sandboxes) |
| ----- | ----- | ----- |
| Where tools and code run | An Anthropic-managed sandbox | Your worker, on your infrastructure |
| What reaches Anthropic | The [conversation history](https://platform.claude.com/docs/en/managed-agents/events-and-streaming#list-past-events), [tool results](https://platform.claude.com/docs/en/managed-agents/tools#available-tools), the sandbox’s files and state, skills, and memory stores | The conversation history, tool results, skills, and memory stores. The sandbox’s files and processes stay on your worker. |
| What you operate | Nothing | The worker hosts, their hardening, their network limits, and the environment key your worker authenticates with |
| Network reach | Network rules you set on the environment | Your own network policy |
| File and GitHub repository mounting | Managed by Anthropic | Managed by you |
| Memory stores | Mounted by Anthropic at `/mnt/memory/` | Downloaded to `/mnt/memory/` and synced by the worker |
| Sandbox lifecycle | Managed by Anthropic | Managed by you |
| Choose it when | You don’t need tools to run on your own infrastructure. | Tools must run on infrastructure you control. |

## When to choose a self-hosted sandbox

A self-hosted sandbox fits when the agent needs to do one of the following:

* **Work on data that can’t leave your network:** The agent’s files and processes stay on your worker. What a tool returns to the model still reaches the Managed Agents service.
* **Reach internal services that aren’t publicly routable:** The agent’s bash and file tools, and any custom tools your worker serves, run inside your network. MCP servers are different: Anthropic, not your worker, connects to them. To reach a private MCP server, such as one in front of your internal ticket system or company wiki, you can use an [MCP tunnel](https://platform.claude.com/docs/en/agents-and-tools/mcp-tunnels/overview) with either option. MCP tunnels are in research preview, and you must request access. See [Self-hosted sandboxes and MCP tunnels](https://platform.claude.com/docs/en/managed-agents/self-hosted-sandboxes#self-hosted-sandboxes-and-mcp-tunnels).
* **Run under your organization’s own compliance and audit controls:** Tools run on hosts that you configure, log, and audit.
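
These criteria can be written as a small decision function. It is a sketch of this page’s guidance, not part of any SDK. The `Requirements` class, its fields, and `choose_environment` are hypothetical names.

```python
from dataclasses import dataclass


@dataclass(frozen=True)
class Requirements:
    """Hypothetical summary of what a workload needs."""

    files_must_stay_in_network: bool = False
    sandbox_tools_need_private_services: bool = False
    needs_own_audit_controls: bool = False
    uses_private_mcp_server: bool = False


def choose_environment(req: Requirements) -> tuple[str, bool]:
    """Return (environment type, whether to consider an MCP tunnel)."""
    needs_self_hosted = (
        req.files_must_stay_in_network
        or req.sandbox_tools_need_private_services
        or req.needs_own_audit_controls
    )
    # "cloud" is the default option.
    environment = "self_hosted" if needs_self_hosted else "cloud"
    # A private MCP server affects the tunnel decision, not the environment.
    return environment, req.uses_private_mcp_server
```

A private MCP server alone doesn’t move the result to `self_hosted`, because Anthropic makes the MCP connection with either option.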

## What a self-hosted sandbox doesn’t change

With either option, the conversation history and tool results go to the Managed Agents service, which Anthropic operates. That is how the model receives the result of each tool call. The web search and web fetch tools also run on Anthropic’s side, not in the sandbox. See [Restrict web search and web fetch domains](https://platform.claude.com/docs/en/managed-agents/tools-web-restrictions). Neither option changes the compliance coverage of Managed Agents or how long it keeps conversation history. See [API and data retention](https://platform.claude.com/docs/en/manage-claude/api-and-data-retention#feature-eligibility).
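
One way to see what moves and what doesn’t is to model it as two lookups: which side handles a tool, and which data reaches Anthropic. This minimal sketch restates the rules on this page. The function names and string labels, other than `self_hosted`, `bash`, `web_search`, and `web_fetch`, are illustrative and not API values.

```python
# "bash", "web_search", and "web_fetch" are tool names; the other labels are illustrative.
SANDBOX_TOOLS = {"bash", "file"}
ANTHROPIC_SIDE_TOOLS = {"web_search", "web_fetch", "mcp_connection"}
ALWAYS_SENT = {"conversation_history", "tool_results", "skills", "memory_stores"}


def handled_by(tool: str, environment: str) -> str:
    """Return which side carries out the tool call or makes the connection."""
    if tool in ANTHROPIC_SIDE_TOOLS:
        return "anthropic"  # Same answer for both environment types.
    if tool in SANDBOX_TOOLS:
        return "worker" if environment == "self_hosted" else "anthropic"
    raise ValueError(f"unknown tool: {tool}")


def reaches_anthropic(environment: str) -> set[str]:
    """Return the kinds of data that reach Anthropic."""
    if environment == "self_hosted":
        return set(ALWAYS_SENT)
    # A cloud sandbox's files and state are on Anthropic-managed infrastructure.
    return ALWAYS_SENT | {"sandbox_files_and_state"}
```

In this model, the only data that differs between the two options is the sandbox’s files and state.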

<Note>
  With [self-hosted Claude Managed Agents](https://platform.claude.com/docs/en/managed-agents/self-hosted), you run the whole Managed Agents service, not only the sandboxes. You store agents, sessions, and session history on your own infrastructure. By default, each model request still sends the conversation history and tool results to Anthropic. To request access, contact your Anthropic account team.
</Note>

## What you take on and give up with a self-hosted sandbox

With a self-hosted sandbox, you operate the worker hosts. You harden the sandbox image, control network egress, store and rotate the environment key, and isolate sessions from each other. For details, see [Security model](https://platform.claude.com/docs/en/managed-agents/self-hosted-sandboxes-security).
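
As a minimal sketch of two of these duties, the following code gives each session its own temporary directory and passes agent commands only an allowlist of environment variables, so they don’t inherit the environment key. It assumes a POSIX host where the worker holds the key in an environment variable. The `session_workspace` helper and the allowlist are hypothetical.

```python
import subprocess
import tempfile
from collections.abc import Callable, Iterator, Mapping
from contextlib import contextmanager

# Assumption: commands need only these variables. Anything else, including
# a variable that holds the environment key, is not passed to the child.
ALLOWED_VARS = ("PATH", "LANG")


@contextmanager
def session_workspace(
    host_env: Mapping[str, str],
) -> Iterator[Callable[[list[str]], str]]:
    """Hypothetical helper: yield a command runner bound to a fresh directory."""
    with tempfile.TemporaryDirectory(prefix="session-") as workdir:
        env = {k: host_env[k] for k in ALLOWED_VARS if k in host_env}
        env["HOME"] = workdir

        def run(argv: list[str]) -> str:
            proc = subprocess.run(
                argv,
                cwd=workdir,
                env=env,
                capture_output=True,
                text=True,
                timeout=60,
                check=True,
            )
            return proc.stdout

        yield run
    # The directory and its contents are deleted when the block exits.
```

Separate directories keep sessions from colliding by accident, but they aren’t a security boundary: processes that run as the same OS user can still read each other’s files. A container or virtual machine per session gives stronger isolation.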

You also give up these cloud environment features:

* [`file` and `github_repository` session resources](https://platform.claude.com/docs/en/managed-agents/self-hosted-sandboxes#session-resources). You [stage input files](https://platform.claude.com/docs/en/managed-agents/self-hosted-sandboxes-per-session#stage-files-for-a-session) and mount GitHub repositories yourself.
* [Repository skill discovery](https://platform.claude.com/docs/en/managed-agents/skills#load-skills-from-a-github-repository).
* [Environment variable credentials](https://platform.claude.com/docs/en/managed-agents/vaults#add-a-credential) in vaults.
* The [preinstalled runtimes and packages](https://platform.claude.com/docs/en/managed-agents/cloud-sandboxes-reference) of a cloud sandbox. A self-hosted sandbox has whatever your worker provides.
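
Before you commit to a self-hosted sandbox, you might check a workload against this list. The sketch below does that for a plain dictionary that describes the workload. Only the `file` and `github_repository` resource types come from this page. The `find_gaps` function and every dictionary key are assumptions, not an API schema.

```python
CLOUD_ONLY_RESOURCES = {"file", "github_repository"}


def find_gaps(workload: dict, worker_packages: set[str]) -> list[str]:
    """List cloud environment features the workload relies on.

    Assumption: the workload keys below are hypothetical.
    """
    gaps = []
    for resource in workload.get("resources", []):
        if resource["type"] in CLOUD_ONLY_RESOURCES:
            gaps.append(f"provide yourself: {resource['type']}")
    if workload.get("uses_repository_skill_discovery"):
        gaps.append("unavailable: repository skill discovery")
    if workload.get("uses_environment_variable_credentials"):
        gaps.append("unavailable: environment variable credentials")
    # A self-hosted sandbox has only what the worker provides.
    missing = set(workload.get("required_packages", [])) - worker_packages
    gaps.extend(f"install on worker: {name}" for name in sorted(missing))
    return gaps
```

An empty list means the workload, as described, relies on none of the features listed here.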

## Differences on Amazon Bedrock

If you use Claude Managed Agents through Amazon Bedrock, AWS operates the service. The agent’s built-in tools run in your own AWS account or on your own machine. To set that up, follow AWS’s documentation. See [Claude Managed Agents for Amazon Bedrock](https://platform.claude.com/docs/en/managed-agents/amazon-bedrock).

## Differences on cloud platforms

Anthropic operates the service when you use Claude Managed Agents through the following cloud platforms. Each platform’s guide describes what differs there:

* [Claude Platform on AWS](https://platform.claude.com/docs/en/build-with-claude/claude-platform-on-aws#feature-support)
* [Claude Models on Google Cloud (Anthropic managed)](https://platform.claude.com/docs/en/build-with-claude/claude-models-on-google-cloud/anthropic-managed#feature-support)

On both platforms, these differences affect your choice:

* In a self-hosted sandbox, the worker uses the platform’s credentials instead of an environment key. See [Worker authentication on cloud platforms](https://platform.claude.com/docs/en/managed-agents/self-hosted-sandboxes#worker-authentication-on-cloud-platforms).
* Only sessions in a cloud environment can use memory stores.
* MCP tunnels are available only on the Claude API, whichever option you choose.

On Claude Models on Google Cloud (Anthropic managed), a self-hosted sandbox also requires you to write your own worker instead of running a [prebuilt worker](https://platform.claude.com/docs/en/managed-agents/self-hosted-sandboxes-workers).
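
Because these differences depend on both the platform and the environment type, it can help to combine them in one lookup. This sketch encodes only the rules in this section and leaves out Amazon Bedrock. The `features` function, the platform labels, and the result keys are hypothetical.

```python
# Assumption: these platform labels are illustrative, not API values.
PLATFORMS = {"claude_api", "claude_platform_on_aws", "google_cloud"}


def features(platform: str, environment: str) -> dict:
    """Summarize what a platform and environment pair supports."""
    if platform not in PLATFORMS:
        raise ValueError(f"unknown platform: {platform}")
    on_claude_api = platform == "claude_api"
    self_hosted = environment == "self_hosted"

    result = {
        # On the two cloud platforms, only cloud sessions get memory stores.
        "memory_stores": on_claude_api or not self_hosted,
        # The environment type has no effect on MCP tunnel availability.
        "mcp_tunnels": on_claude_api,
    }
    if self_hosted:
        # Worker settings apply only when you run a worker.
        result["worker_auth"] = (
            "environment_key" if on_claude_api else "platform_credentials"
        )
        result["must_write_worker"] = platform == "google_cloud"
    return result
```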

## Switch from a cloud environment to a self-hosted sandbox

To switch to a self-hosted sandbox, keep your existing agent, create a `self_hosted` environment, and reference the new environment’s ID in new sessions and deployments.

* **What carries over:** The agent definition, the credentials your application uses (an API key, AWS credentials, or Google Cloud credentials), your skills, your MCP servers, and your [memory stores](https://platform.claude.com/docs/en/managed-agents/self-hosted-sandboxes-memory).
* **What is new:** A `self_hosted` environment, an environment key that you generate in the Claude Console, and a worker that you run. The [self-hosted sandboxes quickstart](https://platform.claude.com/docs/en/managed-agents/self-hosted-sandboxes#quickstart) covers all three.
* **What stops working:** The features listed in [What you take on and give up with a self-hosted sandbox](https://platform.claude.com/docs/en/managed-agents/choosing-an-environment#what-you-take-on-and-give-up-with-a-self-hosted-sandbox).

On Claude Models on Google Cloud (Anthropic managed) and Claude Platform on AWS, memory stores don’t carry over, and the worker authenticates with the platform’s credentials instead of an environment key. For other differences, see [Differences on cloud platforms](https://platform.claude.com/docs/en/managed-agents/choosing-an-environment#differences-on-cloud-platforms).
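
In application code, the switch can be as small as changing the environment ID and removing resources that don’t carry over. This minimal sketch works on a plain dictionary of session parameters and makes no API calls. The `retarget_session` function is a hypothetical helper. The `agent`, `environment_id`, and `resources` keys and the `memory_store` resource type are the ones used when creating a session.

```python
def retarget_session(
    params: dict, self_hosted_env_id: str, memory_stores_carry_over: bool
) -> tuple[dict, list[dict]]:
    """Return (new session parameters, resources that were removed)."""
    unsupported = {"file", "github_repository"}
    if not memory_stores_carry_over:
        unsupported.add("memory_store")

    resources = params.get("resources", [])
    kept = [r for r in resources if r["type"] not in unsupported]
    removed = [r for r in resources if r["type"] in unsupported]

    # Copy every other key, including the agent, without changing it.
    new_params = {**params, "environment_id": self_hosted_env_id, "resources": kept}
    return new_params, removed
```

Returning the removed resources instead of dropping them silently gives you the list of files and repositories to provide on the worker yourself.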