---
title: Cloud sandbox reference
url: https://platform.claude.com/docs/en/managed-agents/cloud-sandboxes-reference
description: Pre-installed packages, databases, and utilities available in cloud sandboxes.
featureMetadata:
  topic:
    title: Managed Agents
    url: https://platform.claude.com/docs/en/managed-agents/overview
  status: beta
  betaHeader: managed-agents-2026-04-01
  zdr:
    eligibility: not-eligible
    note: Not eligible for ZDR, except for self-hosted Managed Agents under Legacy ZDR. Sessions are stateful resources; transcripts persist until you delete them.
  supportedModels:
    - claude-fable-5-2
    - claude-mythos-5-2
    - claude-fable-5-1
    - claude-mythos-5-1
    - claude-fable-5
    - claude-mythos-5
    - claude-mythos-preview
    - claude-opus-5-6
    - claude-opus-5-5
    - claude-opus-5
    - claude-sonnet-5-6
    - claude-sonnet-5-5
    - claude-sonnet-5
    - claude-haiku-5-5
    - claude-haiku-4-5-20251001
    - claude-opus-4-8
    - claude-opus-4-7
    - claude-opus-4-6
    - claude-sonnet-4-6
    - claude-opus-4-5-20251101
  supportedPlatforms:
    Claude API: beta
    Claude Platform on AWS: beta
    Claude Models on Google Cloud (Anthropic managed): beta
---

Cloud sandboxes run as isolated Linux containers on Anthropic-managed infrastructure. The programming languages, databases, and utilities listed on this page are pre-installed, so the agent can use them without an installation step.

These specifications apply to `cloud` environments. Self-hosted sandboxes run on your infrastructure and include only the software your worker provides.

## Programming languages

| Language | Version | Package managers and build tools |
| ----- | ----- | ----- |
| Python | 3.10, 3.11 (default), 3.12, and 3.13 | pip, uv, Poetry |
| Node.js | 22 (default) and 24 | npm, Yarn, pnpm, Bun |
| Go | 1.27 | Go modules |
| Rust | Stable toolchain (rustup) | Cargo |
| Java | OpenJDK 21 | Maven, Gradle |
| Ruby | 3.1, 3.2, and 3.3 (default) | Bundler, RubyGems |
| PHP | 8.3 | Composer |
| C/C++ | GCC 13 and Clang | make, CMake, Ninja |

The `python3`, `node`, and `ruby` commands run the versions marked as default. The other listed versions are also installed:

* **Python:** Run another version with its versioned command, such as `python3.12`.
* **Node.js:** Switch the current shell to Node.js 24 with `source use-node-24`.
* **Ruby:** Switch the current shell by sourcing that version’s `use-ruby-*` script, which is on `PATH`.
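
Because `source` changes only the current shell, a script that needs a non-default version has to switch and run its command in the same shell process. The following is a minimal sketch of one way to do that. It assumes `bash` is available and relies on Bash's default behavior of looking up sourced files on `PATH`. The helper names `find_switch_scripts` and `run_with` are hypothetical.

```python
import os
import shlex
import subprocess
from pathlib import Path


def find_switch_scripts(prefix):
    """Hypothetical helper: list files on PATH whose names start with prefix."""
    names = set()
    for directory in os.environ.get("PATH", "").split(os.pathsep):
        if directory and Path(directory).is_dir():
            names.update(p.name for p in Path(directory).glob(prefix + "*"))
    return sorted(names)


def run_with(script, command):
    """Hypothetical helper: source script, then run command in the same shell."""
    # Assumption: bash is installed and resolves the script name through PATH.
    # Output from the script itself is discarded so only the command's stdout remains.
    line = f"source {shlex.quote(script)} >/dev/null && {shlex.join(command)}"
    result = subprocess.run(
        ["bash", "-c", line], capture_output=True, text=True, check=True
    )
    return result.stdout.strip()
```

For example, `find_switch_scripts("use-ruby-")` lists the Ruby scripts without hard-coding their names, and `run_with("use-node-24", ["node", "--version"])` runs Node.js 24 in a child shell while leaving the calling process on the default version.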

Common Python libraries are installed only for the default `python3` interpreter. They include:

* **Data:** NumPy, pandas, and Matplotlib
* **Documents:** openpyxl, python-docx, python-pptx, and pypdf
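
Some of these packages use an import name that differs from the package name, and none are guaranteed under a non-default interpreter. This minimal sketch reports which ones the running interpreter cannot find. The `missing_libraries` helper is hypothetical.

```python
import importlib.util
import sys

# Package name -> top-level import name.
IMPORT_NAMES = {
    "NumPy": "numpy",
    "pandas": "pandas",
    "Matplotlib": "matplotlib",
    "openpyxl": "openpyxl",
    "python-docx": "docx",
    "python-pptx": "pptx",
    "pypdf": "pypdf",
}


def missing_libraries(import_names):
    """Hypothetical helper: return packages this interpreter cannot locate."""
    # find_spec locates a top-level module without importing it.
    return sorted(
        package
        for package, module in import_names.items()
        if importlib.util.find_spec(module) is None
    )


print(sys.version.split()[0], "missing:", missing_libraries(IMPORT_NAMES))
```

Running the same file with `python3` and then with `python3.12` shows the difference between the default and non-default interpreters.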

## Databases

| Database | Description |
| ----- | ----- |
| PostgreSQL 16 | Server and `psql` client are installed. The server is not running by default. |
| Redis 7 | Server and `redis-cli` are installed. The server is not running by default. |
| SQLite | Available through language bindings, such as Python’s `sqlite3` module. |
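
SQLite needs no server, while PostgreSQL and Redis must be started before a client can connect. The sketch below queries an in-memory SQLite database and probes the two servers. It assumes the servers would listen on their upstream default TCP ports (5432 and 6379) on localhost. The `is_listening` helper and the `tasks` table are hypothetical.

```python
import socket
import sqlite3
from contextlib import closing


def is_listening(port, host="127.0.0.1"):
    """Hypothetical helper: report whether something accepts TCP connections on port."""
    try:
        with socket.create_connection((host, port), timeout=1):
            return True
    except OSError:
        return False


# SQLite runs in-process, so it works without starting anything.
with closing(sqlite3.connect(":memory:")) as db:
    db.execute("CREATE TABLE tasks (name TEXT, done INTEGER)")  # hypothetical table
    db.executemany(
        "INSERT INTO tasks VALUES (?, ?)",
        [("build", 1), ("test", 1), ("deploy", 0)],
    )
    (completed,) = db.execute("SELECT COUNT(*) FROM tasks WHERE done = 1").fetchone()

print("completed:", completed)  # completed: 2

# Assumption: upstream default ports.
for name, port in [("PostgreSQL", 5432), ("Redis", 6379)]:
    print(name, "running" if is_listening(port) else "not running")
```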

## Utilities

### System tools

* `git` - Version control
* `curl`, `wget` - HTTP clients
* `jq`, `yq` - JSON and YAML processing
* `tar`, `zip`, `unzip` - Archive tools
* `tmux` - Terminal multiplexer

### Development tools

* `make`, `cmake` - Build systems
* `docker` - Container management (limited availability)
* `ripgrep` (`rg`) - Fast recursive search of file contents
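
Because Docker availability is limited, it can help to check for it before depending on it. This minimal sketch assumes that a successful `docker info` call is a reasonable sign that the daemon is reachable. The `docker_usable` helper is hypothetical.

```python
import shutil
import subprocess


def docker_usable(timeout=10):
    """Hypothetical helper: check for both the Docker client and a reachable daemon."""
    if shutil.which("docker") is None:
        return False  # The client is not on PATH.
    try:
        # Assumption: exit code 0 from `docker info` means the daemon responded.
        result = subprocess.run(
            ["docker", "info"], capture_output=True, timeout=timeout
        )
    except subprocess.TimeoutExpired:
        return False
    return result.returncode == 0
```

Checking only for the binary is not enough, because the client can be installed while the daemon is unavailable.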

### Text processing

* `sed`, `awk`, `grep` - Stream editing, text processing, and pattern search
* `vim`, `nano` - Text editors
* `diff`, `patch` - File comparison and patching

### Document and media processing

* `ffmpeg` - Audio and video processing
* ImageMagick (`convert`, `identify`) - Image manipulation
* `pandoc` - Document conversion
* LibreOffice (headless) - Office document conversion
* Poppler utilities (`pdftotext`, `pdftoppm`) and `qpdf` - PDF processing
* `tesseract` - Optical character recognition (English language data)
* TeX Live (`pdflatex`, `xelatex`, `latexmk`) - Typesetting
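
These tools can be chained. As one possible example, the sketch below extracts a PDF's text layer with `pdftotext` and falls back to `pdftoppm` plus `tesseract` for scanned documents. It assumes the tools are on `PATH` and treats an empty text layer as the sign of a scan. The 300 DPI setting and the helper names `run` and `pdf_to_text` are illustrative assumptions.

```python
import subprocess
import tempfile
from pathlib import Path


def run(*args):
    """Hypothetical helper: run a command and return its stdout."""
    return subprocess.run(args, capture_output=True, text=True, check=True).stdout


def pdf_to_text(pdf):
    """Hypothetical helper: use the text layer if present, otherwise run OCR."""
    text = run("pdftotext", str(pdf), "-")  # "-" writes to stdout
    if text.strip():
        return text

    # Assumption: no text layer means a scanned PDF, so render pages and OCR them.
    with tempfile.TemporaryDirectory() as tmp:
        # Writes one PNG per page, named with the "page-" prefix and a page number.
        run("pdftoppm", "-r", "300", "-png", str(pdf), str(Path(tmp) / "page"))
        pages = sorted(Path(tmp).glob("page-*.png"))
        return "\n".join(
            run("tesseract", str(page), "stdout", "-l", "eng") for page in pages
        )
```

The `-l eng` option matches the English language data installed in the sandbox. A PDF that mixes text pages and scanned pages would need a per-page check instead.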

### Browser automation

* Playwright (Python and Node.js) - Browser automation library
* Chromium (`/opt/pw-browsers/chromium`) - Browser used by Playwright, not on `PATH`

The sandbox sets `PLAYWRIGHT_BROWSERS_PATH` to `/opt/pw-browsers`, so the pre-installed Playwright packages find Chromium there without configuration. The Python package is installed for the default `python3` interpreter. Use the pre-installed packages rather than installing another Playwright version, because a different version would look for a browser build that is not present. Firefox and WebKit are not installed.
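
A minimal sketch of launching the pre-installed Chromium, assuming it runs under `python3` with the sandbox's environment variables unchanged. It renders inline HTML, so it does not depend on the network mode. The `page_title` helper is hypothetical.

```python
def page_title(html):
    """Hypothetical helper: render HTML in headless Chromium and return its title."""
    # Imported here so the file still loads under interpreters without Playwright.
    from playwright.sync_api import sync_playwright

    with sync_playwright() as p:
        # Assumption: PLAYWRIGHT_BROWSERS_PATH is set, so no executable path is passed.
        browser = p.chromium.launch()
        try:
            page = browser.new_page()
            page.set_content(html)
            return page.title()
        finally:
            browser.close()
```

For example, `page_title("<title>Demo</title>")` serves as a quick check that the browser starts. Use `p.chromium` only, since the Firefox and WebKit builds are absent.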

## Sandbox specifications

| Property | Value |
| ----- | ----- |
| Operating system | Ubuntu 24.04 LTS |
| Architecture | x86\_64 (amd64) |
| Memory | Up to 8 GB |
| Disk space | Up to 10 GB |
| Network | `unrestricted` or `limited`, set on each environment |

For what each network mode allows and the defaults, see [Networking in Cloud environment setup](https://platform.claude.com/docs/en/managed-agents/environments#networking).
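
With disk space capped at 10 GB, a script can check free space before writing a large file. This minimal sketch reads the free space that the file system reports. The `fits_on_disk` helper and the 0.5 GB reserve are hypothetical.

```python
import platform
import shutil

GB = 10**9


def fits_on_disk(needed_bytes, path=".", reserve_bytes=GB // 2):
    """Hypothetical helper: check free space, keeping reserve_bytes unused."""
    return shutil.disk_usage(path).free - reserve_bytes >= needed_bytes


# The machine type indicates which architecture a downloaded binary must target.
print("architecture:", platform.machine())
print("room for 2 GB:", fits_on_disk(2 * GB))
```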
