---
title: Claude API restrictions in limited sandboxes
url: https://platform.claude.com/docs/en/managed-agents/limited-sandbox-api-calls
description: Learn whether the Claude API rejects calls from your limited cloud sandboxes, what the errors look like, and what to do about them.
featureMetadata:
  topic:
    title: Managed Agents
    url: https://platform.claude.com/docs/en/managed-agents/overview
  status: beta
  betaHeader: managed-agents-2026-04-01
---

Suppose your agent runs a script in a cloud sandbox with `limited` networking, and the script calls the Messages API with a key from your company’s second Claude organization. The call fails with a 403 error, even though the key is valid and `api.anthropic.com` is an allowed host.

The Claude API rejects some calls that come from cloud sandboxes with [`limited` networking](https://platform.claude.com/docs/en/managed-agents/environments#networking). To keep these calls working, move them out of the sandbox. Until December 14, 2026, the API still accepts many of them, including the one in the example, so move them before that date.

## When the Claude API restrictions affect you

The Claude API restrictions apply if your sandbox uses `limited` networking, `allowed_hosts` (Java and PHP: `allowedHosts`; C# and Go: `AllowedHosts`) lets code in the sandbox reach `api.anthropic.com`, and that code calls the Claude API. They matter, for example, when you:

* Use a key or token from another Claude organization in sandbox code
* Create or update agents, sessions, environments, or deployments from sandbox code
* Save vault credentials or change memory stores with API calls from sandbox code
* Redeem a fallback credit from sandbox code
* Run a self-hosted worker inside the sandbox
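
You can check whether sandbox code can reach `api.anthropic.com` from an environment’s networking settings. The following is a minimal sketch, assuming the settings are available as a dictionary with `type` and `allowed_hosts` keys and that a `*.` prefix matches subdomains. The dictionary shape, the wildcard rule, and the function names are assumptions, so confirm them against your own environment configuration.

```python
API_HOST = "api.anthropic.com"


def host_matches(pattern: str, host: str) -> bool:
    """Hypothetical helper: True if one allowed_hosts entry covers host."""
    pattern, host = pattern.lower(), host.lower()
    if pattern.startswith("*."):
        # Assumption: "*.example.com" matches subdomains of example.com.
        return host.endswith(pattern[1:])
    return pattern == host


def can_be_affected(networking: dict) -> bool:
    """Hypothetical helper: True if a limited sandbox can reach the Claude API."""
    # Assumption: settings look like {"type": ..., "allowed_hosts": [...]}.
    if networking.get("type") != "limited":
        return False
    entries = networking.get("allowed_hosts", [])
    return any(host_matches(entry, API_HOST) for entry in entries)


print(can_be_affected({"type": "limited", "allowed_hosts": ["api.anthropic.com"]}))  # True
print(can_be_affected({"type": "limited", "allowed_hosts": ["example.com"]}))  # False
```

A `True` result only means the sandbox can reach the API. The restrictions affect you only if code in that sandbox also calls it.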

## How the Claude API restrictions work

Whether a call fails depends on what it does and which Claude organization owns its API key:

* **The session’s organization:** The organization that runs the session, including all of its workspaces.
* **Another organization:** Any other Claude organization, including a second one that your company owns. Access tokens and API keys from your [trusted organizations](https://platform.claude.com/docs/en/managed-agents/limited-sandbox-api-calls/migration#trust-another-organization) don’t count as another organization’s credentials, except when a call triggers a Claude Code routine.

Some calls fail with a key from any organization. Other calls fail only when another organization owns the key:

| Example call from the sandbox | Key from the session’s organization | Key from another organization |
| ----- | ----- | ----- |
| Delete a memory store | Fails | Fails |
| Read a session | Not affected | Fails |
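
These rules can be written as a small decision function, which shows how the kind of call, the key’s owner, and the trusted-organization exception combine. This is a sketch of the logic on this page, not the API’s implementation. The call labels, organization names, and function names are hypothetical, it covers only the two example calls, and it ignores when each error starts to apply.

```python
from enum import Enum


class Rule(Enum):
    ANY_KEY = "fails with a key from any organization"
    OTHER_ORG_KEY = "fails only with a key from another organization"


# Hypothetical labels for the two example calls in the table.
RULES = {
    "delete_memory_store": Rule.ANY_KEY,
    "read_session": Rule.OTHER_ORG_KEY,
}


def call_fails(
    call: str,
    key_org: str,
    session_org: str,
    trusted_orgs: frozenset = frozenset(),
    triggers_routine: bool = False,
) -> bool:
    """Hypothetical helper: True if the restrictions reject this call."""
    if RULES[call] is Rule.ANY_KEY:
        return True
    if key_org == session_org:
        return False
    # A trusted organization's key doesn't count as another organization's,
    # unless the call triggers a Claude Code routine.
    if key_org in trusted_orgs and not triggers_routine:
        return False
    return True


# "org-a" runs the session; "org-b" is a second organization (hypothetical names).
print(call_fails("delete_memory_store", "org-a", "org-a"))  # True
print(call_fails("read_session", "org-a", "org-a"))  # False
print(call_fails("read_session", "org-b", "org-a"))  # True
print(call_fails("read_session", "org-b", "org-a", frozenset({"org-b"})))  # False
```

The `ANY_KEY` check comes first because the key’s owner doesn’t change the result for those calls.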

For the list of calls, their errors, and when the errors apply, see [Claude API calls that fail from limited sandboxes](https://platform.claude.com/docs/en/managed-agents/limited-sandbox-api-calls/rejected-calls).

## What you’ll see

A call that the restrictions reject returns a 400, 403, or 404 error. The Messages API call in the opening example returns a 403 error with this message:

```text wrap
Access restricted by network policy. Contact IT Administrator.
```

To match another message to its call and fix, use [Troubleshoot Claude API calls from limited sandboxes](https://platform.claude.com/docs/en/managed-agents/limited-sandbox-api-calls/troubleshooting).
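
A 400, 403, or 404 status can also have causes unrelated to these restrictions, so it helps to check the message as well as the status. The following is a minimal sketch, assuming the response body is JSON with the message at `error.message`. The function name and the returned labels are hypothetical.

```python
import json

NETWORK_POLICY_MESSAGE = "Access restricted by network policy. Contact IT Administrator."
RESTRICTION_STATUSES = {400, 403, 404}


def triage(status: int, body: str) -> str:
    """Hypothetical helper: label a failed response for follow-up."""
    if status not in RESTRICTION_STATUSES:
        return "unrelated"
    try:
        # Assumption: the body looks like {"error": {"message": "..."}}.
        message = str(json.loads(body)["error"]["message"])
    except (ValueError, KeyError, TypeError):
        # The body isn't JSON or doesn't have the assumed shape.
        message = ""
    if status == 403 and NETWORK_POLICY_MESSAGE in message:
        return "network-policy"
    # The status alone is ambiguous, so the message needs a manual lookup.
    return "look-up-message"


sample = json.dumps({"error": {"message": NETWORK_POLICY_MESSAGE}})
print(triage(403, sample))  # network-policy
print(triage(404, "not json"))  # look-up-message
print(triage(500, sample))  # unrelated
```

The sketch recognizes only the one message shown on this page and leaves every other 400, 403, or 404 response for you to look up.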

## What to do

<Warning>
  Do not replace another organization’s key with an API key or access token from the session’s organization. For the reason, see step 4 of [Find and move the calls](https://platform.claude.com/docs/en/managed-agents/limited-sandbox-api-calls/migration#find-and-move-the-calls).
</Warning>

Find the calls that the restrictions affect and move them out of the sandbox. [Move Claude API calls out of limited sandboxes](https://platform.claude.com/docs/en/managed-agents/limited-sandbox-api-calls/migration) has the steps and the replacement for each kind of call. If you can’t move a call, check whether you can [trust the organization that owns its credential](https://platform.claude.com/docs/en/managed-agents/limited-sandbox-api-calls/migration#trust-another-organization) instead.
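
A text search can give you a first list of places to review. The following is a minimal sketch, assuming your sandbox code names the API host, reads `ANTHROPIC_API_KEY`, or imports the Python or TypeScript SDK. The search patterns, function name, and file names are assumptions for illustration, and the search doesn’t replace the migration steps.

```python
import re
import tempfile
from pathlib import Path

# Assumed signs of a Claude API call; extend these for your codebase.
PATTERN = re.compile(
    r"api\.anthropic\.com"
    r"|ANTHROPIC_API_KEY"
    r"|\b(?:import|from)\s+anthropic\b"
    r"|@anthropic-ai/sdk"
)


def find_candidates(root: Path) -> list[tuple[str, int]]:
    """Hypothetical helper: return (file, line number) for each matching line."""
    hits = []
    for path in sorted(root.rglob("*")):
        if not path.is_file():
            continue
        # Ignore undecodable bytes so binary files don't stop the scan.
        text = path.read_text(encoding="utf-8", errors="ignore")
        for number, line in enumerate(text.splitlines(), start=1):
            if PATTERN.search(line):
                hits.append((path.relative_to(root).as_posix(), number))
    return hits


# Demo on a temporary directory with two hypothetical files.
with tempfile.TemporaryDirectory() as tmp:
    demo_root = Path(tmp)
    (demo_root / "summarize.py").write_text("import anthropic\nprint('hi')\n", encoding="utf-8")
    (demo_root / "notes.txt").write_text("nothing to see\n", encoding="utf-8")
    hits = find_candidates(demo_root)

print(hits)  # [('summarize.py', 1)]
```

The sketch reports locations instead of line contents so that it doesn’t print a hard-coded key. It can miss calls that build the host name at run time or that come from a dependency.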

## Considerations

* **A call that works might still need to move:** Some errors reach sandboxes in stages, as [When the errors apply](https://platform.claude.com/docs/en/managed-agents/limited-sandbox-api-calls/rejected-calls#when-the-errors-apply) describes.
* **Other credentials can fail too:** The restrictions can also reject calls that use Claude API access tokens or other Claude credentials. For each kind, see [Credentials other than API keys](https://platform.claude.com/docs/en/managed-agents/limited-sandbox-api-calls/rejected-calls#credentials-other-than-api-keys).
* **Mounted memory stores keep working:** The memory store restrictions apply only to Claude API calls. For what the agent can still do, see [Calls that these errors do not affect](https://platform.claude.com/docs/en/managed-agents/limited-sandbox-api-calls/rejected-calls#calls-that-these-errors-do-not-affect).

## More on Claude API restrictions

<CardGroup cols={3}>
  <Card title="Move Claude API calls out of limited sandboxes" icon="arrow-right" href="https://platform.claude.com/docs/en/managed-agents/limited-sandbox-api-calls/migration">
    Find the calls in your sandbox code and move them
  </Card>

  <Card title="Troubleshoot Claude API calls from limited sandboxes" icon="wrench" href="https://platform.claude.com/docs/en/managed-agents/limited-sandbox-api-calls/troubleshooting">
    Match an error to its cause and fix
  </Card>

  <Card title="Claude API calls that fail from limited sandboxes" icon="list" href="https://platform.claude.com/docs/en/managed-agents/limited-sandbox-api-calls/rejected-calls">
    Look up calls that fail, their errors, and when the errors apply
  </Card>
</CardGroup>