---
title: Custom tools in self-hosted sandboxes
url: https://platform.claude.com/docs/en/managed-agents/self-hosted-sandboxes-custom-tools
description: Serve custom tools from a self-hosted sandbox worker, and wrap an MCP server inside your network as custom tools without running a tunnel.
featureMetadata:
  topic:
    title: Managed Agents
    url: https://platform.claude.com/docs/en/managed-agents/overview
  status: beta
  betaHeader: managed-agents-2026-04-01
  zdr:
    eligibility: not-eligible
    note: Not eligible for ZDR, except for self-hosted Managed Agents under Legacy ZDR. Sessions are stateful resources; transcripts persist until you delete them.
  supportedModels:
    - claude-fable-5-2
    - claude-mythos-5-2
    - claude-fable-5-1
    - claude-mythos-5-1
    - claude-fable-5
    - claude-mythos-5
    - claude-mythos-preview
    - claude-opus-5-6
    - claude-opus-5-5
    - claude-opus-5
    - claude-sonnet-5-6
    - claude-sonnet-5-5
    - claude-sonnet-5
    - claude-haiku-5-5
    - claude-haiku-4-5-20251001
    - claude-opus-4-8
    - claude-opus-4-7
    - claude-opus-4-6
    - claude-sonnet-4-6
    - claude-opus-4-5-20251101
  supportedPlatforms:
    Claude API: beta
    Claude Platform on AWS: beta
---

[Custom tools](https://platform.claude.com/docs/en/managed-agents/tools#custom-tools) are tools your own code runs: the agent emits an `agent.custom_tool_use` event and waits for a matching `user.custom_tool_result`. Your worker can be that code. Because the worker runs inside your sandbox, the tool can reach the internal services, credentials, and network egress you configured for the sandbox, and nothing more.
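
The following sketch shows what "matching" means in practice: a call stays outstanding until a result refers back to it. The two event types come from this page. The `id` and `custom_tool_use_id` field names, the ID values, and the `pending_calls` helper are assumptions for illustration, so check the field names against the events reference.

```python
from typing import Any

Event = dict[str, Any]


def pending_calls(events: list[Event]) -> list[Event]:
    """Hypothetical helper: return custom tool calls that have no result yet."""
    # Assumption: a result names its call's `id` in `custom_tool_use_id`.
    answered = {
        event["custom_tool_use_id"]
        for event in events
        if event["type"] == "user.custom_tool_result"
    }
    return [
        event
        for event in events
        if event["type"] == "agent.custom_tool_use" and event["id"] not in answered
    ]


# Hypothetical event history: two calls, and a result for the first one only.
events: list[Event] = [
    {"type": "agent.custom_tool_use", "id": "call_1", "name": "get_order_status"},
    {"type": "agent.custom_tool_use", "id": "call_2", "name": "get_order_status"},
    {"type": "user.custom_tool_result", "custom_tool_use_id": "call_1"},
]
print([call["id"] for call in pending_calls(events)])  # ['call_2']
```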

The environment key authorizes posting custom tool results, so your Claude API key stays off the worker host.

To serve custom tools from a prebuilt worker, you need the SDK worker. The `ant` CLI worker has no way to register a custom tool implementation. In the sandbox-per-session pattern, [run the SDK worker inside the sandbox](https://platform.claude.com/docs/en/managed-agents/self-hosted-sandboxes-per-session#run-the-sdk-worker-inside-the-sandbox).

## Serve a custom tool

<Steps>
  <Step title="Declare the tool on the agent">
    Add a `custom` entry to the agent’s `tools` whose `name` matches the tool your worker registers. See [Custom tools](https://platform.claude.com/docs/en/managed-agents/tools#custom-tools) for the full declaration shape.

    ```json
    {
      "type": "custom",
      "name": "get_order_status",
      "description": "Look up an order in the internal fulfillment system by order ID.",
      "input_schema": {
        "type": "object",
        "properties": {
          "order_id": { "type": "string", "description": "The order ID" }
        },
        "required": ["order_id"]
      }
    }
    ```
  </Step>

  <Step title="Register the implementation with the worker">
    This step uses [`EnvironmentWorker`](https://platform.claude.com/docs/en/managed-agents/self-hosted-sandboxes-reference#environment-worker), which is available only in the Python, TypeScript, and Go SDKs. Pass the tool alongside the built-in toolset through the worker’s `tools` (go: `ToolsFunc`) factory. The samples use `/workspace` as the working directory, which must exist before the worker starts. [Run an always-on worker](https://platform.claude.com/docs/en/managed-agents/self-hosted-sandboxes-workers#run-an-always-on-worker) explains how to create the directory and what to use on macOS.

    <CodeGroup exclude="shell, csharp, java, php, ruby">
      <CodeGroupItem language="cURL">
        A worker is a long-running process, not a single HTTP request. To serve custom tools, use `EnvironmentWorker` in the Python, TypeScript, or Go SDK.
      </CodeGroupItem>

      <CodeGroupItem language="CLI">
        The `ant` CLI worker can’t serve custom tools. Use `EnvironmentWorker` in the Python, TypeScript, or Go SDK.
      </CodeGroupItem>

      ```python Python
      import asyncio
      import os
      from anthropic import AsyncAnthropic, beta_async_tool
      from anthropic.lib.environments import EnvironmentWorker
      from anthropic.lib.tools.agent_toolset import beta_agent_toolset_20260401


      @beta_async_tool
      async def get_order_status(order_id: str) -> str:
          """Look up an order in the internal fulfillment system by order ID."""
          # Runs on the worker host: call anything the sandbox can reach.
          return f"Order {order_id}: shipped"


      async def main() -> None:
          environment_key = os.environ["ANTHROPIC_ENVIRONMENT_KEY"]
          environment_id = os.environ["ANTHROPIC_ENVIRONMENT_ID"]
          async with AsyncAnthropic(auth_token=environment_key) as client:
              await EnvironmentWorker(
                  client,
                  environment_id=environment_id,
                  environment_key=environment_key,
                  workdir="/workspace",
                  tools=lambda env: [*beta_agent_toolset_20260401(env), get_order_status],
              ).run()


      asyncio.run(main())
      ```

      ```typescript TypeScript
      import Anthropic from "@anthropic-ai/sdk";
      import { EnvironmentWorker } from "@anthropic-ai/sdk/helpers/beta/environments";
      import { betaTool } from "@anthropic-ai/sdk/helpers/beta/json-schema";
      import { betaAgentToolset20260401 } from "@anthropic-ai/sdk/tools/agent-toolset/node";

      const getOrderStatus = betaTool({
        name: "get_order_status",
        description: "Look up an order in the internal fulfillment system by order ID.",
        inputSchema: {
          type: "object",
          properties: { order_id: { type: "string", description: "The order ID" } },
          required: ["order_id"]
        },
        // Runs on the worker host: call anything the sandbox can reach.
        run: async ({ order_id }) => `Order ${order_id}: shipped`
      });

      const environmentKey = process.env.ANTHROPIC_ENVIRONMENT_KEY!;
      const environmentId = process.env.ANTHROPIC_ENVIRONMENT_ID!;
      const client = new Anthropic({ authToken: environmentKey });
      const controller = new AbortController();
      process.once("SIGTERM", () => controller.abort());

      await new EnvironmentWorker({
        client,
        environmentId,
        environmentKey,
        workdir: "/workspace",
        signal: controller.signal,
        tools: (ctx) => [...betaAgentToolset20260401(ctx), getOrderStatus]
      }).run();
      ```

      <CodeGroupItem language="C#">
        The C# SDK does not have `EnvironmentWorker`. To answer custom tool calls from your own code, send each result on the session’s event stream, as in [Return a custom tool result](https://platform.claude.com/docs/en/managed-agents/events-and-streaming#return-a-custom-tool-result).
      </CodeGroupItem>

      ```go Go
      package main

      import (
      	"context"
      	"log"
      	"os"
      	"os/signal"
      	"syscall"

      	"github.com/anthropics/anthropic-sdk-go/v2"
      	"github.com/anthropics/anthropic-sdk-go/v2/lib/environments"
      	"github.com/anthropics/anthropic-sdk-go/v2/option"
      	"github.com/anthropics/anthropic-sdk-go/v2/toolrunner"
      	"github.com/anthropics/anthropic-sdk-go/v2/tools/agenttoolset"
      )

      type orderStatusInput struct {
      	OrderID string `json:"order_id"`
      }

      func main() {
      	environmentKey := os.Getenv("ANTHROPIC_ENVIRONMENT_KEY")
      	environmentID := os.Getenv("ANTHROPIC_ENVIRONMENT_ID")

      	ctx, stop := signal.NotifyContext(context.Background(), os.Interrupt, syscall.SIGTERM)
      	defer stop()

      	getOrderStatus := toolrunner.NewBetaTool(
      		"get_order_status",
      		"Look up an order in the internal fulfillment system by order ID.",
      		anthropic.BetaToolInputSchemaParam{
      			Properties: map[string]any{
      				"order_id": map[string]any{"type": "string", "description": "The order ID"},
      			},
      			Required: []string{"order_id"},
      		},
      		// Runs on the worker host: call anything the sandbox can reach.
      		func(ctx context.Context, input orderStatusInput) (anthropic.BetaToolResultBlockParamContentUnion, error) {
      			return anthropic.BetaToolResultBlockParamContentUnion{
      				OfText: &anthropic.BetaTextBlockParam{Text: "Order " + input.OrderID + ": shipped"},
      			}, nil
      		},
      	)

      	client := anthropic.NewClient(option.WithAuthToken(environmentKey))

      	worker := environments.NewEnvironmentWorker(client, environments.EnvironmentWorkerOptions{
      		EnvironmentID:  environmentID,
      		EnvironmentKey: environmentKey,
      		Workdir:        "/workspace",
      		ToolsFunc: func(env *agenttoolset.AgentToolContext) []anthropic.BetaTool {
      			return append(agenttoolset.BetaAgentToolset20260401(env), getOrderStatus)
      		},
      	})
      	if err := worker.Run(ctx); err != nil {
      		log.Fatalf("worker: %v", err)
      	}
      }
      ```

      <CodeGroupItem language="Java">
        The Java SDK does not have `EnvironmentWorker`. To answer custom tool calls from your own code, send each result on the session’s event stream, as in [Return a custom tool result](https://platform.claude.com/docs/en/managed-agents/events-and-streaming#return-a-custom-tool-result).
      </CodeGroupItem>

      <CodeGroupItem language="PHP">
        The PHP SDK does not have `EnvironmentWorker`. To answer custom tool calls from your own code, send each result on the session’s event stream, as in [Return a custom tool result](https://platform.claude.com/docs/en/managed-agents/events-and-streaming#return-a-custom-tool-result).
      </CodeGroupItem>

      <CodeGroupItem language="Ruby">
        The Ruby SDK does not have `EnvironmentWorker`. To answer custom tool calls from your own code, send each result on the session’s event stream, as in [Return a custom tool result](https://platform.claude.com/docs/en/managed-agents/events-and-streaming#return-a-custom-tool-result).
      </CodeGroupItem>

      <CodeGroupItem language="Rust">
        The Rust SDK does not have `EnvironmentWorker`. To answer custom tool calls from your own code, send each result on the session’s event stream, as in [Return a custom tool result](https://platform.claude.com/docs/en/managed-agents/events-and-streaming#return-a-custom-tool-result).
      </CodeGroupItem>
    </CodeGroup>
  </Step>
</Steps>

The worker answers calls only for the tools registered with it. If you declare a tool on the agent but no worker or client serves it, a call to that tool pauses the session with a `requires_action` stop reason. The session stays paused until something posts the result. See [Answer tool calls that pause the session](https://platform.claude.com/docs/en/managed-agents/events-and-streaming#answer-tool-calls-that-pause-the-session) for the event flow.
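
One way to catch this mismatch early is to compare the declared names with the registered names before you deploy. This is a minimal sketch, assuming you have the agent’s `tools` list as plain dictionaries. The `unserved_tools` helper and the `cancel_order` tool are hypothetical.

```python
from collections.abc import Iterable
from typing import Any


def unserved_tools(
    agent_tools: Iterable[dict[str, Any]], registered_names: Iterable[str]
) -> list[str]:
    """Hypothetical helper: list declared custom tools with no implementation."""
    # Only `custom` entries are compared; toolset entries are skipped.
    declared = {tool["name"] for tool in agent_tools if tool["type"] == "custom"}
    return sorted(declared - set(registered_names))


agent_tools = [
    {"type": "agent_toolset_20260401"},
    {"type": "custom", "name": "get_order_status"},
    {"type": "custom", "name": "cancel_order"},  # Hypothetical second tool.
]
print(unserved_tools(agent_tools, ["get_order_status"]))  # ['cancel_order']
```

A non-empty result isn’t always a mistake, because another client might serve those tools. Treat it as a list to account for.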

On Claude Models on Google Cloud (Anthropic managed), you [write your own worker](https://platform.claude.com/docs/en/managed-agents/self-hosted-sandboxes#worker-authentication-on-cloud-platforms), which uses Google Cloud credentials instead of the environment key. Have it send each custom tool’s result as a `user.custom_tool_result` event, as [Return a custom tool result](https://platform.claude.com/docs/en/managed-agents/events-and-streaming#return-a-custom-tool-result) describes.
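
As a rough sketch, the core of such a worker looks up a handler by tool name, runs it, and builds the result event. The `answer_call` helper is hypothetical, and the event fields other than `type` (`id`, `name`, `input`, `custom_tool_use_id`, `content`, `is_error`) are assumptions. The sketch leaves out authentication, permission checks, and sending the event.

```python
from collections.abc import Callable, Mapping
from typing import Any, Optional

Event = dict[str, Any]


def answer_call(
    call: Event, handlers: Mapping[str, Callable[..., str]]
) -> Optional[Event]:
    """Hypothetical helper: build the result event for one custom tool call."""
    handler = handlers.get(call["name"])
    if handler is None:
        return None  # Not registered here; leave it for another client.
    try:
        text, is_error = handler(**call["input"]), False
    except Exception as exc:
        # Report only the exception type so internal details stay local.
        text, is_error = f"Tool failed: {type(exc).__name__}", True
    # Assumption: these field names describe a custom tool result.
    return {
        "type": "user.custom_tool_result",
        "custom_tool_use_id": call["id"],
        "content": [{"type": "text", "text": text}],
        "is_error": is_error,
    }


def get_order_status(order_id: str) -> str:
    return f"Order {order_id}: shipped"


handlers = {"get_order_status": get_order_status}
# Hypothetical call event.
call = {"id": "call_1", "name": "get_order_status", "input": {"order_id": "A1"}}
print(answer_call(call, handlers))
```

The sketch returns a result even when the handler raises, because a call that never gets a result leaves the session paused.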

In the SDK versions listed in [Act on the outcome of each call](https://platform.claude.com/docs/en/managed-agents/permission-policies#act-on-the-outcome-of-each-call), the SDK worker acts on each custom tool call’s permission outcome. If you write your own worker, have it do the same.

## Wrap an MCP server as custom tools

The [MCP connector](https://platform.claude.com/docs/en/managed-agents/mcp-connector) connects to MCP servers from Anthropic’s side. A server must therefore expose an HTTP endpoint that Anthropic can reach, directly or through an [MCP tunnel](https://platform.claude.com/docs/en/agents-and-tools/mcp-tunnels/overview).

To use a server that only your network can reach, make the worker the MCP client instead and declare the server’s tools as custom tools. The MCP server needs no inbound connectivity from outside your network. Anthropic receives the tool definitions you declare on the agent, each call’s input, and the result your worker posts back.

At runtime the model calls a wrapped tool like any other custom tool:

1. The agent emits an `agent.custom_tool_use` event.
2. If the call is allowed, the worker inside your sandbox forwards it over its open MCP session to the server on your network.
3. The worker posts the server’s response as the `user.custom_tool_result`.
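
Steps 2 and 3 can be sketched as follows. This illustrates the data flow only and isn’t the SDK worker’s implementation. It assumes a session shaped like the MCP Python SDK’s `ClientSession`, whose `call_tool` returns `content` and `isError`. The `forward_call` helper and `FakeMcpSession` are hypothetical, and the event fields other than `type` are assumptions.

```python
import asyncio
from types import SimpleNamespace
from typing import Any


async def forward_call(call: dict[str, Any], mcp_session: Any) -> dict[str, Any]:
    """Hypothetical helper: forward an allowed call and wrap the response."""
    result = await mcp_session.call_tool(call["name"], call["input"])
    # Simplification: keep text blocks only and drop other content types.
    content = [
        {"type": "text", "text": block.text}
        for block in result.content
        if block.type == "text"
    ]
    # Assumption: these field names describe a custom tool result.
    return {
        "type": "user.custom_tool_result",
        "custom_tool_use_id": call["id"],
        "content": content,
        "is_error": bool(result.isError),
    }


class FakeMcpSession:
    """Hypothetical stand-in for an open MCP session."""

    async def call_tool(self, name: str, arguments: dict[str, Any]) -> Any:
        text = f"Order {arguments['order_id']}: shipped"
        block = SimpleNamespace(type="text", text=text)
        return SimpleNamespace(content=[block], isError=False)


# Hypothetical call event.
call = {"id": "call_1", "name": "get_order_status", "input": {"order_id": "A1"}}
print(asyncio.run(forward_call(call, FakeMcpSession())))
```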

### Install an MCP SDK

The SDK’s [Client-side MCP helpers](https://platform.claude.com/docs/en/agents-and-tools/mcp-connector#client-side-mcp-helpers) convert the server’s tools into the runnable tools the worker accepts. Install an MCP SDK alongside the Anthropic SDK: `pip install "anthropic[mcp]" "mcp>=1.24"` (typescript: `npm install @modelcontextprotocol/sdk`; go: `go get github.com/modelcontextprotocol/go-sdk`; csharp: `dotnet add package ModelContextProtocol`; java: `com.anthropic:anthropic-java-mcp`; php: `composer require mcp/sdk`; ruby: `bundle add mcp faraday event_stream_parser`; rust: `cargo add rmcp --features client,transport-streamable-http-client-reqwest`).

The examples connect without authentication. To send credentials, configure the `http_client` (typescript: `requestInit`; go: `HTTPClient`; csharp: `AdditionalHeaders`; java: `.customizeRequest()`; php, ruby: `headers`; rust: `.custom_headers()`) you hand to the MCP transport.
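
For example, here is a minimal Python sketch, assuming the server accepts a bearer token. It passes an `httpx2.AsyncClient` as `http_client`. The `MCP_SERVER_TOKEN` variable, both function names, and the timeout values are hypothetical.

```python
import os
from collections.abc import Mapping


def bearer_headers(env: Mapping[str, str]) -> dict[str, str]:
    """Hypothetical helper: build the authorization header from the environment."""
    # Assumption: the token lives in MCP_SERVER_TOKEN. A missing value raises KeyError.
    return {"Authorization": f"Bearer {env['MCP_SERVER_TOKEN']}"}


async def list_tool_names(url: str) -> list[str]:
    """Hypothetical check: connect with credentials and list one page of tools."""
    # Imported here so bearer_headers() works without these packages installed.
    import httpx2
    from mcp import ClientSession
    from mcp.client.streamable_http import streamable_http_client

    async with (
        httpx2.AsyncClient(
            headers=bearer_headers(os.environ),
            # Illustrative values: a long read timeout suits streamed responses.
            timeout=httpx2.Timeout(30.0, read=300.0),
        ) as http_client,
        streamable_http_client(url, http_client=http_client) as (read, write, _),
        ClientSession(read, write) as mcp_session,
    ):
        await mcp_session.initialize()
        listed = await mcp_session.list_tools()
        return [tool.name for tool in listed.tools]
```

Prefer an `https` URL when you send a token, because plain HTTP carries the header unencrypted.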

### Declare and serve the tools

<Steps>
  <Step title="Declare the server’s tools on the agent">
    List the MCP server’s tools and declare each one as a `custom` tool. The MCP `name`, `description`, and `inputSchema` map one to one onto the custom tool’s `name`, `description`, and `input_schema`. If the server paginates its tool list, declare the tools on every page; the worker must list the same pages.
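
    The Python sample in this step calls `list_tools()` once, so it reads a single page. This sketch follows MCP’s `nextCursor` value until the server stops returning one. The `list_all_tools` helper, the `fetch_page` callback, and the page data are hypothetical.

    ```python
    import asyncio
    from collections.abc import Awaitable, Callable
    from types import SimpleNamespace
    from typing import Any, Optional


    async def list_all_tools(
        fetch_page: Callable[[Optional[str]], Awaitable[Any]],
    ) -> list[Any]:
        """Hypothetical helper: collect the tools from every page."""
        tools: list[Any] = []
        cursor: Optional[str] = None  # The first request sends no cursor.
        while True:
            page = await fetch_page(cursor)
            tools.extend(page.tools)
            cursor = page.nextCursor
            if cursor is None:  # No cursor means this was the last page.
                return tools


    # Hypothetical two-page listing, keyed by the cursor that requests each page.
    PAGES = {
        None: SimpleNamespace(tools=["get_order_status"], nextCursor="page-2"),
        "page-2": SimpleNamespace(tools=["cancel_order"], nextCursor=None),
    }


    async def fake_fetch_page(cursor: Optional[str]) -> Any:
        return PAGES[cursor]


    print(asyncio.run(list_all_tools(fake_fetch_page)))
    ```

    With a real session, `fetch_page` would pass the cursor to `mcp_session.list_tools`; check your MCP SDK version for how it accepts the cursor. Sharing one helper between the declaration script and the worker keeps both on the same pages.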

    Custom tools default to `always_allow`, not the MCP toolset’s default of `always_ask`. The following example sets no `permission_policy` (java, php: `permissionPolicy`; csharp, go: `PermissionPolicy`), so every tool it declares gets `always_allow`. Add a policy to each tool.

    <CodeGroup exclude="shell">
      <CodeGroupItem language="cURL">
        Listing an MCP server’s tools and declaring each one needs more logic than a single shell command. Use an MCP SDK and the Anthropic SDK instead.
      </CodeGroupItem>

      <CodeGroupItem language="CLI">
        Listing an MCP server’s tools and declaring each one needs more logic than a single shell command. Use an MCP SDK and the Anthropic SDK instead.
      </CodeGroupItem>

      ```python Python
      import asyncio
      from typing import Any, cast
      from anthropic import AsyncAnthropic
      from anthropic.types.beta import BetaManagedAgentsCustomToolParams
      from mcp import ClientSession, types

      # Requires mcp >= 1.24, which renamed streamablehttp_client to streamable_http_client.
      from mcp.client.streamable_http import streamable_http_client

      MCP_SERVER_URL = "http://mcp.internal.example.com:8000/mcp"


      def to_custom_tool(tool: types.Tool) -> BetaManagedAgentsCustomToolParams:
          # The MCP fields map one to one onto a custom tool declaration. The cast
          # hands the schema dictionary to the SDK's typed parameter unchanged.
          return {
              "type": "custom",
              "name": tool.name,
              "description": tool.description or tool.name,
              "input_schema": cast(Any, tool.inputSchema),
          }


      async def main() -> None:
          # Run this wherever you create agents, not on the worker host: it
          # authenticates with your Claude API key (ANTHROPIC_API_KEY).
          async with (
              streamable_http_client(MCP_SERVER_URL) as (read, write, _),
              ClientSession(read, write) as mcp_session,
              AsyncAnthropic() as client,
          ):
              await mcp_session.initialize()
              listed = await mcp_session.list_tools()
              agent = await client.beta.agents.create(
                  name="Internal tools agent",
                  model="claude-opus-5-6",
                  tools=[
                      {
                          "type": "agent_toolset_20260401",
                          "configs": [
                              {"name": "web_search", "enabled": False},
                              {"name": "web_fetch", "enabled": False},
                          ],
                      },
                      *[to_custom_tool(tool) for tool in listed.tools],
                  ],
              )
              print(agent.id)


      asyncio.run(main())
      ```

      ```typescript TypeScript
      import Anthropic from "@anthropic-ai/sdk";
      import { Client } from "@modelcontextprotocol/sdk/client/index.js";
      import { StreamableHTTPClientTransport } from "@modelcontextprotocol/sdk/client/streamableHttp.js";

      const MCP_SERVER_URL = "http://mcp.internal.example.com:8000/mcp";

      // Run this wherever you create agents, not on the worker host: it
      // authenticates with your Claude API key (ANTHROPIC_API_KEY).
      const client = new Anthropic();

      const mcpClient = new Client({ name: "declare-agent-tools", version: "1.0.0" });
      await mcpClient.connect(new StreamableHTTPClientTransport(new URL(MCP_SERVER_URL)));
      const { tools } = await mcpClient.listTools();

      const agent = await client.beta.agents.create({
        name: "Internal tools agent",
        model: "claude-opus-5-6",
        tools: [
          {
            type: "agent_toolset_20260401",
            configs: [
              { name: "web_search", enabled: false },
              { name: "web_fetch", enabled: false }
            ]
          },
          // The MCP fields map one to one onto a custom tool declaration.
          ...tools.map((tool) => ({
            type: "custom" as const,
            name: tool.name,
            description: tool.description || tool.name,
            input_schema: tool.inputSchema
          }))
        ]
      });
      console.log(agent.id);

      await mcpClient.close();
      ```

      ```csharp C#
      using System.Text.Json;
      using Anthropic;
      using Anthropic.Models.Beta.Agents;
      using ModelContextProtocol.Client;

      const string McpServerUrl = "http://mcp.internal.example.com:8000/mcp";

      // Run this wherever you create agents, not on the worker host: it
      // authenticates with your Claude API key (ANTHROPIC_API_KEY).
      var client = new AnthropicClient();

      await using var mcpClient = await McpClient.CreateAsync(
          new HttpClientTransport(new HttpClientTransportOptions { Endpoint = new Uri(McpServerUrl) })
      );
      var mcpTools = await mcpClient.ListToolsAsync();

      List<Tool> tools =
      [
          new BetaManagedAgentsAgentToolset20260401Params
          {
              Configs =
              [
                  new BetaManagedAgentsWebSearchToolConfigParams { Enabled = false },
                  new BetaManagedAgentsWebFetchToolConfigParams { Enabled = false },
              ],
          },
      ];
      foreach (var tool in mcpTools)
      {
          var description = tool.Description;
          if (string.IsNullOrEmpty(description))
          {
              description = tool.Name;
          }

          // The MCP fields map one to one onto a custom tool declaration. The
          // schema's keywords pass to the SDK unchanged.
          tools.Add(
              new BetaManagedAgentsCustomToolParams
              {
                  Name = tool.Name,
                  Description = description,
                  InputSchema = new(
                      tool.ProtocolTool.InputSchema.Deserialize<Dictionary<string, JsonElement>>()!
                  ),
              }
          );
      }

      var agent = await client.Beta.Agents.Create(new()
      {
          Name = "Internal tools agent",
          Model = BetaManagedAgentsModel.ClaudeOpus5_6,
          Tools = tools,
      });
      Console.WriteLine(agent.ID);
      ```

      ```go Go
      package main

      import (
      	"context"
      	"encoding/json"
      	"fmt"
      	"log"

      	"github.com/anthropics/anthropic-sdk-go/v2"
      	mcpsdk "github.com/modelcontextprotocol/go-sdk/mcp"
      )

      const mcpServerURL = "http://mcp.internal.example.com:8000/mcp"

      // toCustomTool maps one MCP tool definition onto a custom tool declaration.
      // The fields map one to one: the typed parameter carries `properties` and
      // `required`, and every other JSON Schema keyword the server emits travels in
      // ExtraFields so the declared schema matches the server's schema.
      func toCustomTool(tool *mcpsdk.Tool) (anthropic.BetaAgentNewParamsToolUnion, error) {
      	raw, err := json.Marshal(tool.InputSchema)
      	if err != nil {
      		return anthropic.BetaAgentNewParamsToolUnion{}, err
      	}
      	var schema map[string]any
      	if err := json.Unmarshal(raw, &schema); err != nil {
      		return anthropic.BetaAgentNewParamsToolUnion{}, err
      	}

      	inputSchema := anthropic.BetaManagedAgentsCustomToolInputSchemaParam{ExtraFields: map[string]any{}}
      	for keyword, value := range schema {
      		switch keyword {
      		case "type":
      			// The parameter type always marshals "type": "object".
      		case "properties":
      			properties, _ := value.(map[string]any)
      			inputSchema.Properties = properties
      		case "required":
      			entries, _ := value.([]any)
      			for _, entry := range entries {
      				if name, isString := entry.(string); isString {
      					inputSchema.Required = append(inputSchema.Required, name)
      				}
      			}
      		default:
      			inputSchema.ExtraFields[keyword] = value
      		}
      	}

      	description := tool.Description
      	if description == "" {
      		description = tool.Name
      	}
      	return anthropic.BetaAgentNewParamsToolUnion{
      		OfCustom: &anthropic.BetaManagedAgentsCustomToolParams{
      			Name:        tool.Name,
      			Description: description,
      			InputSchema: inputSchema,
      		},
      	}, nil
      }

      func main() {
      	ctx := context.Background()

      	// Run this wherever you create agents, not on the worker host: it
      	// authenticates with your Claude API key (ANTHROPIC_API_KEY).
      	client := anthropic.NewClient()

      	mcpClient := mcpsdk.NewClient(&mcpsdk.Implementation{Name: "declare-agent-tools", Version: "1.0.0"}, nil)
      	session, err := mcpClient.Connect(ctx, &mcpsdk.StreamableClientTransport{Endpoint: mcpServerURL}, nil)
      	if err != nil {
      		log.Fatalf("connect to MCP server: %v", err)
      	}
      	defer session.Close()

      	listed, err := session.ListTools(ctx, nil)
      	if err != nil {
      		log.Fatalf("list MCP tools: %v", err)
      	}

      	tools := []anthropic.BetaAgentNewParamsToolUnion{
      		{OfAgentToolset20260401: &anthropic.BetaManagedAgentsAgentToolset20260401Params{
      			Configs: []anthropic.BetaManagedAgentsAgentToolConfigParamsUnion{
      				{OfWebSearch: &anthropic.BetaManagedAgentsWebSearchToolConfigParams{
      					Enabled: anthropic.Bool(false),
      				}},
      				{OfWebFetch: &anthropic.BetaManagedAgentsWebFetchToolConfigParams{
      					Enabled: anthropic.Bool(false),
      				}},
      			},
      		}},
      	}
      	for _, tool := range listed.Tools {
      		custom, err := toCustomTool(tool)
      		if err != nil {
      			log.Fatalf("convert MCP tool %s: %v", tool.Name, err)
      		}
      		tools = append(tools, custom)
      	}

      	agent, err := client.Beta.Agents.New(ctx, anthropic.BetaAgentNewParams{
      		Name:  "Internal tools agent",
      		Model: anthropic.BetaManagedAgentsModelConfigParams{ID: anthropic.BetaManagedAgentsModelClaudeOpus5_6},
      		Tools: tools,
      	})
      	if err != nil {
      		log.Fatalf("create agent: %v", err)
      	}
      	fmt.Println(agent.ID)
      }
      ```

      ```java Java
      import com.anthropic.client.okhttp.AnthropicOkHttpClient;
      import com.anthropic.core.JsonValue;
      import com.anthropic.models.beta.agents.AgentCreateParams;
      import com.anthropic.models.beta.agents.BetaManagedAgentsAgentToolset20260401Params;
      import com.anthropic.models.beta.agents.BetaManagedAgentsCustomToolInputSchema;
      import com.anthropic.models.beta.agents.BetaManagedAgentsCustomToolParams;
      import com.anthropic.models.beta.agents.BetaManagedAgentsModel;
      import com.anthropic.models.beta.agents.BetaManagedAgentsWebFetchToolConfigParams;
      import com.anthropic.models.beta.agents.BetaManagedAgentsWebSearchToolConfigParams;
      import io.modelcontextprotocol.client.McpClient;
      import io.modelcontextprotocol.client.transport.HttpClientStreamableHttpTransport;
      import io.modelcontextprotocol.spec.McpSchema;

      // The MCP fields map one to one onto a custom tool declaration. The MCP Java
      // SDK keeps only these top-level keywords of a tool's input schema: type,
      // properties, required, additionalProperties, $defs, and definitions.
      BetaManagedAgentsCustomToolParams toCustomTool(McpSchema.Tool tool) {
          var description = tool.description();
          if (description == null || description.isEmpty()) {
              description = tool.name();
          }

          return BetaManagedAgentsCustomToolParams.builder()
              .name(tool.name())
              .description(description)
              .inputSchema(JsonValue.from(tool.inputSchema())
                  .convert(BetaManagedAgentsCustomToolInputSchema.class))
              .build();
      }

      void main() {
          // Run this wherever you create agents, not on the worker host: it
          // authenticates with your Claude API key (ANTHROPIC_API_KEY).
          var client = AnthropicOkHttpClient.fromEnv();

          // The MCP server's address, then the path of its MCP endpoint.
          var transport = HttpClientStreamableHttpTransport.builder("http://mcp.internal.example.com:8000")
              .endpoint("/mcp")
              .build();
          try (var mcpClient = McpClient.sync(transport)
                  .clientInfo(new McpSchema.Implementation("declare-agent-tools", "1.0.0"))
                  .build()) {
              mcpClient.initialize();

              var params = AgentCreateParams.builder()
                  .name("Internal tools agent")
                  .model(BetaManagedAgentsModel.CLAUDE_OPUS_5_6)
                  .addTool(BetaManagedAgentsAgentToolset20260401Params.builder()
                      .addConfig(BetaManagedAgentsWebSearchToolConfigParams.builder()
                          .enabled(false)
                          .build())
                      .addConfig(BetaManagedAgentsWebFetchToolConfigParams.builder()
                          .enabled(false)
                          .build())
                      .build());
              for (var tool : mcpClient.listTools().tools()) {
                  params.addTool(toCustomTool(tool));
              }

              var agent = client.beta().agents().create(params.build());
              IO.println(agent.id());
          }
      }
      ```

      ```php PHP
      use Anthropic\Beta\Agents\BetaManagedAgentsAgentToolset20260401Params;
      use Anthropic\Beta\Agents\BetaManagedAgentsModel;
      use Anthropic\Beta\Agents\BetaManagedAgentsWebFetchToolConfigParams;
      use Anthropic\Beta\Agents\BetaManagedAgentsWebSearchToolConfigParams;
      use Anthropic\Client as Anthropic;
      use Mcp\Client as McpClient;
      use Mcp\Client\Transport\HttpTransport;

      $mcpServerUrl = 'http://mcp.internal.example.com:8000/mcp';

      // Run this wherever you create agents, not on the worker host: it
      // authenticates with your Claude API key (ANTHROPIC_API_KEY).
      $client = new Anthropic();

      $mcpClient = McpClient::builder()->build();
      $mcpClient->connect(new HttpTransport($mcpServerUrl));

      $tools = [
          BetaManagedAgentsAgentToolset20260401Params::with(
              configs: [
                  BetaManagedAgentsWebSearchToolConfigParams::with(enabled: false),
                  BetaManagedAgentsWebFetchToolConfigParams::with(enabled: false),
              ],
          ),
      ];
      foreach ($mcpClient->listTools()->tools as $tool) {
          // The MCP fields map one to one onto a custom tool declaration. The
          // schema's keywords pass to the SDK unchanged.
          $tools[] = [
              'type' => 'custom',
              'name' => $tool->name,
              'description' => $tool->description ?: $tool->name,
              'inputSchema' => $tool->inputSchema,
          ];
      }

      $agent = $client->beta->agents->create(
          name: 'Internal tools agent',
          model: BetaManagedAgentsModel::CLAUDE_OPUS_5_6,
          tools: $tools,
      );
      echo $agent->id, "\n";

      $mcpClient->disconnect();
      ```

      ```ruby Ruby
      require "anthropic"
      require "mcp"

      MCP_SERVER_URL = "http://mcp.internal.example.com:8000/mcp"

      # Run this wherever you create agents, not on the worker host: it
      # authenticates with your Claude API key (ANTHROPIC_API_KEY).
      client = Anthropic::Client.new

      transport = MCP::Client::HTTP.new(url: MCP_SERVER_URL)
      mcp_client = MCP::Client.new(transport: transport)
      mcp_client.connect

      custom_tools = mcp_client.tools.map do |tool|
        description = tool.description
        description = tool.name if description.nil? || description.empty?

        # The MCP fields map one to one onto a custom tool declaration. The
        # schema's keywords pass to the SDK unchanged.
        {
          type: :custom,
          name: tool.name,
          description: description,
          input_schema: tool.input_schema
        }
      end

      agent = client.beta.agents.create(
        name: "Internal tools agent",
        model: Anthropic::Beta::BetaManagedAgentsModel::CLAUDE_OPUS_5_6,
        tools: [
          {
            type: :agent_toolset_20260401,
            configs: [
              {name: :web_search, enabled: false},
              {name: :web_fetch, enabled: false}
            ]
          },
          *custom_tools
        ]
      )
      puts agent.id

      transport.close
      ```

      ```rust Rust
      // cargo add rmcp --features client,transport-streamable-http-client-reqwest
      use anthropic::{
          Client,
          types::beta::agents::{
              AgentCreateParams, BetaManagedAgentsAgentToolset20260401Params,
              BetaManagedAgentsCustomToolInputSchema, BetaManagedAgentsCustomToolParams,
              BetaManagedAgentsModel, BetaManagedAgentsWebFetchToolConfigParams,
              BetaManagedAgentsWebSearchToolConfigParams,
          },
      };
      use rmcp::{ServiceExt, transport::StreamableHttpClientTransport};

      const MCP_SERVER_URL: &str = "http://mcp.internal.example.com:8000/mcp";

      #[tokio::main]
      async fn main() -> anyhow::Result<()> {
          // Run this wherever you create agents, not on the worker host: it
          // authenticates with your Claude API key (ANTHROPIC_API_KEY).
          let client = Client::from_env()?;

          let transport = StreamableHttpClientTransport::from_uri(MCP_SERVER_URL);
          let mcp_client = ().serve(transport).await?;

          let toolset = BetaManagedAgentsAgentToolset20260401Params::new()
              .add_config(BetaManagedAgentsWebSearchToolConfigParams::new().enabled(false))
              .add_config(BetaManagedAgentsWebFetchToolConfigParams::new().enabled(false));
          let mut params = AgentCreateParams::builder()
              .name("Internal tools agent")
              .model(BetaManagedAgentsModel::ClaudeOpus5_6)
              .add_tool(toolset)
              .build();

          for tool in mcp_client.list_all_tools().await? {
              // The MCP fields map one to one onto a custom tool declaration. The
              // schema's keywords pass to the SDK unchanged.
              let schema = BetaManagedAgentsCustomToolInputSchema::try_from(tool.schema_as_json_value())?;
              // A description is required and non-empty, so fall back to the name.
              let description = tool.description.filter(|text| !text.is_empty());
              let custom_tool = BetaManagedAgentsCustomToolParams::builder()
                  .name(tool.name.clone())
                  .description(description.unwrap_or(tool.name))
                  .input_schema(schema)
                  .build();
              params = params.add_tool(custom_tool);
          }

          let agent = client.beta().agents().create(params).await?;
          println!("{}", agent.id);

          mcp_client.cancel().await?;

          Ok(())
      }
      ```
    </CodeGroup>
  </Step>

  <Step title="Serve the tools from the worker">
    This step uses `EnvironmentWorker`, which is available only in the Python, TypeScript, and Go SDKs. Connect to the same MCP server at startup, and keep that one session open for the life of the worker. Convert the server’s tools with `async_mcp_tool()` (typescript: `mcpTools()`; go: `mcp.NewBetaTools()`), and register them alongside `beta_agent_toolset_20260401()` (typescript: `betaAgentToolset20260401()`; go: `agenttoolset.BetaAgentToolset20260401()`).

    The samples use `/workspace` as the working directory, which must exist before the worker starts. [Run an always-on worker](https://platform.claude.com/docs/en/managed-agents/self-hosted-sandboxes-workers#run-an-always-on-worker) explains how to create the directory and which path to use on macOS.

    <CodeGroup exclude="shell, csharp, java, php, ruby">
      <CodeGroupItem language="cURL">
        A worker is a long-running process, not a single HTTP request. To serve custom tools, use `EnvironmentWorker` in the Python, TypeScript, or Go SDK.
      </CodeGroupItem>

      <CodeGroupItem language="CLI">
        The `ant` CLI worker can’t serve custom tools. Use `EnvironmentWorker` in the Python, TypeScript, or Go SDK.
      </CodeGroupItem>

      ```python Python
      import asyncio
      import os
      from datetime import timedelta
      from anthropic import AsyncAnthropic
      from anthropic.lib.environments import EnvironmentWorker
      from anthropic.lib.tools.agent_toolset import beta_agent_toolset_20260401
      from anthropic.lib.tools.mcp import async_mcp_tool
      from mcp import ClientSession

      # Requires mcp >= 1.24, which renamed streamablehttp_client to streamable_http_client.
      from mcp.client.streamable_http import streamable_http_client

      MCP_SERVER_URL = "http://mcp.internal.example.com:8000/mcp"


      async def main() -> None:
          environment_key = os.environ["ANTHROPIC_ENVIRONMENT_KEY"]
          environment_id = os.environ["ANTHROPIC_ENVIRONMENT_ID"]
          # Connect to the MCP server once at startup and keep the session open for
          # the life of the worker. The timeout turns a hung tool call into an error
          # result instead of a stalled call.
          async with (
              streamable_http_client(MCP_SERVER_URL) as (read, write, _),
              ClientSession(
                  read, write, read_timeout_seconds=timedelta(seconds=60)
              ) as mcp_session,
              AsyncAnthropic(auth_token=environment_key) as client,
          ):
              await mcp_session.initialize()
              # Returns one page. If the server paginates, follow nextCursor.
              listed = await mcp_session.list_tools()
              mcp_tools = [async_mcp_tool(tool, mcp_session) for tool in listed.tools]
              await EnvironmentWorker(
                  client,
                  environment_id=environment_id,
                  environment_key=environment_key,
                  workdir="/workspace",
                  tools=lambda env: [*beta_agent_toolset_20260401(env), *mcp_tools],
              ).run()


      asyncio.run(main())
      ```

      ```typescript TypeScript
      import Anthropic from "@anthropic-ai/sdk";
      import { EnvironmentWorker } from "@anthropic-ai/sdk/helpers/beta/environments";
      import {
        mcpTools,
        type MCPCallToolResultLike,
        type MCPClientLike
      } from "@anthropic-ai/sdk/helpers/beta/mcp";
      import { betaAgentToolset20260401 } from "@anthropic-ai/sdk/tools/agent-toolset/node";
      import { Client } from "@modelcontextprotocol/sdk/client/index.js";
      import { StreamableHTTPClientTransport } from "@modelcontextprotocol/sdk/client/streamableHttp.js";

      const MCP_SERVER_URL = "http://mcp.internal.example.com:8000/mcp";

      const environmentKey = process.env.ANTHROPIC_ENVIRONMENT_KEY!;
      const environmentId = process.env.ANTHROPIC_ENVIRONMENT_ID!;
      const client = new Anthropic({ authToken: environmentKey });
      const controller = new AbortController();
      process.once("SIGTERM", () => controller.abort());

      // Connect to the MCP server once at startup and keep the connection open for
      // the life of the worker.
      const mcpClient = new Client({ name: "sandbox-worker", version: "1.0.0" });
      await mcpClient.connect(new StreamableHTTPClientTransport(new URL(MCP_SERVER_URL)));
      // Returns one page. If the server paginates, follow nextCursor.
      const { tools } = await mcpClient.listTools();

      // The MCP SDK's callTool return type includes a legacy result shape that
      // mcpTools does not accept, so narrow it.
      const mcpClientForTools: MCPClientLike = {
        callTool: (params) => mcpClient.callTool(params) as Promise<MCPCallToolResultLike>
      };

      try {
        await new EnvironmentWorker({
          client,
          environmentId,
          environmentKey,
          workdir: "/workspace",
          signal: controller.signal,
          tools: (ctx) => [...betaAgentToolset20260401(ctx), ...mcpTools(tools, mcpClientForTools)]
        }).run();
      } finally {
        // Close the MCP connection when the worker stops.
        await mcpClient.close();
      }
      ```

      <CodeGroupItem language="C#">
        The C# SDK does not have `EnvironmentWorker`.
      </CodeGroupItem>

      ```go Go
      package main

      import (
      	"context"
      	"log"
      	"os"
      	"os/signal"
      	"syscall"

      	"github.com/anthropics/anthropic-sdk-go/v2"
      	"github.com/anthropics/anthropic-sdk-go/v2/lib/environments"
      	"github.com/anthropics/anthropic-sdk-go/v2/mcp"
      	"github.com/anthropics/anthropic-sdk-go/v2/option"
      	"github.com/anthropics/anthropic-sdk-go/v2/tools/agenttoolset"
      	mcpsdk "github.com/modelcontextprotocol/go-sdk/mcp"
      )

      const mcpServerURL = "http://mcp.internal.example.com:8000/mcp"

      func main() {
      	environmentKey := os.Getenv("ANTHROPIC_ENVIRONMENT_KEY")
      	environmentID := os.Getenv("ANTHROPIC_ENVIRONMENT_ID")

      	ctx, stop := signal.NotifyContext(context.Background(), os.Interrupt, syscall.SIGTERM)
      	defer stop()

      	client := anthropic.NewClient(option.WithAuthToken(environmentKey))

      	// Connect to the MCP server once at startup and keep the session open for
      	// the life of the worker.
      	mcpClient := mcpsdk.NewClient(&mcpsdk.Implementation{Name: "sandbox-worker", Version: "1.0.0"}, nil)
      	session, err := mcpClient.Connect(ctx, &mcpsdk.StreamableClientTransport{Endpoint: mcpServerURL}, nil)
      	if err != nil {
      		log.Fatalf("connect to MCP server: %v", err)
      	}
      	defer session.Close()

      	// Returns one page. If the server paginates, follow NextCursor.
      	listed, err := session.ListTools(ctx, nil)
      	if err != nil {
      		log.Fatalf("list MCP tools: %v", err)
      	}
      	mcpTools, err := mcp.NewBetaTools(listed.Tools, session)
      	if err != nil {
      		log.Fatalf("convert MCP tools: %v", err)
      	}

      	worker := environments.NewEnvironmentWorker(client, environments.EnvironmentWorkerOptions{
      		EnvironmentID:  environmentID,
      		EnvironmentKey: environmentKey,
      		Workdir:        "/workspace",
      		ToolsFunc: func(env *agenttoolset.AgentToolContext) []anthropic.BetaTool {
      			return append(agenttoolset.BetaAgentToolset20260401(env), mcpTools...)
      		},
      	})
      	if err := worker.Run(ctx); err != nil {
      		log.Fatalf("worker: %v", err)
      	}
      }
      ```

      <CodeGroupItem language="Java">
        The Java SDK does not have `EnvironmentWorker`.
      </CodeGroupItem>

      <CodeGroupItem language="PHP">
        The PHP SDK does not have `EnvironmentWorker`.
      </CodeGroupItem>

      <CodeGroupItem language="Ruby">
        The Ruby SDK does not have `EnvironmentWorker`.
      </CodeGroupItem>

      <CodeGroupItem language="Rust">
        The Rust SDK does not have `EnvironmentWorker`.
      </CodeGroupItem>
    </CodeGroup>
  </Step>
</Steps>

## Limits and behavior

### Tools are declared, not discovered at runtime

The worker lists the MCP server’s tools once at startup and cannot add tools to a running session. When the server’s tools change:

1. Declare them again, on the agent or on an idle session through [Updating the agent configuration](https://platform.claude.com/docs/en/managed-agents/session-operations#updating-the-agent-configuration).
2. Restart the worker.
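
To know when these steps are due, you can save the server’s tool listing when you declare the tools and compare it with a fresh listing later. This is a minimal sketch that assumes each listing is a list of plain dictionaries. The `diff_tools` helper and the tool names are hypothetical, not part of any SDK.

```python
def diff_tools(snapshot: list[dict], listed: list[dict]) -> dict[str, list[str]]:
    """Hypothetical helper: report tools added, removed, or changed since the snapshot."""
    old = {tool["name"]: tool for tool in snapshot}
    new = {tool["name"]: tool for tool in listed}
    return {
        "added": sorted(new.keys() - old.keys()),
        "removed": sorted(old.keys() - new.keys()),
        # Same name, but some other field, such as the description, differs.
        "changed": sorted(n for n in old.keys() & new.keys() if old[n] != new[n]),
    }


# Hypothetical listings, trimmed to two fields.
snapshot = [
    {"name": "get_order", "description": "Look up an order."},
    {"name": "list_orders", "description": "List orders."},
]
listed = [
    {"name": "get_order", "description": "Look up an order by ID."},
    {"name": "cancel_order", "description": "Cancel an order."},
]

drift = diff_tools(snapshot, listed)
if any(drift.values()):
    print("Declare the tools again and restart the worker:", drift)
```

Comparing two server listings, rather than a listing and the declarations, keeps any renaming or inlining you applied from showing up as a change.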

### Declarations must fit the Managed Agents API

The MCP helpers keep the server’s names and descriptions, and most schemas pass through unchanged. Rename, trim, or inline where a declaration breaks one of these rules:

| Field | Rule |
| ----- | ----- |
| `name` | Unique within the agent. Letters, digits, underscores, and hyphens, 1–128 characters. Cannot match a built-in agent tool such as `bash` or `read`, or use the reserved `mcp__` or `ant__` prefix. |
| `description` | Required and non-empty. |
| `input_schema` | Accepts the JSON Schema keywords MCP servers commonly emit, such as `additionalProperties` and `title`. Rejects reference keywords such as `$ref` anywhere, and top-level `oneOf`, `anyOf`, and `allOf`. Property names use letters, digits, underscores, dots, and hyphens, 1–64 characters. |
| The agent’s `tools` array | At most 256 entries. Each wrapped tool is one entry, and the built-in toolset is one more. |
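
A local check against this table can catch most violations before you create the agent. The following sketch is not the API’s validator, and its helper names are hypothetical. It assumes ASCII letters and digits, knows only the built-in names (`bash`, `read`) and the reference keyword (`$ref`) that the table lists, and counts the built-in toolset as the only other entry.

```python
import re

# Assumption: "letters" and "digits" mean ASCII.
NAME = re.compile(r"[A-Za-z0-9_-]{1,128}")
PROPERTY = re.compile(r"[A-Za-z0-9_.-]{1,64}")
# Assumption: a partial list. Add the other built-in tool names.
BUILT_IN = {"bash", "read"}
RESERVED_PREFIXES = ("mcp__", "ant__")
MAX_ENTRIES = 256


def schema_problems(node):
    """Hypothetical helper: yield $ref uses and invalid property names at any depth."""
    if isinstance(node, list):
        for item in node:
            yield from schema_problems(item)
    elif isinstance(node, dict):
        for key, value in node.items():
            if key == "$ref":
                yield "uses $ref"
            elif key == "properties" and isinstance(value, dict):
                for prop, subschema in value.items():
                    if not PROPERTY.fullmatch(prop):
                        yield f"invalid property name {prop!r}"
                    yield from schema_problems(subschema)
            else:
                yield from schema_problems(value)


def check_declarations(tools: list[dict]) -> list[str]:
    """Hypothetical helper: return one message per broken rule."""
    problems = []
    # The built-in toolset takes one entry.
    if len(tools) + 1 > MAX_ENTRIES:
        problems.append("too many entries in tools")
    seen = set()
    for tool in tools:
        name, schema = tool["name"], tool["input_schema"]
        found = []
        if not NAME.fullmatch(name):
            found.append("invalid name")
        if name in seen:
            found.append("duplicate name")
        if name in BUILT_IN or name.startswith(RESERVED_PREFIXES):
            found.append("reserved name")
        if not tool.get("description"):
            found.append("empty description")
        found += [f"top-level {k}" for k in ("oneOf", "anyOf", "allOf") if k in schema]
        found += schema_problems(schema)
        seen.add(name)
        problems += [f"{name}: {message}" for message in found]
    return problems


# A hypothetical declaration that breaks three rules.
problems = check_declarations([
    {
        "name": "mcp__search",
        "description": "",
        "input_schema": {
            "type": "object",
            "properties": {"filter": {"$ref": "#/$defs/Filter"}},
        },
    }
])
print("\n".join(problems))
```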

Two cases need extra work:

* **Two servers expose the same tool name:** Define the wrapper yourself under a prefixed name and have it call the server’s original tool name.
* **A generator such as Pydantic factors schemas into `$defs`:** Inline those schemas before you declare the tool.
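
One way to handle both cases is sketched here. The `inline_refs` and `wrap_tool` helpers, the `tickets` prefix, and the sample tool are hypothetical. The sketch assumes local references of the form `#/$defs/Name` and a `call_tool(name, arguments)` coroutine, such as the MCP session’s `call_tool` method.

```python
import asyncio


def inline_refs(schema: dict) -> dict:
    """Hypothetical helper: replace each #/$defs/ reference with its definition."""
    defs = schema.get("$defs", {})

    def resolve(node, path):
        if isinstance(node, list):
            return [resolve(item, path) for item in node]
        if not isinstance(node, dict):
            return node
        if "$ref" in node:
            ref = node["$ref"]
            if not ref.startswith("#/$defs/"):
                raise ValueError(f"unsupported reference: {ref}")
            name = ref.removeprefix("#/$defs/")
            if name in path:
                raise ValueError(f"recursive schema cannot be inlined: {name}")
            # Assumption: keys next to $ref are annotations, such as description,
            # so they can override the same keys in the definition.
            siblings = {k: v for k, v in node.items() if k != "$ref"}
            return {**resolve(defs[name], path | {name}), **resolve(siblings, path)}
        return {k: resolve(v, path) for k, v in node.items() if k != "$defs"}

    return resolve(schema, frozenset())


def wrap_tool(prefix: str, tool: dict, call_tool):
    """Hypothetical helper: return a prefixed declaration and its implementation."""
    declaration = {
        "type": "custom",
        "name": f"{prefix}_{tool['name']}",
        "description": tool.get("description") or tool["name"],
        "input_schema": inline_refs(tool["inputSchema"]),
    }

    async def run(arguments: dict):
        # The server knows only the original name.
        return await call_tool(tool["name"], arguments)

    return declaration, run


async def fake_call_tool(name: str, arguments: dict) -> str:
    """Stand-in for the MCP session."""
    return f"called {name}"


tool = {
    "name": "search",
    "description": "Search tickets.",
    "inputSchema": {
        "type": "object",
        "properties": {"filter": {"$ref": "#/$defs/Filter"}},
        "$defs": {"Filter": {"type": "string"}},
    },
}
declaration, run = wrap_tool("tickets", tool, fake_call_tool)
print(declaration["name"])  # tickets_search
print(asyncio.run(run({"filter": "open"})))  # called search
```

A recursive schema has no finite inlined form, so the sketch rejects it. Simplify such a schema by hand before you declare the tool.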

### Tool failures surface as error tool results

When the MCP server reports a tool error, the worker posts an error tool result the model can react to. MCP content with no tool result equivalent, such as audio blocks and resource links, also surfaces as an error.
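
The following sketch models these two error paths; it is not the SDK’s conversion code. The `to_tool_result` helper and its return shape are hypothetical, and it checks only for the two content types named above, audio blocks and resource links.

```python
# MCP content types with no tool result equivalent: audio blocks and resource links.
UNSUPPORTED = {"audio", "resource_link"}


def to_tool_result(mcp_result: dict) -> dict:
    """Hypothetical helper: decide whether an MCP result surfaces as an error."""
    blocks = mcp_result.get("content", [])
    unsupported = sorted({block["type"] for block in blocks} & UNSUPPORTED)
    if unsupported:
        # The call may have succeeded, but its content has no equivalent.
        message = f"unsupported MCP content: {', '.join(unsupported)}"
        return {"is_error": True, "content": [{"type": "text", "text": message}]}
    # Pass the server's own error flag through with its content.
    return {"is_error": bool(mcp_result.get("isError")), "content": blocks}


ok = to_tool_result({"content": [{"type": "text", "text": "done"}]})
failed = to_tool_result({"isError": True, "content": [{"type": "text", "text": "not found"}]})
audio = to_tool_result({"content": [{"type": "audio"}]})
print(ok["is_error"], failed["is_error"], audio["is_error"])  # False True True
```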

Set a timeout on the MCP client so that a hung call ends in an error result instead of stalling. See [A wrapped MCP tool call hangs](https://platform.claude.com/docs/en/managed-agents/self-hosted-sandboxes-operations#a-wrapped-mcp-tool-call-hangs) for what happens without one.
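
If you define a wrapper yourself, you can also put a deadline around each call. This minimal sketch uses `asyncio.wait_for` rather than the MCP client’s own setting. The `call_with_deadline` helper is hypothetical.

```python
import asyncio


async def call_with_deadline(call_tool, name: str, arguments: dict, seconds: float = 60.0):
    """Hypothetical helper: cancel the call and raise if it exceeds the deadline."""
    try:
        return await asyncio.wait_for(call_tool(name, arguments), timeout=seconds)
    except asyncio.TimeoutError:
        raise TimeoutError(
            f"MCP tool {name!r} did not respond within {seconds} seconds"
        ) from None


async def hung_call(name: str, arguments: dict) -> None:
    """Stand-in for a server that does not answer in time."""
    await asyncio.sleep(3600)


async def main() -> str:
    try:
        await call_with_deadline(hung_call, "search", {}, seconds=0.05)
    except TimeoutError as error:
        return str(error)
    return "completed"


message = asyncio.run(main())
print(message)  # MCP tool 'search' did not respond within 0.05 seconds
```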

### Wrap only servers you operate or trust

A wrapped tool’s name, description, and results enter the model’s context like any other tool’s. They are untrusted input that can influence what the agent does with its other tools, including `bash` on the worker host. Declare only the tools you intend the agent to use.
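
An explicit allowlist is one way to do that. In this sketch, `select_tools` and the tool names are hypothetical, and the listed tools are assumed to be objects with a `name` attribute, like the entries of `listed.tools` in the Python worker sample.

```python
from types import SimpleNamespace

# Hypothetical names: the tools you reviewed and intend the agent to use.
ALLOWED_TOOLS = {"get_order", "list_orders"}


def select_tools(listed: list, allowed: set[str]) -> list:
    """Hypothetical helper: keep only allowlisted tools, and fail if one is missing."""
    by_name = {tool.name: tool for tool in listed}
    missing = allowed - set(by_name)
    if missing:
        raise LookupError(f"server does not expose: {sorted(missing)}")
    return [by_name[name] for name in sorted(allowed)]


# Stand-ins for the tools an MCP server lists.
listed = [SimpleNamespace(name=n) for n in ("get_order", "delete_order", "list_orders")]
selected = select_tools(listed, ALLOWED_TOOLS)
print([tool.name for tool in selected])  # ['get_order', 'list_orders']
```

Applying the same allowlist where you declare the tools and in the worker keeps a tool the server adds later out of both until you review it. An allowlist limits which tools the agent sees; it does not make their descriptions or results trusted.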