---
title: Deploy self-hosted workers
url: https://platform.claude.com/docs/en/managed-agents/self-hosted-sandboxes-workers
description: Choose how self-hosted sandbox workers claim work and where sessions run, then run an always-on worker or trigger workers from webhooks.
featureMetadata:
  topic:
    title: Managed Agents
    url: https://platform.claude.com/docs/en/managed-agents/overview
  status: beta
  betaHeader: managed-agents-2026-04-01
  zdr:
    eligibility: not-eligible
    note: Not eligible for ZDR, except for self-hosted Managed Agents under Legacy ZDR. Sessions are stateful resources; transcripts persist until you delete them.
  supportedModels:
    - claude-fable-5-2
    - claude-mythos-5-2
    - claude-fable-5-1
    - claude-mythos-5-1
    - claude-fable-5
    - claude-mythos-5
    - claude-mythos-preview
    - claude-opus-5-6
    - claude-opus-5-5
    - claude-opus-5
    - claude-sonnet-5-6
    - claude-sonnet-5-5
    - claude-sonnet-5
    - claude-haiku-5-5
    - claude-haiku-4-5-20251001
    - claude-opus-4-8
    - claude-opus-4-7
    - claude-opus-4-6
    - claude-sonnet-4-6
    - claude-opus-4-5-20251101
  supportedPlatforms:
    Claude API: beta
    Claude Platform on AWS: beta
---

The [self-hosted sandboxes quickstart](https://platform.claude.com/docs/en/managed-agents/self-hosted-sandboxes#quickstart) starts one `ant` CLI worker that polls continuously and runs every session in one process. This page helps you choose a deployment pattern, then shows how to run always-on and webhook-triggered workers.

## Choose a deployment pattern

Deploying workers involves two choices: how the worker claims work and where each session runs.

**How the worker claims work:**

* **Always-on:** A long-running process polls the queue continuously. The process makes only outbound HTTPS requests, so you don’t expose an endpoint to Anthropic.
* **Webhook-triggered:** A handler wakes on `session.status_run_started` and starts polling. This avoids an idle poller, but requires a [webhook](https://platform.claude.com/docs/en/managed-agents/webhooks) endpoint that Anthropic can reach.

**Where each session runs:**

* **In process:** The worker that claims a session also runs its tool calls, in one shared working directory.
* **Sandbox per session:** A poller launches a fresh sandbox for each claimed session. Choose this for stronger isolation: a fresh filesystem, resource limits, or per-session network controls. See [Run one sandbox per session](https://platform.claude.com/docs/en/managed-agents/self-hosted-sandboxes-per-session), which also covers the Helm chart for Kubernetes.
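
The two choices are independent, as this minimal sketch suggests. Every name in it is hypothetical and none is part of the SDK: a `deque` stands in for the work queue, and a fresh temporary directory stands in for a sandbox.

```python
import tempfile
import time
from collections import deque
from collections.abc import Callable
from pathlib import Path

# Hypothetical: a placement maps a session ID to the directory where it runs.
Placement = Callable[[str], Path]


def in_process(shared_dir: Path) -> Placement:
    """Every session uses the same working directory."""
    return lambda session_id: shared_dir


def sandbox_per_session(root: Path) -> Placement:
    """Each session gets a new directory (a stand-in for a real sandbox)."""
    return lambda session_id: Path(tempfile.mkdtemp(prefix=f"{session_id}-", dir=root))


def claim_work(queue: deque, place: Placement, keep_polling: Callable[[], bool]) -> list[Path]:
    """Claim items until the queue is empty and keep_polling() returns False."""
    used: list[Path] = []
    while True:
        if queue:
            used.append(place(queue.popleft()))
        elif keep_polling():
            time.sleep(0.01)  # Always-on: wait briefly, then poll again.
        else:
            return used  # Webhook-triggered: exit once the queue is drained.


with tempfile.TemporaryDirectory() as tmp:
    root = Path(tmp)
    shared = claim_work(deque(["s1", "s2"]), in_process(root), lambda: False)
    isolated = claim_work(deque(["s1", "s2"]), sandbox_per_session(root), lambda: False)

print(len(set(shared)), len(set(isolated)))  # 1 2
```

In this model, an always-on worker passes a `keep_polling` function that returns `True` until shutdown. A separate directory is not real isolation: resource limits and network controls need an actual sandbox.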

The CLI and SDK workers support different combinations:

| Capability | `ant` CLI | SDK (Python, TypeScript, Go) |
| ----- | ----- | ----- |
| Always-on polling | Yes | Yes |
| Webhook-triggered | No | Yes |
| [Sandbox per session](https://platform.claude.com/docs/en/managed-agents/self-hosted-sandboxes-per-session) | Yes | Yes |
| [Memory stores](https://platform.claude.com/docs/en/managed-agents/self-hosted-sandboxes-memory) | Yes, with default sync settings | Yes, with configurable sync |
| [Custom tools](https://platform.claude.com/docs/en/managed-agents/self-hosted-sandboxes-custom-tools) | No | Yes |
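
One way to read the table is as a set check: a worker fits if it supports every capability you need. The capability keys and the `workers_for` helper in this sketch are hypothetical labels for the rows, not CLI flags or SDK options.

```python
# Hypothetical labels for the table rows; these are not CLI flags or SDK options.
CLI_CAPABILITIES = {"always_on", "sandbox_per_session", "memory_stores"}
SDK_CAPABILITIES = CLI_CAPABILITIES | {
    "webhook_triggered",
    "configurable_memory_sync",
    "custom_tools",
}
SUPPORT = {"ant CLI": CLI_CAPABILITIES, "SDK": SDK_CAPABILITIES}


def workers_for(required: set[str]) -> list[str]:
    """Return the workers whose capabilities cover every requirement."""
    return [name for name, capabilities in SUPPORT.items() if required <= capabilities]


print(workers_for({"always_on", "memory_stores"}))  # ['ant CLI', 'SDK']
print(workers_for({"always_on", "custom_tools"}))  # ['SDK']
```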

See [Self-hosted worker reference](https://platform.claude.com/docs/en/managed-agents/self-hosted-sandboxes-reference) for every CLI flag and SDK option.

For more control, call the [Environments Work endpoints](https://platform.claude.com/docs/en/api/beta/environments/work) directly and implement your own worker. Your worker must then do what the SDK workers do. Among other things, it:

* Acknowledges each work item, sends heartbeats, and downloads the agent’s skills.
* Runs only the tool calls that the session’s [permission policy](https://platform.claude.com/docs/en/managed-agents/permission-policies#see-how-each-call-was-evaluated) allows.
* Returns each result as a `user.tool_result` or `user.custom_tool_result` event.
* Stops the item at the end.

Use the worker’s source in the [Python SDK](https://github.com/anthropics/anthropic-sdk-python/tree/main/src/anthropic/lib/environments), the [TypeScript SDK](https://github.com/anthropics/anthropic-sdk-typescript/tree/main/src/lib/environments), or the [Go SDK](https://github.com/anthropics/anthropic-sdk-go/tree/main/lib/environments) as a reference.
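
The following minimal sketch puts those duties in order for a single work item. `WorkApi`, `ToolCall`, and `run_tool` are the sketch's own helpers. Map them to the real endpoints and payloads in the API reference.

```python
import asyncio
from collections.abc import AsyncIterator, Awaitable, Callable
from dataclasses import dataclass
from typing import Protocol


@dataclass
class ToolCall:
    """Hypothetical shape of a tool call after the permission policy is evaluated."""

    id: str
    allowed: bool
    custom: bool = False


class WorkApi(Protocol):
    """Hypothetical wrapper that you would write around the HTTP endpoints."""

    async def ack(self, work_id: str) -> None: ...
    async def heartbeat(self, work_id: str) -> None: ...
    async def download_skills(self, work_id: str) -> None: ...
    def tool_calls(self, work_id: str) -> AsyncIterator[ToolCall]: ...
    async def send_result(self, work_id: str, event_type: str, call: ToolCall, output: str) -> None: ...
    async def stop(self, work_id: str) -> None: ...


async def handle_work_item(
    api: WorkApi,
    work_id: str,
    run_tool: Callable[[ToolCall], Awaitable[str]],
    heartbeat_s: float,
) -> None:
    async def beat() -> None:
        while True:
            await asyncio.sleep(heartbeat_s)
            await api.heartbeat(work_id)

    await api.ack(work_id)
    # Heartbeats run in their own task so a slow tool call doesn't delay them.
    beater = asyncio.create_task(beat())
    try:
        await api.download_skills(work_id)
        async for call in api.tool_calls(work_id):
            if not call.allowed:
                continue  # Never run a call that the policy did not allow.
            output = await run_tool(call)
            kind = "user.custom_tool_result" if call.custom else "user.tool_result"
            await api.send_result(work_id, kind, call, output)
    finally:
        beater.cancel()
        await asyncio.gather(beater, return_exceptions=True)
        await api.stop(work_id)  # Runs on success, error, or cancellation.
```

The `finally` block stops the item even when a tool call raises an exception. The sketch ignores heartbeat failures, which a production worker would need to handle.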

If you use [Claude Models on Google Cloud (Anthropic managed)](https://platform.claude.com/docs/en/build-with-claude/claude-models-on-google-cloud/anthropic-managed), implement your own worker instead of using the CLI or SDK worker. For credentials, see [Worker authentication on cloud platforms](https://platform.claude.com/docs/en/managed-agents/self-hosted-sandboxes#worker-authentication-on-cloud-platforms).

## Run an always-on worker

These samples use `/workspace` as the worker’s working directory. The directory must exist before the worker starts. On a new host, create it and give the worker’s user write access, as in the “Start the worker” step of [Run your first session](https://platform.claude.com/docs/en/managed-agents/self-hosted-sandboxes#run-your-first-session).

On macOS, `mkdir` can’t create `/workspace`, because the root volume is read-only. Create `~/workspace` instead, as that step shows. In place of `/workspace`, use the full path that `echo ~/workspace` prints, because the SDK doesn’t expand `~`.
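
You can also expand the path in code before the worker starts. This is a small sketch that uses only the standard library; `prepare_workdir` is a hypothetical helper, not part of the SDK.

```python
import os
from pathlib import Path


def prepare_workdir(path: str) -> str:
    """Hypothetical helper: expand ~, create the directory, and check write access."""
    workdir = Path(path).expanduser().resolve()
    workdir.mkdir(parents=True, exist_ok=True)
    # Creating files in a directory needs both write and search (execute) permission.
    if not os.access(workdir, os.W_OK | os.X_OK):
        raise PermissionError(f"cannot write to {workdir}")
    return str(workdir)
```

Passing `workdir=prepare_workdir("~/workspace")` gives the worker an absolute path and fails at startup, rather than during a session, if the directory isn’t writable.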

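Start a worker that polls the queue continuously. It authenticates with the [environment key](https://platform.claude.com/docs/en/managed-agents/self-hosted-sandboxes#run-your-first-session) from the quickstart. The SDK samples read the key from `ANTHROPIC_ENVIRONMENT_KEY` and the environment ID from `ANTHROPIC_ENVIRONMENT_ID`: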

<CodeGroup exclude="shell:cURL, csharp, java, php, ruby">
  <CodeGroupItem language="cURL">
    A worker is a long-running process, not a single HTTP request. Run the `ant` CLI worker instead: `ant beta:worker poll --workdir /workspace`.
  </CodeGroupItem>

  ```bash CLI
  ant beta:worker poll --workdir /workspace
  ```

  ```python Python
  import asyncio
  import contextlib
  import os
  import signal
  from anthropic import AsyncAnthropic
  from anthropic.lib.environments import EnvironmentWorker


  async def main() -> None:
      environment_key = os.environ["ANTHROPIC_ENVIRONMENT_KEY"]
      environment_id = os.environ["ANTHROPIC_ENVIRONMENT_ID"]
      async with AsyncAnthropic(auth_token=environment_key) as client:
          worker = EnvironmentWorker(
              client,
              environment_id=environment_id,
              environment_key=environment_key,
              workdir="/workspace",
          )
          task = asyncio.create_task(worker.run())
          # Canceling the task, rather than killing the process, lets the worker stop its
          # in-flight work item and upload changed memory files before it exits.
          loop = asyncio.get_running_loop()
          for signum in (signal.SIGINT, signal.SIGTERM):
              loop.add_signal_handler(signum, task.cancel)
          with contextlib.suppress(asyncio.CancelledError):
              await task


  asyncio.run(main())
  ```

  ```typescript TypeScript
  import Anthropic from "@anthropic-ai/sdk";
  import { EnvironmentWorker } from "@anthropic-ai/sdk/helpers/beta/environments";

  const environmentKey = process.env.ANTHROPIC_ENVIRONMENT_KEY!;
  const environmentId = process.env.ANTHROPIC_ENVIRONMENT_ID!;
  const client = new Anthropic({ authToken: environmentKey });
  const controller = new AbortController();
  // Aborting on either signal lets the worker upload changed memory files and remove its
  // store directories before the process exits.
  process.once("SIGINT", () => controller.abort());
  process.once("SIGTERM", () => controller.abort());

  await new EnvironmentWorker({
    client,
    environmentId,
    environmentKey,
    workdir: "/workspace",
    signal: controller.signal
  }).run();
  ```

  <CodeGroupItem language="C#">
    The C# SDK does not have `EnvironmentWorker`. Run the `ant` CLI worker instead: `ant beta:worker poll --workdir /workspace`.
  </CodeGroupItem>

  ```go Go
  package main

  import (
  	"context"
  	"log"
  	"os"
  	"os/signal"
  	"syscall"

  	"github.com/anthropics/anthropic-sdk-go/v2"
  	"github.com/anthropics/anthropic-sdk-go/v2/lib/environments"
  	"github.com/anthropics/anthropic-sdk-go/v2/option"
  )

  func main() {
  	environmentKey := os.Getenv("ANTHROPIC_ENVIRONMENT_KEY")
  	environmentID := os.Getenv("ANTHROPIC_ENVIRONMENT_ID")

  	ctx, stop := signal.NotifyContext(context.Background(), os.Interrupt, syscall.SIGTERM)
  	defer stop()

  	client := anthropic.NewClient(option.WithAuthToken(environmentKey))

  	worker := environments.NewEnvironmentWorker(client, environments.EnvironmentWorkerOptions{
  		EnvironmentID:  environmentID,
  		EnvironmentKey: environmentKey,
  		Workdir:        "/workspace",
  	})
  	if err := worker.Run(ctx); err != nil {
  		log.Fatalf("worker: %v", err)
  	}
  }
  ```

  <CodeGroupItem language="Java">
    The Java SDK does not have `EnvironmentWorker`. Run the `ant` CLI worker instead: `ant beta:worker poll --workdir /workspace`.
  </CodeGroupItem>

  <CodeGroupItem language="PHP">
    The PHP SDK does not have `EnvironmentWorker`. Run the `ant` CLI worker instead: `ant beta:worker poll --workdir /workspace`.
  </CodeGroupItem>

  <CodeGroupItem language="Ruby">
    The Ruby SDK does not have `EnvironmentWorker`. Run the `ant` CLI worker instead: `ant beta:worker poll --workdir /workspace`.
  </CodeGroupItem>

  <CodeGroupItem language="Rust">
    The Rust SDK does not have `EnvironmentWorker`. Run the `ant` CLI worker instead: `ant beta:worker poll --workdir /workspace`.
  </CodeGroupItem>
</CodeGroup>
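
The SDK samples turn `SIGINT` and `SIGTERM` into a cancellation instead of exiting immediately. This sketch isolates why that matters in Python. `fake_worker` is a hypothetical stand-in for `worker.run()`, and a timer stands in for the signal.

```python
import asyncio
import contextlib

events: list[str] = []


async def fake_worker() -> None:
    """Hypothetical stand-in for worker.run()."""
    try:
        events.append("polling")
        await asyncio.Event().wait()  # Waits until the task is canceled.
    finally:
        await asyncio.sleep(0.01)  # Stands in for uploading changed memory files.
        events.append("cleaned up")


async def main() -> None:
    task = asyncio.create_task(fake_worker())
    # The timer plays the role of the SIGTERM handler.
    asyncio.get_running_loop().call_later(0.05, task.cancel)
    with contextlib.suppress(asyncio.CancelledError):
        await task  # Returns only after the finally block has finished.
    events.append("exiting")


asyncio.run(main())
print(events)  # ['polling', 'cleaned up', 'exiting']
```

A process can’t catch `SIGKILL`, so no cleanup runs in that case. If a supervisor manages the worker, give it a stop grace period long enough for cleanup to finish.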

## Trigger workers from webhooks

<Steps>
  <Step title="Subscribe to session webhooks">
    In the [Claude Console](https://platform.claude.com/settings/webhooks?workspace=default), define a webhook endpoint that listens for `session.status_run_started` events. See [Subscribe to webhooks](https://platform.claude.com/docs/en/managed-agents/webhooks) for details.
  </Step>

  <Step title="Export the webhook signing key">
    Along with the environment ID and key from [Run your first session](https://platform.claude.com/docs/en/managed-agents/self-hosted-sandboxes#run-your-first-session), export the webhook signing key on your handler host. The handler uses it to verify incoming payloads.

    ```bash
    export ANTHROPIC_WEBHOOK_SIGNING_KEY="whsec_..."
    ```
  </Step>

  <Step title="Implement the webhook handler">
    Start the worker when `session.status_run_started` fires. The handler drains the queue and passes each claimed work item to `handle_item()` in Python, `handleItem()` in TypeScript, or `HandleItem()` in Go. That method downloads skills, runs tool calls, posts results back, and returns.

    The samples use `/workspace` as the working directory. Before you start the handler, create that directory on the handler host. Make sure that the handler’s user can write to it, as in the “Start the worker” step of [Run your first session](https://platform.claude.com/docs/en/managed-agents/self-hosted-sandboxes#run-your-first-session).

    <CodeGroup exclude="shell, csharp, java, php, ruby">
      <CodeGroupItem language="cURL">
        This handler needs more logic than a single shell command. Use the Python, TypeScript, or Go SDK to run it.
      </CodeGroupItem>

      <CodeGroupItem language="CLI">
        This handler needs more logic than a single shell command. Use the Python, TypeScript, or Go SDK to run it.
      </CodeGroupItem>

      <CodeGroupItem>
        To verify webhook signatures, install the webhooks extra: `pip install "anthropic[webhooks]"`.

        ```python Python
        import asyncio
        import os
        import anthropic
        import standardwebhooks  # installed by the anthropic[webhooks] extra

        environment_key = os.environ["ANTHROPIC_ENVIRONMENT_KEY"]
        environment_id = os.environ["ANTHROPIC_ENVIRONMENT_ID"]
        client = anthropic.AsyncAnthropic(
            auth_token=environment_key,
        )
        # Canceled by shutdown() so an in-flight work item can upload changed memory files and
        # remove its store directories before the process exits.
        inflight: set[asyncio.Task[None]] = set()


        # Await this from the host's shutdown hook, such as an ASGI lifespan shutdown (the code after
        # `yield` in a FastAPI lifespan), which uvicorn runs on SIGTERM. uvicorn lets open requests
        # finish before that hook runs, so set --timeout-graceful-shutdown to bound the wait.
        async def shutdown() -> None:
            for task in inflight:
                task.cancel()
            await asyncio.gather(*inflight, return_exceptions=True)


        async def handle(raw: bytes, headers: dict[str, str]) -> tuple[dict[str, str], int]:
            try:
                event = client.beta.webhooks.unwrap(raw.decode(), headers=headers)
            except standardwebhooks.WebhookVerificationError:
                return {"error": "signature verification failed"}, 401
            if event.data.type != "session.status_run_started":
                return {"status": "ignored"}, 200
            task = asyncio.create_task(run_queued_work())
            inflight.add(task)
            task.add_done_callback(inflight.discard)
            try:
                # Shielded: a dropped or timed-out delivery must not cancel the item; shutdown() does.
                await asyncio.shield(task)
            except asyncio.CancelledError:
                return {"status": "shutting down"}, 503
            return {"status": "ok"}, 200


        async def run_queued_work() -> None:
            async for work in client.beta.environments.work.poller(
                environment_id=environment_id,
                environment_key=environment_key,
                block_ms=None,
                reclaim_older_than_ms=2000,
                drain=True,
                auto_stop=False,
            ):
                await client.beta.environments.work.worker(workdir="/workspace").handle_item(
                    work_id=work.id,
                    environment_id=environment_id,
                    session_id=work.data.id,
                    environment_key=environment_key,
                    # The per-session secret is what lets the worker mount the session's memory stores.
                    work_secret=work.secret,
                )
        ```
      </CodeGroupItem>

      ```typescript TypeScript
      import Anthropic from "@anthropic-ai/sdk";

      const environmentKey = process.env.ANTHROPIC_ENVIRONMENT_KEY!;
      const environmentId = process.env.ANTHROPIC_ENVIRONMENT_ID!;
      const client = new Anthropic({
        authToken: environmentKey
      });
      // Call shutdown.abort() from the host's SIGTERM/SIGINT handler, alongside closing the server,
      // then wait for in-flight handle() calls before exiting: the abort lets a running work item
      // upload changed memory files and remove its store directories first.
      export const shutdown = new AbortController();

      export async function handle(req: Request): Promise<Response> {
        // Never acknowledge a delivery whose work will not run here; a 503 makes the sender retry.
        if (shutdown.signal.aborted) {
          return Response.json({ status: "shutting down" }, { status: 503 });
        }
        const body = await req.text();
        let event;
        try {
          event = client.beta.webhooks.unwrap(body, { headers: Object.fromEntries(req.headers) });
        } catch {
          return new Response("signature verification failed", { status: 401 });
        }
        if (event.data.type !== "session.status_run_started") {
          return Response.json({ status: "ignored" });
        }

        for await (const work of client.beta.environments.work.poller({
          environmentId,
          environmentKey,
          blockMs: null,
          reclaimOlderThanMs: 2000,
          drain: true,
          autoStop: false,
          signal: shutdown.signal
        })) {
          await client.beta.environments.work.worker({ workdir: "/workspace" }).handleItem({
            workId: work.id,
            environmentId,
            sessionId: work.data.id,
            environmentKey,
            // The per-session secret is what lets the worker mount the session's memory stores.
            workSecret: work.secret ?? undefined,
            signal: shutdown.signal
          });
        }
        // The poller and handleItem return quietly on abort, so a drain cut short lands here.
        if (shutdown.signal.aborted) {
          return Response.json({ status: "shutting down" }, { status: 503 });
        }
        return Response.json({ status: "ok" });
      }
      ```

      <CodeGroupItem language="C#">
        The C# SDK does not have `EnvironmentWorker`. To handle work items from your own code, implement your own worker, as [Choose a deployment pattern](https://platform.claude.com/docs/en/managed-agents/self-hosted-sandboxes-workers#choose-a-deployment-pattern) describes.
      </CodeGroupItem>

      ```go Go
      package main

      import (
      	"context"
      	"encoding/json"
      	"errors"
      	"io"
      	"log/slog"
      	"net/http"
      	"os"
      	"os/signal"
      	"syscall"

      	"github.com/anthropics/anthropic-sdk-go/v2"
      	"github.com/anthropics/anthropic-sdk-go/v2/lib/environments"
      	"github.com/anthropics/anthropic-sdk-go/v2/option"
      	"github.com/anthropics/anthropic-sdk-go/v2/packages/param"
      )

      var (
      	environmentKey = os.Getenv("ANTHROPIC_ENVIRONMENT_KEY")
      	environmentID  = os.Getenv("ANTHROPIC_ENVIRONMENT_ID")
      	client         = anthropic.NewClient(
      		option.WithAuthToken(environmentKey),
      		option.WithWebhookKey(os.Getenv("ANTHROPIC_WEBHOOK_SIGNING_KEY")),
      	)
      	worker = environments.NewEnvironmentWorker(client, environments.EnvironmentWorkerOptions{
      		Workdir: "/workspace",
      	})
      	// Canceled on SIGINT or SIGTERM (set in main) so an in-flight work item can
      	// upload changed memory files and remove its store directories before exit.
      	shutdown context.Context
      )

      func handle(w http.ResponseWriter, r *http.Request) {
      	body, err := io.ReadAll(r.Body)
      	if err != nil {
      		http.Error(w, "bad request", http.StatusBadRequest)
      		return
      	}
      	event, err := client.Beta.Webhooks.Unwrap(body, r.Header)
      	if err != nil {
      		http.Error(w, "signature verification failed", http.StatusUnauthorized)
      		return
      	}
      	if event.Data.Type != "session.status_run_started" {
      		json.NewEncoder(w).Encode(map[string]string{"status": "ignored"})
      		return
      	}

      	// The Go SDK does not provide a RunOne convenience: drain pending items
      	// with WorkPoller and run each one with HandleItem.
      	// Detach from r.Context(): the session can outlive the webhook delivery timeout.
      	// The process-wide shutdown context still ends the item cleanly on SIGTERM.
      	ctx := shutdown
      	poller := environments.NewWorkPoller(ctx, client, environments.WorkPollerOptions{
      		EnvironmentID:      environmentID,
      		EnvironmentKey:     environmentKey,
      		BlockMs:            param.Null[int64](),
      		ReclaimOlderThanMs: param.NewOpt[int64](2000),
      		Drain:              true,
      		AutoStop:           param.NewOpt(false),
      	})
      	defer poller.Close()
      	for poller.Next() {
      		item := poller.Current()
      		if err := worker.HandleItem(ctx, environments.HandleItemOptions{
      			WorkID:         item.ID,
      			EnvironmentID:  item.EnvironmentID,
      			SessionID:      item.Data.ID,
      			EnvironmentKey: environmentKey,
      			// The per-session secret is what lets the worker mount the session's memory stores.
      			WorkSecret: item.Secret,
      		}); err != nil {
      			slog.Error("handle work item", "work_id", item.ID, "err", err)
      			http.Error(w, "internal error", http.StatusInternalServerError)
      			return
      		}
      	}
      	if err := poller.Err(); err != nil {
      		slog.Error("poll work queue", "err", err)
      		http.Error(w, "internal error", http.StatusInternalServerError)
      		return
      	}
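      	// If shutdown cut the drain short, return 503 so the sender retries the delivery.
      	if ctx.Err() != nil {
      		http.Error(w, "shutting down", http.StatusServiceUnavailable)
      		return
      	}
      	json.NewEncoder(w).Encode(map[string]string{"status": "ok"})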
      }

      func main() {
      	ctx, stop := signal.NotifyContext(context.Background(), os.Interrupt, syscall.SIGTERM)
      	defer stop()
      	shutdown = ctx

      	server := &http.Server{Addr: ":8080"}
      	http.HandleFunc("POST /webhook", handle)
      	go func() {
      		if err := server.ListenAndServe(); err != nil && !errors.Is(err, http.ErrServerClosed) {
      			slog.Error("http server", "err", err)
      			os.Exit(1)
      		}
      	}()
      	// On a signal, stop accepting deliveries and return only after in-flight
      	// handlers, and therefore their work items' memory teardown, have finished.
      	<-ctx.Done()
      	if err := server.Shutdown(context.Background()); err != nil {
      		slog.Error("http shutdown", "err", err)
      	}
      }
      ```

      <CodeGroupItem language="Java">
        The Java SDK does not have `EnvironmentWorker`. To handle work items from your own code, implement your own worker, as [Choose a deployment pattern](https://platform.claude.com/docs/en/managed-agents/self-hosted-sandboxes-workers#choose-a-deployment-pattern) describes.
      </CodeGroupItem>

      <CodeGroupItem language="PHP">
        The PHP SDK does not have `EnvironmentWorker`. To handle work items from your own code, implement your own worker, as [Choose a deployment pattern](https://platform.claude.com/docs/en/managed-agents/self-hosted-sandboxes-workers#choose-a-deployment-pattern) describes.
      </CodeGroupItem>

      <CodeGroupItem language="Ruby">
        The Ruby SDK does not have `EnvironmentWorker`. To handle work items from your own code, implement your own worker, as [Choose a deployment pattern](https://platform.claude.com/docs/en/managed-agents/self-hosted-sandboxes-workers#choose-a-deployment-pattern) describes.
      </CodeGroupItem>

      <CodeGroupItem language="Rust">
        The Rust SDK does not have `EnvironmentWorker`. To handle work items from your own code, implement your own worker, as [Choose a deployment pattern](https://platform.claude.com/docs/en/managed-agents/self-hosted-sandboxes-workers#choose-a-deployment-pattern) describes.
      </CodeGroupItem>
    </CodeGroup>

    To mount memory stores, `handle_item()` (TypeScript: `handleItem()`; Go: `HandleItem()`) needs the work item’s secret. A worker that polls with `run()` (Go: `Run()`) already has the secret. This handler claims each item itself, so it passes the secret in the `work_secret` argument (TypeScript: `workSecret`; Go: `WorkSecret`). See [Forward the work item’s secret](https://platform.claude.com/docs/en/managed-agents/self-hosted-sandboxes-per-session#forward-the-work-items-secret).
  </Step>
</Steps>
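
To exercise signature verification locally, you can sign a test delivery yourself. This sketch assumes that deliveries follow the Standard Webhooks HMAC-SHA256 scheme, which the `standardwebhooks` import in the Python sample suggests. The `sign_delivery` helper, the test key, the message ID, and the payload are hypothetical.

```python
import base64
import hashlib
import hmac
import json
import time


def sign_delivery(secret: str, msg_id: str, timestamp: int, body: str) -> dict[str, str]:
    """Hypothetical helper: build headers, assuming the Standard Webhooks scheme."""
    # The part after the whsec_ prefix is the base64-encoded HMAC key.
    key = base64.b64decode(secret.removeprefix("whsec_"))
    signed_content = f"{msg_id}.{timestamp}.{body}".encode()
    digest = hmac.new(key, signed_content, hashlib.sha256).digest()
    return {
        "webhook-id": msg_id,
        "webhook-timestamp": str(timestamp),
        "webhook-signature": "v1," + base64.b64encode(digest).decode(),
    }


# Placeholder key and payload for local testing only; real events carry more fields.
secret = "whsec_" + base64.b64encode(b"local-test-key").decode()
body = json.dumps({"data": {"type": "example.placeholder"}})
headers = sign_delivery(secret, "msg_test", int(time.time()), body)
print(headers)
```

The signature covers the exact body, which is why the handlers verify the raw request body instead of re-serialized JSON. If the handler uses the same key, changing the body after signing should produce a 401 response.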

The webhook handler runs every claimed item in one process, and items from separate webhook deliveries can run at the same time. Those sessions share one filesystem, including `/workspace` and `/mnt/memory`. If your sessions attach the same memory store, see [Isolate sessions that share a store](https://platform.claude.com/docs/en/managed-agents/self-hosted-sandboxes-memory#isolate-sessions-that-share-a-store).
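
One possible way to keep deliveries from overlapping is to hold a lock around the queue drain. This sketch measures the effect with a simulated `run_queued_work`; the lock is an assumption for illustration, not an SDK feature.

```python
import asyncio


async def peak_concurrency(deliveries: int, serialize: bool) -> int:
    """Return the largest number of simulated drains that ran at once."""
    lock = asyncio.Lock()  # Hypothetical addition to the handler.
    active = peak = 0

    async def run_queued_work() -> None:
        nonlocal active, peak
        active += 1
        peak = max(peak, active)
        await asyncio.sleep(0.01)  # Stands in for running claimed items.
        active -= 1

    async def on_delivery() -> None:
        if serialize:
            async with lock:
                await run_queued_work()
        else:
            await run_queued_work()

    await asyncio.gather(*(on_delivery() for _ in range(deliveries)))
    return peak


print(asyncio.run(peak_concurrency(3, serialize=False)))  # 3
print(asyncio.run(peak_concurrency(3, serialize=True)))  # 1
```

The lock covers only one process, and a long session delays the sessions behind it. It also doesn’t isolate anything: files that one session leaves in `/workspace` remain visible to the next.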

## Next steps

<CardGroup cols={2}>
  <Card title="Run one sandbox per session" icon="cube" href="https://platform.claude.com/docs/en/managed-agents/self-hosted-sandboxes-per-session">
    Launch sandboxes with the Helm chart on Kubernetes, a spawn script, or the SDK poller.
  </Card>

  <Card title="Monitor and troubleshoot self-hosted workers" icon="lightning" href="https://platform.claude.com/docs/en/managed-agents/self-hosted-sandboxes-operations">
    Read queue depth, stop sessions and workers cleanly, and fix common failures.
  </Card>

  <Card title="Security model" icon="lock" href="https://platform.claude.com/docs/en/managed-agents/self-hosted-sandboxes-security">
    Review the shared responsibility model for self-hosted sandbox environments.
  </Card>
</CardGroup>

## Availability

Prebuilt self-hosted workers are in beta on every model.

### API support

#### Claude API, [Claude Platform on AWS](https://platform.claude.com/docs/en/build-with-claude/claude-platform-on-aws)

| API | Status | Models |
| ----- | ----- | ----- |
| [Managed Agents](https://platform.claude.com/docs/en/managed-agents/overview) | Beta | [All models](https://platform.claude.com/docs/en/models/overview) |

### Required beta headers

[Beta headers overview](https://platform.claude.com/docs/en/api/beta-headers)

Beta headers allow you to access experimental features and new model capabilities before they become part of the standard API.

* `managed-agents-2026-04-01`

### Data handling

[Data handling overview](https://platform.claude.com/docs/en/manage-claude/api-and-data-retention#feature-eligibility)

| Item | Zero data retention | HIPAA |
| ----- | ----- | ----- |
| Status | Not eligible | Not eligible |
| Details | Not eligible for ZDR, except for self-hosted Managed Agents under Legacy ZDR. Sessions are stateful resources; transcripts persist until you delete them. [Learn more](https://platform.claude.com/docs/en/managed-agents/self-hosted-data-and-access#how-long-data-is-kept) | Not eligible for HIPAA. Applies to all Managed Agents sub-features. |

Applicable endpoints:

* `/v1/agents`
* `/v1/sessions`
* `/v1/environments`