---
title: Memory stores in self-hosted sandboxes
url: https://platform.claude.com/docs/en/managed-agents/self-hosted-sandboxes-memory
description: "Attach memory stores to Claude Managed Agents sessions that run in self-hosted sandboxes: prepare the host, configure sync, and handle read-only stores and conflicts."
featureMetadata:
  topic:
    title: Managed Agents
    url: https://platform.claude.com/docs/en/managed-agents/overview
  status: beta
  betaHeader: managed-agents-2026-04-01
  zdr:
    eligibility: not-eligible
    note: Not eligible for ZDR, except for self-hosted Managed Agents under Legacy ZDR. Sessions are stateful resources; transcripts persist until you delete them.
  supportedModels:
    - claude-fable-5-2
    - claude-mythos-5-2
    - claude-fable-5-1
    - claude-mythos-5-1
    - claude-fable-5
    - claude-mythos-5
    - claude-mythos-preview
    - claude-opus-5-6
    - claude-opus-5-5
    - claude-opus-5
    - claude-sonnet-5-6
    - claude-sonnet-5-5
    - claude-sonnet-5
    - claude-haiku-5-5
    - claude-haiku-4-5-20251001
    - claude-opus-4-8
    - claude-opus-4-7
    - claude-opus-4-6
    - claude-sonnet-4-6
    - claude-opus-4-5-20251101
  supportedPlatforms:
    Claude API: beta
---

Sessions on a self-hosted environment attach [memory stores](https://platform.claude.com/docs/en/managed-agents/memory) exactly as sessions on cloud environments do. List them in `resources` (csharp, go: `Resources`) when you create the session, as shown in [Attach a memory store to a session](https://platform.claude.com/docs/en/managed-agents/memory#attach-a-memory-store-to-a-session). A session accepts up to 8 memory stores.

The difference is who materializes the store. On a self-hosted environment your worker, rather than Anthropic’s infrastructure, downloads each store into the sandbox and syncs the agent’s changes back.

## Requirements

* **A worker that mounts memory stores:** Use `ant` CLI 1.33.0 or later, or `EnvironmentWorker` from the Python, TypeScript, or Go SDK.
* **A POSIX filesystem:** Windows hosts are not supported, because the worker requires `O_NOFOLLOW` when it opens memory files. Anthropic recommends a case-sensitive filesystem, so that memory paths that differ only in case do not collide. macOS volumes are case-insensitive by default, so such paths collide there.
* **A writable `/mnt/memory` directory:** See [Prepare the host](https://platform.claude.com/docs/en/managed-agents/self-hosted-sandboxes-memory#prepare-the-host). On macOS, see [Prepare a macOS host](https://platform.claude.com/docs/en/managed-agents/self-hosted-sandboxes-memory#prepare-a-macos-host).
* **The work item’s secret:** If your own code launches the worker, [forward the work item’s secret](https://platform.claude.com/docs/en/managed-agents/self-hosted-sandboxes-per-session#forward-the-work-items-secret) to it.
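
You can check the filesystem requirements before you deploy a worker. The following is a minimal sketch that uses only the Python standard library. The helper names are hypothetical, and the sketch assumes that the directory you probe is on the same filesystem as your store directories.

```python
import os
import tempfile


def has_o_nofollow() -> bool:
    # Hypothetical helper. Python defines os.O_NOFOLLOW only where the platform does.
    return hasattr(os, "O_NOFOLLOW")


def is_case_sensitive(directory: str) -> bool:
    # Hypothetical helper. Create a lowercase file, then look it up in uppercase.
    # The scratch directory is removed when the block exits.
    with tempfile.TemporaryDirectory(dir=directory) as scratch:
        with open(os.path.join(scratch, "probe"), "w"):
            pass
        return not os.path.exists(os.path.join(scratch, "PROBE"))


if __name__ == "__main__":
    # Fall back to the temp directory if the host isn't prepared yet.
    target = "/mnt/memory" if os.path.isdir("/mnt/memory") else tempfile.gettempdir()
    print("O_NOFOLLOW available:", has_o_nofollow())
    print(f"{target} is case-sensitive:", is_case_sensitive(target))
```

Case sensitivity is a property of the volume, so a result for the temp directory might not hold for `/mnt/memory`.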

## Prepare the host

On macOS, skip the next command and follow [Prepare a macOS host](https://platform.claude.com/docs/en/managed-agents/self-hosted-sandboxes-memory#prepare-a-macos-host) instead.

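Before you start the worker, create the parent directory and make it writable by the user the worker runs as. `$USER` is your own username. If the worker runs as another user, replace `"$USER"` with that user’s name: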

```bash
sudo mkdir -p /mnt/memory && sudo chown "$USER" /mnt/memory
```

Don’t create any store’s directory yourself. The worker creates each store’s `mount_path` (java, php: `mountPath`; csharp, go: `MountPath`) directory, such as `/mnt/memory/user-preferences`, when it claims a session. It removes the directory when it finishes with that session. If anything already exists at that path, even an empty directory, the worker fails the work item.
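
Both conditions, a writable parent and a free mount path, can be checked before the worker starts. This is a minimal sketch, assuming you run it as the worker’s user and already know the mount paths of the stores you expect. The `preflight` helper is hypothetical and is not part of the SDK.

```python
import os


def preflight(parent: str, mount_paths: list[str]) -> list[str]:
    """Hypothetical helper: list host problems that would block a mount."""
    problems = []
    if not os.path.isdir(parent):
        problems.append(f"{parent} is missing or is not a directory")
    elif not os.access(parent, os.W_OK | os.X_OK):
        # Creating an entry needs write and search permission on the parent.
        problems.append(f"{parent} is not writable by this user")
    for path in mount_paths:
        # lexists is also true for empty directories and broken symbolic links.
        if os.path.lexists(path):
            problems.append(f"{path} already exists")
    return problems


if __name__ == "__main__":
    for problem in preflight("/mnt/memory", ["/mnt/memory/user-preferences"]):
        print(problem)
```

Run the check while no session is active, because a running session’s directory also counts as an existing path.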

In the [sandbox-per-session pattern](https://platform.claude.com/docs/en/managed-agents/self-hosted-sandboxes-per-session), the sandbox image needs a writable `/mnt/memory`. You don’t need to bind-mount the memory directories to the host, because the store holds the lasting copy of every memory.

### Prepare a macOS host

On macOS, the root volume is read-only, so `mkdir` can’t create `/mnt`. Instead, create `/System/Volumes/Data/mnt/memory` on the data volume, which is writable. Then add a line to `/etc/synthetic.conf`, so that macOS creates `/mnt` as a symbolic link to `/System/Volumes/Data/mnt`. These steps need administrator rights.

Without this setup, the worker can’t create a store’s directory, so it fails the work item. The session then stays idle with no error event. See [Memory stores fail to mount or sync](https://platform.claude.com/docs/en/managed-agents/self-hosted-sandboxes-operations#memory-stores-fail-to-mount).

<Steps>
  <Step title="Create the directory on the data volume">
    Create the `memory` directory and make the worker’s user its owner. `$USER` is your own username. If the worker runs as another user, replace `"$USER"` with that user’s name.

    ```bash
    sudo mkdir -p /System/Volumes/Data/mnt/memory && sudo chown "$USER" /System/Volumes/Data/mnt/memory
    ```

    This location is only one option. If you use another, change the path in the `synthetic.conf` line to match. Anthropic has tested only `/System/Volumes/Data/mnt`.
  </Step>

  <Step title="Add a line to synthetic.conf">
    Run `cat -et /etc/synthetic.conf`, which shows each tab as `^I` and each line end as `$`.

    * If a line reads `mnt^ISystem/Volumes/Data/mnt$`, this step is already done. Go to the next step.
    * If another line starts with `mnt`, stop. Something else on this Mac already defines `/mnt`.
    * If the last line doesn’t end with `$`, run `echo | sudo tee -a /etc/synthetic.conf` to end it. Then, add the line.
    * If it prints nothing or reports `No such file or directory`, add the line. The following command creates the file if it’s missing.
    * Otherwise, add the line.

    To add the line, run this command. Run it only once, because each run appends another line.

    ```bash
    printf 'mnt\tSystem/Volumes/Data/mnt\n' | sudo tee -a /etc/synthetic.conf
    ```

    The command prints the line that it adds. The line maps the name `mnt` to the directory that holds `memory`. The file needs a tab between the two columns, which `\t` writes.
  </Step>

  <Step title="Create the link">
    Run `apfs.util` with the `-t` option. It creates the link from the line you added, without a restart.

    ```bash
    sudo /System/Library/Filesystems/apfs.fs/Contents/Resources/apfs.util -t
    ```
  </Step>

  <Step title="Check the result">
    List `/mnt` and `/mnt/memory`.

    ```bash
    ls -ld /mnt /mnt/memory
    ```

    The first line ends with `/mnt -> System/Volumes/Data/mnt`. The second line shows the worker’s user as the owner of `/mnt/memory`. You can now start the worker.
  </Step>
</Steps>

Anthropic has tested this setup on macOS 26.7.1 with the `ant` CLI worker.
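
If you prepare several Macs, you can script the `synthetic.conf` checks. The following sketch only reads the file and reports which case applies. The `next_action` helper and its return values are hypothetical, and the sketch assumes the `/System/Volumes/Data/mnt` location.

```python
from pathlib import Path

# Assumes the /System/Volumes/Data/mnt location. The columns are tab-separated.
EXPECTED = "mnt\tSystem/Volumes/Data/mnt\n"


def next_action(text: str) -> str:
    """Hypothetical helper: map the contents of synthetic.conf to a next step."""
    lines = text.splitlines(keepends=True)
    if EXPECTED in lines:
        return "done"
    # Any other line that starts with "mnt" needs a person to look at it.
    if any(line.startswith("mnt") for line in lines):
        return "stop"
    if text and not text.endswith("\n"):
        return "end the last line, then add"
    return "add"


if __name__ == "__main__":
    try:
        contents = Path("/etc/synthetic.conf").read_text()
    except FileNotFoundError:
        contents = ""  # A missing file is handled like an empty one.
    print(next_action(contents))
```

The check for the expected line comes first, so running the script again after setup reports `done` instead of suggesting a duplicate line.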

### Isolate sessions that share a store

Two sessions cannot mount the same store on one filesystem at the same time, because both need the same path. To run sessions that share a store side by side, give each session its own filesystem. A sandbox for each session does this automatically, and one host can run many such sandboxes. See [Run one sandbox per session](https://platform.claude.com/docs/en/managed-agents/self-hosted-sandboxes-per-session).
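
To see which sessions need separate filesystems, compare their mount paths. This is a minimal sketch, assuming you already have each session’s mount paths. The `clashes` helper, the session names, and every path other than `user-preferences` are hypothetical.

```python
from itertools import combinations


def clashes(sessions: dict[str, set[str]]) -> list[tuple[str, str]]:
    """Hypothetical helper: pairs of sessions that need the same mount path."""
    return [
        (first, second)
        for first, second in combinations(sorted(sessions), 2)
        if sessions[first] & sessions[second]
    ]


# Hypothetical sessions and the mount paths of their attached stores.
sessions = {
    "session-a": {"/mnt/memory/user-preferences"},
    "session-b": {"/mnt/memory/user-preferences", "/mnt/memory/team-notes"},
    "session-c": {"/mnt/memory/project-log"},
}
print(clashes(sessions))  # [('session-a', 'session-b')]
```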

## How the worker handles memory

When the worker claims a work item whose session has memory stores attached, it:

1. **Downloads each store to its `mount_path` (java, php: `mountPath`; csharp, go: `MountPath`).** This is the same directory under `/mnt/memory/` that cloud sessions use, and the session’s system prompt describes it to the agent. For example, a store named “User Preferences” lands at `/mnt/memory/user-preferences/`.
2. **Opens those directories to the file tools.** The agent works on memories with the same file tools it uses in the working directory.
3. **Syncs after tool calls.** The worker syncs after a tool call if the [sync interval](https://platform.claude.com/docs/en/managed-agents/self-hosted-sandboxes-memory#sync-interval) (15 seconds by default) has passed since its last sync. Each sync writes changed memories from the store to disk and uploads files that the agent changed.
4. **Runs a final sync when the session ends or stays idle for the worker’s idle limit.** The final sync can take up to 60 seconds. Changes not uploaded by then are lost. The worker then removes the directories it created.

The idle limit is 60 seconds by default. [When the worker finishes with a session](https://platform.claude.com/docs/en/managed-agents/self-hosted-sandboxes-reference#when-the-worker-finishes-with-a-session) says what the limit covers and how to change it.

The agent’s `write` and `edit` tools change only the local copy. The worker uploads those changes at its next sync. An SDK worker also uploads them when the session goes idle.

Paths under `/mnt/memory/` outside the store directories are not scratch space. The worker’s file tools refuse to write to them. Anything that a shell command writes there is never synced to a store.
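
If you serve a custom tool that writes files in the sandbox, you might want a similar path check. The following is a minimal sketch, not the worker’s own check. The `classify` helper and its labels are hypothetical, and it assumes absolute paths that contain no symbolic links.

```python
import posixpath
from pathlib import PurePosixPath

MEMORY_ROOT = PurePosixPath("/mnt/memory")


def classify(path: str, mount_paths: list[str]) -> str:
    """Hypothetical helper: say where a path falls relative to the stores."""
    # normpath collapses ".." textually. Assumes no symbolic links in the path.
    target = PurePosixPath(posixpath.normpath(path))
    if any(target.is_relative_to(mount) for mount in mount_paths):
        return "store"
    if target.is_relative_to(MEMORY_ROOT):
        return "unsynced"  # Under /mnt/memory/ but outside every store directory.
    return "outside"


mounts = ["/mnt/memory/user-preferences"]
print(classify("/mnt/memory/user-preferences/style.md", mounts))  # store
print(classify("/mnt/memory/scratch.txt", mounts))  # unsynced
print(classify("/workspace/notes.md", mounts))  # outside
```

Comparing path components instead of string prefixes keeps a sibling such as `/mnt/memory/user-preferences-old` from counting as part of the store.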

[Memory versions](https://platform.claude.com/docs/en/managed-agents/memory#audit-memory-changes), redaction, and viewing or editing memories in the Claude Console work as they do for cloud sessions. The agent’s memory reads and writes appear in the [event stream](https://platform.claude.com/docs/en/managed-agents/events-and-streaming) as ordinary tool events.

Each store directory contains a marker file named `.anthropic-memory-store` that ties the directory to its store. Leave it in place. If the marker is missing or altered and the directory still holds files, the worker doesn’t sync the directory. It also doesn’t remove the directory when it finishes with the session, so the next work item that needs that path fails until you remove the directory.

<Warning>
  If you stop a worker gracefully during a session or [stop the session’s work item](https://platform.claude.com/docs/en/managed-agents/self-hosted-sandboxes-operations#stop-a-session-gracefully), the worker still uploads new and changed files and removes the store directories. It sends no deletions, so a memory that the agent deleted stays in the store unless an earlier sync already removed it. A worker that is killed rather than stopped runs no teardown, so unsynced edits are lost and the store directories stay behind. See [Stop workers gracefully](https://platform.claude.com/docs/en/managed-agents/self-hosted-sandboxes-operations#stop-workers-gracefully).
</Warning>
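
To find directories that a worker left behind, you can list what remains under `/mnt/memory`. This is a minimal sketch, assuming no worker is running on the filesystem. The `leftovers` helper is hypothetical. It checks only that the marker file exists and can’t tell whether the marker was altered.

```python
from pathlib import Path

MARKER = ".anthropic-memory-store"


def leftovers(root: Path) -> dict[str, bool]:
    """Hypothetical helper: map each directory under root to whether it has a marker."""
    if not root.is_dir():
        return {}
    return {
        entry.name: (entry / MARKER).is_file()
        for entry in sorted(root.iterdir())
        if entry.is_dir()
    }


if __name__ == "__main__":
    # Assumes no worker is running, so every directory found is a leftover.
    for name, has_marker in leftovers(Path("/mnt/memory")).items():
        print(name, "marker present" if has_marker else "marker missing")
```

The sketch reports and doesn’t delete, so you can look at the files before you remove a directory.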

## Configure sync

Two `EnvironmentWorker` options control memory behavior. Set them wherever you construct the worker, including in a webhook handler. The `ant` CLI worker always uses the defaults.

### Sync interval

`memory_sync_interval` (typescript: `memorySyncIntervalMs`; go: `MemorySyncInterval`) sets the shortest time between two syncs while the session runs.

| Setting | Value |
| ----- | ----- |
| Default | 15 seconds |
| Minimum | 5 seconds |
| Example (10 seconds) | `10` (typescript: `10_000`; go: `10 * time.Second`) |
| Disable memory support | `None` (typescript: `null`; go: `-1`) |

The worker doesn’t sync on a timer. It checks the interval after each call to a tool that runs in your sandbox, such as `bash`, `read`, or a custom tool. The call doesn’t have to touch memory. When the session goes idle, an SDK worker also uploads changed files immediately, but it doesn’t download or delete anything. Without tool calls, nothing else syncs until the [final sync](https://platform.claude.com/docs/en/managed-agents/self-hosted-sandboxes-memory#how-the-worker-handles-memory). A change in one session reaches another running session only after both have synced, so the delay has no fixed length.

A shorter interval narrows the window in which another session sees stale memories, at the cost of more memory store requests.
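
The following sketch models how tool calls and the interval together decide when a sync happens. It is an illustration, not the worker’s code, and `sync_times` is a hypothetical name. Times are in seconds, counted from a sync at time 0. It leaves out the idle upload and the final sync.

```python
def sync_times(tool_call_times: list[float], interval: float = 15) -> list[float]:
    """Hypothetical model: the times, in seconds, at which a sync runs."""
    last_sync = 0.0  # Times are counted from a sync at time 0.
    syncs = []
    for finished_at in tool_call_times:
        # The interval is checked only after a tool call, never on a timer.
        if finished_at - last_sync >= interval:
            syncs.append(finished_at)
            last_sync = finished_at
    return syncs


calls = [4, 12, 16, 20, 95]  # Example tool call times.
print(sync_times(calls))  # [16, 95]
print(sync_times(calls, interval=5))  # [12, 20, 95]
```

In this model, a change made by the call at 20 seconds waits until 95 seconds under the default interval, because no tool call happens in between.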

Disable memory support only on workers whose sessions attach no memory stores. A disabled worker neither downloads nor syncs stores, so a session with stores attached runs without them even though its system prompt still describes them.

While memory support is enabled, the worker needs the work item’s `secret` (csharp, go: `Secret`) for any session with attached stores. If the work item arrives without one, it fails rather than running without memory. See [Memory stores fail to mount or sync](https://platform.claude.com/docs/en/managed-agents/self-hosted-sandboxes-operations#memory-stores-fail-to-mount).
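
These rules can be summarized as a short decision function. This is a sketch of the memory-related outcome only, with a hypothetical `memory_outcome` helper. It assumes the host is prepared and nothing else makes the work item fail.

```python
def memory_outcome(memory_enabled: bool, has_stores: bool, has_secret: bool) -> str:
    """Hypothetical summary. Assumes the host is otherwise set up correctly."""
    if not has_stores:
        return "nothing to mount"
    if not memory_enabled:
        # The system prompt still describes the stores to the agent.
        return "runs without its stores"
    if not has_secret:
        return "work item fails"
    return "runs with its stores"


print(memory_outcome(False, True, True))  # runs without its stores
print(memory_outcome(True, True, False))  # work item fails
```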

### Deletions

`memory_sync_deletions` (typescript: `memorySyncDeletions`; go: `MemorySyncDeletions`) sets whether a file the agent deletes locally is also deleted from the store. Uploads and downloads are unaffected.

| Value | Behavior |
| ----- | ----- |
| `"enabled"` (go: `environments.MemorySyncDeletionsEnabled`) (default) | Deletes the memory from the store once a later sync confirms the file is still gone. |
| `"log_only"` (go: `environments.MemorySyncDeletionsLogOnly`) | Runs the same checks but only logs what it would have deleted. Use it to review those deletions before you switch to the enabled mode. |
| `"disabled"` (go: `environments.MemorySyncDeletionsDisabled`) | Never deletes from the store. |
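
The three modes can be modeled as one confirmation check with different effects. This is a minimal sketch, not the worker’s code. The `deletions_at_sync` helper and the file names are hypothetical, and a deleted file counts as confirmed once a later sync finds it still gone.

```python
def deletions_at_sync(
    mode: str, missing_before: set[str], missing_now: set[str]
) -> tuple[list[str], list[str]]:
    """Hypothetical model: return (deleted from the store, logged only)."""
    # Deleted earlier and still gone at this later sync means confirmed.
    confirmed = sorted(missing_before & missing_now)
    if mode == "enabled":
        return confirmed, []
    if mode == "log_only":
        return [], confirmed
    if mode == "disabled":
        return [], []
    raise ValueError(f"unknown mode: {mode}")


# draft.md came back, and todo.md is missing for the first time.
before, now = {"old.md", "draft.md"}, {"old.md", "todo.md"}
print(deletions_at_sync("enabled", before, now))  # (['old.md'], [])
print(deletions_at_sync("log_only", before, now))  # ([], ['old.md'])
```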

The following sample configures a worker that syncs at most once every 10 seconds and only logs the deletions it would have made. It uses `/workspace` as the working directory, which must exist before the worker starts. [Run an always-on worker](https://platform.claude.com/docs/en/managed-agents/self-hosted-sandboxes-workers#run-an-always-on-worker) says how to create the directory and what to use on macOS.

<CodeGroup exclude="shell, csharp, java, php, ruby">
  <CodeGroupItem language="cURL">
    A worker is a long-running process, not a single HTTP request. To change the sync settings, use `EnvironmentWorker` in the Python, TypeScript, or Go SDK.
  </CodeGroupItem>

  <CodeGroupItem language="CLI">
    The `ant` CLI worker always uses the default sync settings. To change them, use `EnvironmentWorker` in the Python, TypeScript, or Go SDK.
  </CodeGroupItem>

  ```python Python
  import asyncio
  import contextlib
  import os
  import signal
  from anthropic import AsyncAnthropic
  from anthropic.lib.environments import EnvironmentWorker


  async def main() -> None:
      environment_key = os.environ["ANTHROPIC_ENVIRONMENT_KEY"]
      environment_id = os.environ["ANTHROPIC_ENVIRONMENT_ID"]
      async with AsyncAnthropic(auth_token=environment_key) as client:
          worker = EnvironmentWorker(
              client,
              environment_id=environment_id,
              environment_key=environment_key,
              workdir="/workspace",
              memory_sync_interval=10,  # seconds
              memory_sync_deletions="log_only",
          )
          task = asyncio.create_task(worker.run())
          # Cancel the worker task on SIGINT or SIGTERM instead of exiting at once.
          loop = asyncio.get_running_loop()
          for signum in (signal.SIGINT, signal.SIGTERM):
              loop.add_signal_handler(signum, task.cancel)
          with contextlib.suppress(asyncio.CancelledError):
              await task


  asyncio.run(main())
  ```

  ```typescript TypeScript
  import Anthropic from "@anthropic-ai/sdk";
  import { EnvironmentWorker } from "@anthropic-ai/sdk/helpers/beta/environments";

  const environmentKey = process.env.ANTHROPIC_ENVIRONMENT_KEY!;
  const environmentId = process.env.ANTHROPIC_ENVIRONMENT_ID!;
  const client = new Anthropic({ authToken: environmentKey });
  // Abort the worker's signal on SIGINT or SIGTERM instead of exiting at once.
  const controller = new AbortController();
  process.once("SIGINT", () => controller.abort());
  process.once("SIGTERM", () => controller.abort());

  const worker = new EnvironmentWorker({
    client,
    environmentId,
    environmentKey,
    workdir: "/workspace",
    signal: controller.signal,
    memorySyncIntervalMs: 10_000,
    memorySyncDeletions: "log_only"
  });
  await worker.run();
  ```

  <CodeGroupItem language="C#">
    The C# SDK does not have `EnvironmentWorker`.
  </CodeGroupItem>

  ```go Go
  package main

  import (
  	"context"
  	"log"
  	"os"
  	"os/signal"
  	"syscall"
  	"time"

  	"github.com/anthropics/anthropic-sdk-go/v2"
  	"github.com/anthropics/anthropic-sdk-go/v2/lib/environments"
  	"github.com/anthropics/anthropic-sdk-go/v2/option"
  )

  func main() {
  	environmentKey := os.Getenv("ANTHROPIC_ENVIRONMENT_KEY")
  	environmentID := os.Getenv("ANTHROPIC_ENVIRONMENT_ID")

  	// Cancel ctx on SIGINT or SIGTERM instead of exiting at once.
  	ctx, stop := signal.NotifyContext(context.Background(), os.Interrupt, syscall.SIGTERM)
  	defer stop()

  	client := anthropic.NewClient(option.WithAuthToken(environmentKey))

  	worker := environments.NewEnvironmentWorker(client, environments.EnvironmentWorkerOptions{
  		EnvironmentID:       environmentID,
  		EnvironmentKey:      environmentKey,
  		Workdir:             "/workspace",
  		MemorySyncInterval:  10 * time.Second,
  		MemorySyncDeletions: environments.MemorySyncDeletionsLogOnly,
  	})
  	if err := worker.Run(ctx); err != nil {
  		log.Fatalf("worker: %v", err)
  	}
  }
  ```

  <CodeGroupItem language="Java">
    The Java SDK does not have `EnvironmentWorker`.
  </CodeGroupItem>

  <CodeGroupItem language="PHP">
    The PHP SDK does not have `EnvironmentWorker`.
  </CodeGroupItem>

  <CodeGroupItem language="Ruby">
    The Ruby SDK does not have `EnvironmentWorker`.
  </CodeGroupItem>

  <CodeGroupItem language="Rust">
    The Rust SDK does not have `EnvironmentWorker`.
  </CodeGroupItem>
</CodeGroup>

## Read-only stores and conflicts

### Read-only stores

For a store attached with `access: "read_only"`, the `write` and `edit` tools refuse to change files inside its directory. The worker never uploads anything from it.

Changes made through `bash`, or through a custom tool or MCP server you serve from the sandbox, are not blocked locally, but they never reach the store. A changed file stays changed until one of these things happens:

* **That memory gets a new version in the store.** The worker’s next sync overwrites the file with that version.
* **The worker finishes with the session.** It removes the directory.

To keep the local copy unchanged too, disable the `bash` tool for that agent and don’t give it custom tools or MCP servers that write to the sandbox’s filesystem. Don’t mount a read-only volume at the store’s path. The mount puts a directory at that path, and the worker fails the work item if anything already exists there.
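
If the agent must keep `bash`, one option is to detect local changes by comparing file hashes taken at two points in the session. This is a minimal sketch with hypothetical helper names, and a temporary directory stands in for the store’s directory.

```python
import hashlib
import tempfile
from pathlib import Path


def snapshot(root: Path) -> dict[str, str]:
    """Hypothetical helper: map each file's relative path to its SHA-256 hash."""
    return {
        path.relative_to(root).as_posix(): hashlib.sha256(path.read_bytes()).hexdigest()
        for path in root.rglob("*")
        if path.is_file()
    }


def changed_paths(before: dict[str, str], after: dict[str, str]) -> list[str]:
    """Hypothetical helper: paths that were added, removed, or modified."""
    paths = before.keys() | after.keys()
    return sorted(path for path in paths if before.get(path) != after.get(path))


with tempfile.TemporaryDirectory() as directory:  # Stand-in for the store's directory.
    root = Path(directory)
    (root / "style.md").write_text("use tabs")
    first = snapshot(root)
    (root / "style.md").write_text("use spaces")  # What a shell command could do.
    changed = changed_paths(first, snapshot(root))

print(changed)  # ['style.md']
```

A reported path can also come from a sync that downloaded a new version, so a difference alone doesn’t prove a local edit.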

### Conflicts

A conflict is a memory that changed both in the store and in the sandbox since the previous sync. A deletion counts as a change. For a store attached with `access: "read_write"`, the worker resolves the conflict at the next sync:

| In the store | In the sandbox | Result |
| ----- | ----- | ----- |
| Changed | Changed | The store’s version overwrites the file. |
| Changed | Deleted | The worker writes the store’s version back to the sandbox. |
| Deleted | Changed | The worker creates the memory again from the file. |

In the first two rows, the agent’s change or deletion is lost, even though the tool call succeeded. Nothing tells the agent, and the only sign of the loss is a warning in the worker’s log. In the last row, the deletion in the store is undone.
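
The table reduces to one rule: the store’s version wins unless the store deleted the memory. The following sketch models that rule and is not the worker’s code. The `resolve` helper is hypothetical, `None` stands for a deleted memory, and the sketch takes a memory that changed on both sides since the previous sync.

```python
from typing import Optional


def resolve(store: Optional[str], sandbox: Optional[str]) -> Optional[str]:
    """Hypothetical model: the content both sides hold after a conflict."""
    # None means deleted.
    if store is None and sandbox is None:
        raise ValueError("not a row in the table")
    if store is not None:
        return store  # The sandbox's change or deletion is lost.
    # The store deleted the memory, so it is created again from the file.
    return sandbox


print(resolve("v2", "agent edit"))  # v2
print(resolve("v2", None))  # v2
print(resolve(None, "agent edit"))  # agent edit
```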

## Troubleshooting

See [Memory stores fail to mount or sync](https://platform.claude.com/docs/en/managed-agents/self-hosted-sandboxes-operations#memory-stores-fail-to-mount) for the worker’s log messages and their fixes.

## Availability

Memory stores in self-hosted sandboxes are in beta on every model.

### API support

#### Claude API

| API | Status | Models |
| ----- | ----- | ----- |
| [Managed Agents](https://platform.claude.com/docs/en/managed-agents/overview) | Beta | [All models](https://platform.claude.com/docs/en/models/overview) |

### Required beta headers

[Beta headers overview](https://platform.claude.com/docs/en/api/beta-headers)

Beta headers allow you to access experimental features and new model capabilities before they become part of the standard API.

* `managed-agents-2026-04-01`

### Data handling

[Data handling overview](https://platform.claude.com/docs/en/manage-claude/api-and-data-retention#feature-eligibility)

| Item | Zero data retention | HIPAA |
| ----- | ----- | ----- |
| Status | Not eligible | Not eligible |
| Details | Not eligible for ZDR, except for self-hosted Managed Agents under Legacy ZDR. Sessions are stateful resources; transcripts persist until you delete them. [Learn more](https://platform.claude.com/docs/en/managed-agents/self-hosted-data-and-access#how-long-data-is-kept) | Not eligible for HIPAA. Applies to all Managed Agents sub-features. |

Applicable endpoints:

* `/v1/agents`
* `/v1/sessions`
* `/v1/environments`