---
title: Monitor and troubleshoot self-hosted workers
url: https://platform.claude.com/docs/en/managed-agents/self-hosted-sandboxes-operations
description: Read queue depth, stop sessions and workers without losing work, and fix common self-hosted sandbox failures.
featureMetadata:
  topic:
    title: Managed Agents
    url: https://platform.claude.com/docs/en/managed-agents/overview
  status: beta
  betaHeader: managed-agents-2026-04-01
  zdr:
    eligibility: not-eligible
    note: Not eligible for ZDR, except for self-hosted Managed Agents under Legacy ZDR. Sessions are stateful resources; transcripts persist until you delete them.
  supportedModels:
    - claude-fable-5-2
    - claude-mythos-5-2
    - claude-fable-5-1
    - claude-mythos-5-1
    - claude-fable-5
    - claude-mythos-5
    - claude-mythos-preview
    - claude-opus-5-6
    - claude-opus-5-5
    - claude-opus-5
    - claude-sonnet-5-6
    - claude-sonnet-5-5
    - claude-sonnet-5
    - claude-haiku-5-5
    - claude-haiku-4-5-20251001
    - claude-opus-4-8
    - claude-opus-4-7
    - claude-opus-4-6
    - claude-sonnet-4-6
    - claude-opus-4-5-20251101
  supportedPlatforms:
    Claude API: beta
    Claude Platform on AWS: beta
    Claude Models on Google Cloud (Anthropic managed):
      availability: beta
      note: You write your own worker, which calls the Environments Work endpoints.
---

The queue statistics and stop calls on this page run from your monitoring or operations tooling, authenticated with your organization API key. The worker helpers handle the claim and keep-alive loop, so you don’t call those endpoints directly.

For the credentials that replace the organization API key and the environment key on a cloud platform, see [Worker authentication on cloud platforms](https://platform.claude.com/docs/en/managed-agents/self-hosted-sandboxes#worker-authentication-on-cloud-platforms).

<Warning>
  The queue statistics and stop endpoints accept either your organization API key or the environment key. Call them with your organization API key, and only from outside the worker host: setting `ANTHROPIC_API_KEY` on the worker host exposes an organization-scoped credential to agent tool calls.
</Warning>

## Read queue depth

`GET /v1/environments/{environment_id}/work/stats` (python, typescript, ruby: `client.beta.environments.work.stats()`; go, csharp: `client.Beta.Environments.Work.Stats()`; java, rust: `client.beta().environments().work().stats()`; php: `$client->beta->environments->work->stats()`; cli: `ant beta:environments:work stats`) returns the queue state for an environment:

| Field | Meaning | Use it to |
| ----- | ----- | ----- |
| `depth` (csharp, go: `Depth`) | Items waiting to be claimed. | Scale your worker fleet or alert on backlog. |
| `pending` (csharp, go: `Pending`) | Items claimed by a worker but not yet acknowledged. The worker helpers acknowledge each item before processing it, so this stays near zero in normal operation. | Detect a worker that stalled between claiming and acknowledging: alert on a sustained non-zero value. |
| `oldest_queued_at` (java, php: `oldestQueuedAt`; csharp, go: `OldestQueuedAt`) | Timestamp of the oldest item still in the queue, either waiting to be claimed or claimed but not yet acknowledged. `null` (python, rust: `None`; ruby: `nil`; java: `Optional.empty()`; go: `""`) when there is no such item. | See how long the oldest item has waited. |
| `workers_polling` (java, php: `workersPolling`; csharp, go: `WorkersPolling`) | Workers that have polled in the last 30 seconds. | Alert on liveness. |

<CodeGroup>
  ```bash cURL
  curl -sS "https://api.anthropic.com/v1/environments/$ANTHROPIC_ENVIRONMENT_ID/work/stats" \
    -H "x-api-key: $ANTHROPIC_API_KEY" \
    -H "anthropic-beta: managed-agents-2026-04-01" \
    -H "anthropic-version: 2026-10-21"
  ```

  ```bash CLI
  ant beta:environments:work stats --environment-id "$ANTHROPIC_ENVIRONMENT_ID"
  ```

  ```python Python
  import os

  import anthropic

  client = anthropic.Anthropic()

  stats = client.beta.environments.work.stats(os.environ["ANTHROPIC_ENVIRONMENT_ID"])
  print(f"depth={stats.depth} pending={stats.pending}")
  ```

  ```typescript TypeScript
  import Anthropic from "@anthropic-ai/sdk";

  const client = new Anthropic();

  const stats = await client.beta.environments.work.stats(process.env.ANTHROPIC_ENVIRONMENT_ID!);

  console.log(`depth=${stats.depth} pending=${stats.pending}`);
  ```

  ```csharp C#
  using Anthropic;

  var client = new AnthropicClient();

  var environmentId = Environment.GetEnvironmentVariable("ANTHROPIC_ENVIRONMENT_ID")!;

  var stats = await client.Beta.Environments.Work.Stats(environmentId);

  Console.WriteLine($"depth={stats.Depth} pending={stats.Pending}");
  ```

  ```go Go
  package main

  import (
  	"context"
  	"fmt"
  	"os"

  	"github.com/anthropics/anthropic-sdk-go/v2"
  )

  func main() {
  	client := anthropic.NewClient()
  	environmentID := os.Getenv("ANTHROPIC_ENVIRONMENT_ID")

  	stats, err := client.Beta.Environments.Work.Stats(
  		context.Background(),
  		environmentID,
  		anthropic.BetaEnvironmentWorkStatsParams{},
  	)
  	if err != nil {
  		panic(err)
  	}

  	fmt.Printf("depth=%d pending=%d\n", stats.Depth, stats.Pending)
  }
  ```

  ```java Java
  import com.anthropic.client.AnthropicClient;
  import com.anthropic.client.okhttp.AnthropicOkHttpClient;
  import com.anthropic.models.beta.environments.work.BetaSelfHostedWorkQueueStats;

  void main() {
      AnthropicClient client = AnthropicOkHttpClient.fromEnv();

      BetaSelfHostedWorkQueueStats stats = client.beta()
          .environments()
          .work()
          .stats(System.getenv("ANTHROPIC_ENVIRONMENT_ID"));

      IO.println("depth=" + stats.depth() + " pending=" + stats.pending());
  }
  ```

  ```php PHP
  <?php

  use Anthropic\Client;

  $client = new Client();

  $stats = $client->beta->environments->work->stats(getenv('ANTHROPIC_ENVIRONMENT_ID'));

  printf("depth=%d pending=%d\n", $stats->depth, $stats->pending);
  ```

  ```ruby Ruby
  require "anthropic"

  client = Anthropic::Client.new

  stats = client.beta.environments.work.stats(ENV.fetch("ANTHROPIC_ENVIRONMENT_ID"))

  puts "depth=#{stats.depth} pending=#{stats.pending}"
  ```

  ```rust Rust
  use anthropic::Client;

  #[tokio::main]
  async fn main() -> anyhow::Result<()> {
      let client = Client::from_env()?;

      let environment_id = std::env::var("ANTHROPIC_ENVIRONMENT_ID")?;
      let work = client.beta().environments().work();
      let stats = work.stats(environment_id).await?;

      println!("depth={} pending={}", stats.depth, stats.pending);
      Ok(())
  }
  ```
</CodeGroup>

For an environment with an empty queue and no polling workers, the response is:

```json
{
  "type": "work_queue_stats",
  "depth": 0,
  "pending": 0,
  "oldest_queued_at": null,
  "workers_polling": 0
}
```
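
One way to turn these fields into alerts is to keep the last few responses and check them together, because `pending` signals a problem only when it stays non-zero. The following is a minimal sketch. The `queue_alerts` helper, the alert names, and the thresholds are hypothetical.

```python
# Hypothetical thresholds: tune them for your fleet.
MAX_DEPTH = 20
PENDING_SAMPLES = 3


def queue_alerts(samples: list[dict]) -> list[str]:
    """Return alert names for stats responses ordered oldest to newest."""
    latest = samples[-1]
    alerts = []

    if latest["workers_polling"] == 0:
        alerts.append("no_workers_polling")
    if latest["depth"] > MAX_DEPTH:
        alerts.append("backlog")

    # One non-zero reading is normal; alert only on several in a row.
    recent = samples[-PENDING_SAMPLES:]
    if len(recent) == PENDING_SAMPLES and all(s["pending"] > 0 for s in recent):
        alerts.append("stalled_claim")

    return alerts


empty = {"depth": 0, "pending": 0, "oldest_queued_at": None, "workers_polling": 0}
print(queue_alerts([empty]))  # ['no_workers_polling']
```

If your workers don’t poll continuously, a zero count might be expected while the queue is empty. In that case, consider raising the liveness alert only when `depth` is also above zero.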

## Stop a session gracefully

Use `POST /v1/environments/{environment_id}/work/{work_id}/stop` (python, typescript, ruby: `client.beta.environments.work.stop()`; go, csharp: `client.Beta.Environments.Work.Stop()`; java, rust: `client.beta().environments().work().stop()`; php: `$client->beta->environments->work->stop()`; cli: `ant beta:environments:work stop`) to ask the worker handling a specific session to shut it down.

By default, the work item moves to `stopping`. The worker detects this on its next lease heartbeat, cancels the session’s in-flight tool calls, and confirms the shutdown. The work item then becomes `stopped`.

A Python SDK worker can’t cancel a synchronous custom tool (one defined with `@beta_tool`). Instead, it waits up to 150 seconds in total for such calls to finish. If a call is still unfinished after that, the worker leaves the tool running and posts an error result for the call.

Pass `force: true` (python: `force=True`; csharp: `Force = true`; go: `BetaSelfHostedWorkStopRequest: anthropic.BetaSelfHostedWorkStopRequestParam{Force: anthropic.Bool(true)}`; java, rust: `.force(true)`; cli: `--force`) to mark the work item `stopped` immediately instead of waiting for the worker’s confirmation. A forced stop doesn’t end an in-flight tool call any sooner, because the worker still detects the stop on its next heartbeat.

Because these calls run from your operations tooling rather than the worker host, `ANTHROPIC_WORK_ID` isn’t set automatically. Set it to the target work item’s ID before running the following examples. To find a work item’s ID, call [List Work Items](https://platform.claude.com/docs/en/api/beta/environments/work/list) with the environment key, sent as `Authorization: Bearer $ANTHROPIC_ENVIRONMENT_KEY`. That endpoint rejects your organization API key.
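
The list call authenticates differently from the other calls on this page. This sketch shows the header difference using only the standard library. The helper names are hypothetical. For the response shape, see the List Work Items reference.

```python
import json
import urllib.request


def build_list_request(environment_id: str, environment_key: str) -> urllib.request.Request:
    """Build a GET request that authenticates with the environment key."""
    url = f"https://api.anthropic.com/v1/environments/{environment_id}/work"
    return urllib.request.Request(
        url,
        headers={
            # Bearer environment key; no x-api-key header is sent.
            "Authorization": f"Bearer {environment_key}",
            "anthropic-beta": "managed-agents-2026-04-01",
            "anthropic-version": "2026-10-21",
        },
    )


def list_work_items(environment_id: str, environment_key: str) -> dict:
    """Send the request and return the parsed JSON body unchanged."""
    request = build_list_request(environment_id, environment_key)
    with urllib.request.urlopen(request, timeout=30) as response:
        return json.load(response)
```

Pass the values of `ANTHROPIC_ENVIRONMENT_ID` and `ANTHROPIC_ENVIRONMENT_KEY` to `list_work_items`, find the target item in the response, and export its ID as `ANTHROPIC_WORK_ID`.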

<CodeGroup>
  ```bash cURL
  curl -sS "https://api.anthropic.com/v1/environments/$ANTHROPIC_ENVIRONMENT_ID/work/$ANTHROPIC_WORK_ID/stop" \
    -H "x-api-key: $ANTHROPIC_API_KEY" \
    -H "anthropic-beta: managed-agents-2026-04-01" \
    -H "anthropic-version: 2026-10-21" \
    -H "content-type: application/json" \
    -d '{}'
  ```

  ```bash CLI
  ant beta:environments:work stop \
    --environment-id "$ANTHROPIC_ENVIRONMENT_ID" \
    --work-id "$ANTHROPIC_WORK_ID"
  ```

  ```python Python
  import os

  import anthropic

  client = anthropic.Anthropic()

  work = client.beta.environments.work.stop(
      os.environ["ANTHROPIC_WORK_ID"],
      environment_id=os.environ["ANTHROPIC_ENVIRONMENT_ID"],
  )
  print(work.state)
  ```

  ```typescript TypeScript
  import Anthropic from "@anthropic-ai/sdk";

  const client = new Anthropic();

  const work = await client.beta.environments.work.stop(process.env.ANTHROPIC_WORK_ID!, {
    environment_id: process.env.ANTHROPIC_ENVIRONMENT_ID!
  });

  console.log(work.state);
  ```

  ```csharp C#
  using Anthropic;

  var client = new AnthropicClient();

  var work = await client.Beta.Environments.Work.Stop(
      Environment.GetEnvironmentVariable("ANTHROPIC_WORK_ID")!,
      new()
      {
          EnvironmentID = Environment.GetEnvironmentVariable("ANTHROPIC_ENVIRONMENT_ID")!
      }
  );

  Console.WriteLine(work.State);
  ```

  ```go Go
  package main

  import (
  	"context"
  	"fmt"
  	"os"

  	"github.com/anthropics/anthropic-sdk-go/v2"
  )

  func main() {
  	client := anthropic.NewClient()

  	work, err := client.Beta.Environments.Work.Stop(
  		context.Background(),
  		os.Getenv("ANTHROPIC_WORK_ID"),
  		anthropic.BetaEnvironmentWorkStopParams{
  			EnvironmentID: os.Getenv("ANTHROPIC_ENVIRONMENT_ID"),
  		},
  	)
  	if err != nil {
  		panic(err)
  	}
  	fmt.Println(work.State)
  }
  ```

  ```java Java
  import com.anthropic.client.AnthropicClient;
  import com.anthropic.client.okhttp.AnthropicOkHttpClient;
  import com.anthropic.models.beta.environments.work.BetaSelfHostedWork;
  import com.anthropic.models.beta.environments.work.BetaSelfHostedWorkStopRequest;
  import com.anthropic.models.beta.environments.work.WorkStopParams;

  void main() {
      AnthropicClient client = AnthropicOkHttpClient.fromEnv();

      BetaSelfHostedWork work = client.beta().environments().work().stop(
          WorkStopParams.builder()
              .environmentId(System.getenv("ANTHROPIC_ENVIRONMENT_ID"))
              .workId(System.getenv("ANTHROPIC_WORK_ID"))
              .betaSelfHostedWorkStopRequest(BetaSelfHostedWorkStopRequest.builder().build())
              .build()
      );

      IO.println(work.state());
  }
  ```

  ```php PHP
  <?php

  use Anthropic\Client;

  $client = new Client();

  $work = $client->beta->environments->work->stop(
      getenv('ANTHROPIC_WORK_ID'),
      environmentID: getenv('ANTHROPIC_ENVIRONMENT_ID'),
  );

  echo $work->state . "\n";
  ```

  ```ruby Ruby
  require "anthropic"

  client = Anthropic::Client.new

  work = client.beta.environments.work.stop(
    ENV.fetch("ANTHROPIC_WORK_ID"),
    environment_id: ENV.fetch("ANTHROPIC_ENVIRONMENT_ID")
  )

  puts work.state
  ```

  ```rust Rust
  use anthropic::{Client, types::beta::environments::work::WorkStopParams};

  #[tokio::main]
  async fn main() -> anyhow::Result<()> {
      let client = Client::from_env()?;

      let params = WorkStopParams::builder()
          .environment_id(std::env::var("ANTHROPIC_ENVIRONMENT_ID")?)
          .work_id(std::env::var("ANTHROPIC_WORK_ID")?)
          .build();
      let work = client.beta().environments().work().stop(params).await?;

      println!("{}", work.state);
      Ok(())
  }
  ```
</CodeGroup>
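
Operations tooling might try a graceful stop first and force it only if the worker never confirms, for example because the worker crashed. The following sketch shows that escalation. `stop_with_deadline` and both callbacks are hypothetical: `stop` stands in for the stop call, and `read_state` stands in for however you look up the work item’s current state. The 210-second default is an assumption that leaves room for the 150-second wait on synchronous Python tools.

```python
import time
from typing import Callable


def stop_with_deadline(
    stop: Callable[[bool], str],    # hypothetical: takes `force`, returns the state
    read_state: Callable[[], str],  # hypothetical: returns the current state
    timeout: float = 210.0,         # assumed deadline, in seconds
    interval: float = 5.0,
) -> tuple[str, bool]:
    """Stop gracefully, then force. Returns (final state, whether force was used)."""
    state = stop(False)
    deadline = time.monotonic() + timeout

    # Give the worker time to see the stop on a heartbeat and confirm it.
    while state != "stopped" and time.monotonic() < deadline:
        time.sleep(interval)
        state = read_state()

    if state == "stopped":
        return state, False
    # No confirmation in time: mark the work item stopped immediately.
    return stop(True), True


# Simulated worker that confirms on the second state check.
states = iter(["stopping", "stopped"])
print(stop_with_deadline(lambda force: "stopping", lambda: next(states), interval=0.01))
# ('stopped', False)
```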

## Stop workers gracefully

A worker that is canceled while a session is running shuts that session down before it exits, as it does when you [stop a session](https://platform.claude.com/docs/en/managed-agents/self-hosted-sandboxes-operations#stop-a-session-gracefully). If the session has [memory stores](https://platform.claude.com/docs/en/managed-agents/self-hosted-sandboxes-memory) attached, the worker still uploads new and changed files and removes the local store directories. It sends no deletions, so a memory that the agent deleted stays in the store unless an earlier sync already removed it.
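
The outcome of that final sync can be modeled as a comparison of two snapshots. This is an illustration of the rule, not the worker’s implementation: the `shutdown_sync_plan` helper, the path-to-version mappings, and the file names are all hypothetical.

```python
def shutdown_sync_plan(
    in_store: dict[str, str],  # hypothetical: path -> version as of the last sync
    on_disk: dict[str, str],   # hypothetical: path -> version at cancellation
) -> tuple[list[str], list[str]]:
    """Return (files uploaded, locally deleted files that stay in the store)."""
    # New and changed files are uploaded.
    uploaded = sorted(path for path, version in on_disk.items() if in_store.get(path) != version)
    # No deletions are sent, so these paths remain in the store.
    kept = sorted(in_store.keys() - on_disk.keys())
    return uploaded, kept


in_store = {"notes.md": "v1", "todo.md": "v1", "old.md": "v1"}
on_disk = {"notes.md": "v2", "todo.md": "v1", "new.md": "v1"}
print(shutdown_sync_plan(in_store, on_disk))
# (['new.md', 'notes.md'], ['old.md'])
```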

A killed process runs no teardown. To stop a worker cleanly:

1. **Make sure SIGTERM and SIGINT cancel the worker.** How depends on the worker:

   | Worker | What to do |
   | ----- | ----- |
   | `ant` CLI | Nothing. The CLI handles both signals itself: it cancels any in-flight tool call, posts its error result, and marks the work item `stopped`. |
   | SDK worker that is its own process | `EnvironmentWorker` installs no signal handlers. Cancel the worker from a signal handler, as the standalone worker examples do. |
   | SDK worker inside a webhook server | Cancel the worker from the server’s own shutdown hook, as the webhook examples do. The worker must not take over the server’s signals. |

2. **Stop the worker with SIGTERM, and give it time to finish before any hard kill.** The worker needs time to end an in-flight tool call and to upload changed files to a memory store. By default, Docker sends SIGKILL 10 seconds after the stop signal. Raise that limit with `--stop-timeout 60` (python: `--stop-timeout 210`) on `docker run`, or set your orchestrator’s termination grace period to the same number of seconds. The longer Python value leaves room for the worker’s wait of up to 150 seconds on synchronous custom tools.
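
For an SDK worker that is its own process, the signal handling in step 1 might look like the following sketch. It assumes a Unix host and that canceling an `asyncio` task cancels the worker. `run_until_signaled` and `run_worker` are hypothetical names, so check the standalone worker examples for the exact way your SDK cancels `EnvironmentWorker`.

```python
import asyncio
import signal
from typing import Any, Callable, Coroutine

SIGNALS = (signal.SIGTERM, signal.SIGINT)


async def run_until_signaled(
    run_worker: Callable[[], Coroutine[Any, Any, None]],  # hypothetical entry point
) -> bool:
    """Run the worker and cancel it on a signal. Returns True if a signal arrived."""
    loop = asyncio.get_running_loop()
    stop = asyncio.Event()
    for sig in SIGNALS:
        # Setting an event is idempotent, so a second signal can't cut teardown short.
        loop.add_signal_handler(sig, stop.set)

    worker = asyncio.create_task(run_worker())
    waiter = asyncio.create_task(stop.wait())
    try:
        await asyncio.wait({worker, waiter}, return_when=asyncio.FIRST_COMPLETED)
        waiter.cancel()
        # Assumption: cancellation triggers the worker's teardown.
        # cancel() does nothing if the worker already finished.
        worker.cancel()
        try:
            await worker  # wait for teardown to complete before exiting
        except asyncio.CancelledError:
            pass
    finally:
        for sig in SIGNALS:
            loop.remove_signal_handler(sig)
    return stop.is_set()
```

Start it from the main thread with `asyncio.run(run_until_signaled(run_worker))`. Don’t use this pattern inside a webhook server, where the server owns the signals.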

If a worker is killed before its teardown runs, any memory edits that had not synced are lost. On a long-lived host, also remove the leftover store directory under `/mnt/memory/` before the next session that attaches that store. A sandbox that serves one session and is then discarded needs no cleanup.
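
A cleanup script for a long-lived host needs to avoid directories that a running session still uses. This sketch only reports candidates and deletes nothing. `leftover_store_dirs` is a hypothetical helper. It assumes that each store is a direct child of the root directory and that your tooling supplies the paths that running sessions use.

```python
from pathlib import Path


def leftover_store_dirs(root: Path, in_use: set[Path]) -> list[Path]:
    """List directories under `root` that no running session is using."""
    if not root.is_dir():
        return []
    # Resolve both sides so that symlinks and relative paths compare equal.
    active = {path.resolve() for path in in_use}
    # Assumption: one directory per store, directly under `root`.
    return sorted(
        path for path in root.iterdir()
        if path.is_dir() and path.resolve() not in active
    )
```

Call it with `Path("/mnt/memory")` as the root, and review the result before removing anything.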

## Troubleshooting

### The worker doesn’t connect

If `workers_polling` (java, php: `workersPolling`; csharp, go: `WorkersPolling`) stays at 0, check each case that applies to your worker:

* **A worker with an environment key:** Confirm that `ANTHROPIC_ENVIRONMENT_KEY` and `ANTHROPIC_ENVIRONMENT_ID` are set on the worker host.
* **A worker that you wrote:** Confirm that it sends the `Anthropic-Worker-ID` header when it [polls for work](https://platform.claude.com/docs/en/api/beta/environments/work/poll). The count includes only workers that send this header.
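
Both checks can run as a startup step, so that a misconfigured worker reports the problem instead of polling unnoticed. In this sketch, `connection_problems` and the worker ID value are hypothetical, and the variable check assumes a worker that authenticates with an environment key.

```python
from typing import Mapping, Optional

# Assumption: this worker authenticates with an environment key.
REQUIRED_VARS = ("ANTHROPIC_ENVIRONMENT_KEY", "ANTHROPIC_ENVIRONMENT_ID")


def connection_problems(
    env: Mapping[str, str],
    poll_headers: Optional[Mapping[str, str]] = None,
) -> list[str]:
    """Pass `poll_headers` only for a worker that you wrote."""
    # Treat an empty value the same as an unset variable.
    problems = [f"{name} is not set" for name in REQUIRED_VARS if not env.get(name)]
    if poll_headers is not None:
        # HTTP header names are case-insensitive.
        names = {name.lower() for name in poll_headers}
        if "anthropic-worker-id" not in names:
            problems.append("poll request lacks Anthropic-Worker-ID")
    return problems


# "worker-1" is a placeholder ID; pass os.environ as `env` on a real host.
print(connection_problems({}, {"Anthropic-Worker-ID": "worker-1"}))
# ['ANTHROPIC_ENVIRONMENT_KEY is not set', 'ANTHROPIC_ENVIRONMENT_ID is not set']
```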

### A session stays queued

A session stays queued when no worker claims its work; it waits rather than failing. Check `workers_polling` (java, php: `workersPolling`; csharp, go: `WorkersPolling`) and `depth` (csharp, go: `Depth`) in [Read queue depth](https://platform.claude.com/docs/en/managed-agents/self-hosted-sandboxes-operations#read-queue-depth).
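
Read together, the queue fields can suggest where to look first. The `likely_cause` helper and its hints in this sketch are hypothetical interpretations of the field definitions, not diagnoses that the API returns.

```python
def likely_cause(stats: dict) -> str:
    """Map one stats response to a first thing to check (heuristic only)."""
    if stats["workers_polling"] == 0:
        return "no worker polled in the last 30 seconds"
    if stats["depth"] > 0:
        # Assumption: a backlog with live pollers points to too little capacity.
        return "workers are polling, but items are waiting: check capacity"
    if stats["pending"] > 0:
        return "an item is claimed but not acknowledged: check for a stalled worker"
    return "nothing is queued in this environment"


print(likely_cause({"depth": 3, "pending": 0, "workers_polling": 0}))
# no worker polled in the last 30 seconds
```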

### Memory stores fail to mount or sync

Where a memory store failure shows up depends on its kind:

* **A mount failure:** If the worker cannot mount a memory store when it claims a session, it writes the failure to its log and fails the work item. The session emits no error event and stays idle.
* **A sync failure:** The worker writes the failure to its log and doesn’t report it to the session.
* **A refused write to a read-only store:** The agent gets a tool error. See [Read-only stores and conflicts](https://platform.claude.com/docs/en/managed-agents/self-hosted-sandboxes-memory#read-only-stores-and-conflicts).

| Symptom | Cause | Fix |
| ----- | ----- | ----- |
| The worker log contains `the work item carried no sessions token` (in Go, the `ErrSessionMemoryNoToken` error) and the work item fails. | The work item’s per-session `secret` (csharp, go: `Secret`) did not reach the worker. Either your code did not forward it, or memory stores on self-hosted sandboxes are not enabled for your organization. | [Forward the work item’s secret](https://platform.claude.com/docs/en/managed-agents/self-hosted-sandboxes-per-session#forward-the-work-items-secret). If the worker polls and runs sessions in one process and still logs this, contact support. |
| The worker log contains `something already exists at the memory store's path`. | Either another session on the same filesystem is using that path, or a previous session’s worker was killed before its teardown ran and left the directory behind. | Check whether a worker is still running a session that uses that path. If one is, do not remove the directory: the worker removes it when it finishes with the session. Otherwise, remove the directory that the log line names. Any edits in it that had not synced are lost. To run two such sessions at once, see [Isolate sessions that share a store](https://platform.claude.com/docs/en/managed-agents/self-hosted-sandboxes-memory#isolate-sessions-that-share-a-store). |
| The worker log contains `cannot create the memory store's folder` and `the worker host must make this mount path writable`. | The user the worker runs as cannot create directories under `/mnt/memory`. | Create `/mnt/memory` and `chown` it to that user. See [Prepare the host](https://platform.claude.com/docs/en/managed-agents/self-hosted-sandboxes-memory#prepare-the-host). On macOS, follow [Prepare a macOS host](https://platform.claude.com/docs/en/managed-agents/self-hosted-sandboxes-memory#prepare-a-macos-host) instead. |
| The session sits `idle` with a `requires_action` stop reason and no error event shortly after a worker claimed it. | The worker failed the work item because it could not mount a memory store, for one of the preceding reasons. | Fix the cause on the host, then send a [`user.interrupt`](https://platform.claude.com/docs/en/managed-agents/events-and-streaming#interrupt-the-agent) event. The session’s work is queued again, and the next worker that claims it retries the mount. |
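
Because the worker writes a mount failure to its log and the session emits no error event, a log scan is one way to surface these failures in your own alerting. This sketch matches the log fragments from the table. The `mount_failures` helper and the cause labels are hypothetical, and it assumes plain-text logs that contain the fragments verbatim.

```python
# Hypothetical labels, each mapped to the fragments that must all be present.
SIGNATURES = {
    "secret_not_forwarded": ("the work item carried no sessions token",),
    "path_in_use_or_leftover": ("something already exists at the memory store's path",),
    "mount_path_not_writable": (
        "cannot create the memory store's folder",
        "the worker host must make this mount path writable",
    ),
}


def mount_failures(log_text: str) -> list[str]:
    """Return the label of every signature found in the log text."""
    # Search the whole text, in case a message spans more than one line.
    return [
        label for label, fragments in SIGNATURES.items()
        if all(fragment in log_text for fragment in fragments)
    ]


print(mount_failures("the work item carried no sessions token"))
# ['secret_not_forwarded']
```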

### A custom tool call never returns

If the session sits `idle` with a `requires_action` stop reason, either the call is waiting for your [tool confirmation](https://platform.claude.com/docs/en/managed-agents/permission-policies#respond-to-confirmation-requests) or no worker or client serves that tool. For the second case, see [Serve a custom tool](https://platform.claude.com/docs/en/managed-agents/self-hosted-sandboxes-custom-tools#serve-a-custom-tool).

### A wrapped MCP tool call hangs

Set a timeout on the MCP client. Without one, a hung call to a [wrapped MCP server](https://platform.claude.com/docs/en/managed-agents/self-hosted-sandboxes-custom-tools#wrap-an-mcp-server-as-custom-tools) becomes an error tool result only when a backstop fires:

| SDK | Backstop | Fires after |
| ----- | ----- | ----- |
| Python | The worker’s tool call limit | 325 seconds |
| TypeScript | The MCP SDK’s default request timeout | About a minute |
| Go | The worker’s tool call limit | 325 seconds |
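
If your MCP client has its own timeout setting, that is likely the simplest fix. Otherwise, you can bound each call yourself so that it fails well before the backstop. In this sketch, `call_tool` stands in for your client’s async call, and the 30-second limit and the result shape are assumptions rather than SDK types.

```python
import asyncio
from typing import Any, Awaitable, Callable


async def call_with_timeout(
    call_tool: Callable[[str, dict], Awaitable[Any]],  # hypothetical MCP call
    name: str,
    arguments: dict,
    timeout: float = 30.0,  # assumed limit, well under the 325-second backstop
) -> dict:
    """Return a result dict (hypothetical shape) instead of hanging."""
    try:
        # wait_for cancels the call when the timeout expires.
        content = await asyncio.wait_for(call_tool(name, arguments), timeout)
    except asyncio.TimeoutError:
        return {"is_error": True, "content": f"{name} timed out after {timeout:g} seconds"}
    return {"is_error": False, "content": content}


async def hung_tool(name: str, arguments: dict) -> str:
    await asyncio.sleep(3600)  # simulates a server that never answers
    return "unreachable"


print(asyncio.run(call_with_timeout(hung_tool, "search", {}, timeout=0.1)))
# {'is_error': True, 'content': 'search timed out after 0.1 seconds'}
```

`asyncio.wait_for` can interrupt a call only while it awaits, so this pattern doesn’t help with a client that blocks the event loop.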