---
title: Run one sandbox per session
url: https://platform.claude.com/docs/en/managed-agents/self-hosted-sandboxes-per-session
description: Give each session its own self-hosted sandbox with the Helm chart on Kubernetes, a spawn script, or the SDK poller.
featureMetadata:
  topic:
    title: Managed Agents
    url: https://platform.claude.com/docs/en/managed-agents/overview
  status: beta
  betaHeader: managed-agents-2026-04-01
  zdr:
    eligibility: not-eligible
    note: Not eligible for ZDR, except for self-hosted Managed Agents under Legacy ZDR. Sessions are stateful resources; transcripts persist until you delete them.
  supportedModels:
    - claude-fable-5-2
    - claude-mythos-5-2
    - claude-fable-5-1
    - claude-mythos-5-1
    - claude-fable-5
    - claude-mythos-5
    - claude-mythos-preview
    - claude-opus-5-6
    - claude-opus-5-5
    - claude-opus-5
    - claude-sonnet-5-6
    - claude-sonnet-5-5
    - claude-sonnet-5
    - claude-haiku-5-5
    - claude-haiku-4-5-20251001
    - claude-opus-4-8
    - claude-opus-4-7
    - claude-opus-4-6
    - claude-sonnet-4-6
    - claude-opus-4-5-20251101
  supportedPlatforms:
    Claude API: beta
    Claude Platform on AWS: beta
---

In the sandbox-per-session pattern, each session runs in a fresh sandbox, which can have its own filesystem, resource limits, and network controls. To compare it with the other patterns, see [Choose a deployment pattern](https://platform.claude.com/docs/en/managed-agents/self-hosted-sandboxes-workers#choose-a-deployment-pattern).

You can set it up in three ways:

* **[Helm chart on Kubernetes](https://platform.claude.com/docs/en/managed-agents/self-hosted-sandboxes-per-session#run-sandboxes-on-kubernetes):** Anthropic’s dispatcher claims work and starts a pod for each session on your cluster.
* **[Spawn script](https://platform.claude.com/docs/en/managed-agents/self-hosted-sandboxes-per-session#launch-sandboxes-with-a-spawn-script):** The `ant` CLI claims work and calls your script, which launches a sandbox on any platform.
* **[SDK poller](https://platform.claude.com/docs/en/managed-agents/self-hosted-sandboxes-per-session#launch-sandboxes-from-the-sdk-poller):** Your own code claims work and launches the sandbox.

The sections after [Run sandboxes on Kubernetes](https://platform.claude.com/docs/en/managed-agents/self-hosted-sandboxes-per-session#run-sandboxes-on-kubernetes) apply to the spawn script and the SDK poller.

## Run sandboxes on Kubernetes

Anthropic publishes a Helm chart, `cma-sandboxes`, and its images. The chart runs one sandbox per session on your own Kubernetes cluster. Its dispatcher polls the environment’s work queue and gives each session a pod of its own:

* **Isolation:** Each pod runs under [gVisor](https://gvisor.dev/) behind the chart’s network policies. It has its own filesystem and resource limits. Only the dispatcher holds the environment key.
* **Session affinity:** Every message in a session goes to that session’s sandbox. After the session is idle for 30 minutes (the default of the chart’s `sandbox.idleTimeout` setting), its pod stops. Its `/workspace` volume stays until the session ends. The next message starts a pod on the same volume.
* **Warm pool:** Except on Google Kubernetes Engine (GKE), the chart keeps two pods ready for new sessions (the default of the chart’s `sandbox.warmPoolSize` setting).

Sandbox pods run the `ant` CLI worker. They support [memory stores](https://platform.claude.com/docs/en/managed-agents/self-hosted-sandboxes-memory) with the default sync settings, and they don’t support [custom tools](https://platform.claude.com/docs/en/managed-agents/self-hosted-sandboxes-custom-tools).
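
Before you change `sandbox.idleTimeout` or `sandbox.warmPoolSize`, check the format that the chart expects for each value. This minimal sketch prints the matching lines from the chart’s default values. It assumes a Helm version with OCI registry support, and `show_sandbox_defaults` is a hypothetical helper name.

```bash
# show_sandbox_defaults is a hypothetical helper name.
# It prints only the default-value lines that mention the two settings.
show_sandbox_defaults() {
  helm show values \
    oci://us-docker.pkg.dev/anthropic-public-registry/sandboxes/charts/cma-sandboxes \
    --version 0.1.2 |
    grep -E 'idleTimeout|warmPoolSize'
}
```

To override a default, set it under the `sandbox` key of your values file in the same format.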

### Install the chart

The chart runs on GKE, Amazon EKS, and other clusters. Set up the following before you install it:

* **In the cluster:** The [Agent Sandbox](https://github.com/kubernetes-sigs/agent-sandbox) controller (on GKE, the Agent Sandbox add-on), nodes that run gVisor, and a network plugin that enforces NetworkPolicy.
* **In your own namespace:** Restricted Pod Security Standard labels, a Secret with the environment ID and [environment key](https://platform.claude.com/docs/en/managed-agents/self-hosted-sandboxes#run-your-first-session), and the dispatcher’s TLS certificate.
* **On GKE:** GKE 1.35, or GKE 1.36 at version 1.36.3-gke.1767000 or later, and a [maintenance exclusion](https://docs.cloud.google.com/kubernetes-engine/docs/how-to/maintenance-windows-and-exclusions#configuring_a_maintenance_exclusion) that blocks minor version upgrades.

The [install guide on GitHub](https://github.com/anthropics/anthropic-cli/blob/main/sandboxes/kubernetes/README.md) has the setup steps for each kind of cluster. It also covers upgrades and key rotation.
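
The namespace prerequisites might look like this sketch. It doesn't create the Secret with the environment ID and environment key, so use the steps from the install guide for that Secret. `prepare_namespace` is a hypothetical helper name.

```bash
# prepare_namespace is a hypothetical helper name. Argument: the namespace.
prepare_namespace() {
  ns="$1"
  kubectl create namespace "$ns" || return 1

  # Apply the restricted Pod Security Standard.
  kubectl label namespace "$ns" \
    pod-security.kubernetes.io/enforce=restricted \
    pod-security.kubernetes.io/enforce-version=latest || return 1

  # The Secret for the dispatcher's TLS certificate.
  kubectl -n "$ns" create secret tls cma-dispatcher-tls \
    --cert=tls.crt --key=tls.key
}
```

For example, `prepare_namespace cma` creates and labels the namespace that the `helm install` command on this page uses.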

On GKE, sandboxes can fail after an automatic upgrade to the next minor version, which is why you need the maintenance exclusion. The exclusion lasts at most until the end of support for the cluster’s minor version. Before it ends, upgrade the cluster yourself with the steps in [Upgrading a GKE cluster](https://github.com/anthropics/anthropic-cli/blob/main/sandboxes/kubernetes/README.md#upgrading-a-gke-cluster) in the install guide.

Save your settings as `cma-values.yaml`. The install fails without the three settings in this file (`platform`, `egress.clusterCIDRs`, and `egress.cmaServer.public`):

<File filename="cma-values.yaml">
  ```yaml
  platform: gke             # or eks, or generic for any other cluster
  # A GKE cluster on Cloud DNS or with NodeLocal DNSCache also needs a gke setting.
  egress:
    # The chart already blocks the private ranges. List your other addresses
    # that sandboxes must not reach.
    clusterCIDRs:
      - 203.0.113.10/32     # your cluster's Kubernetes API endpoint
    cmaServer:
      public: true          # the Claude API has a public address
  ```
</File>

On GKE, your cluster’s DNS setup determines whether the file also needs a top-level `gke` setting. Autopilot clusters need one, and so do new Standard clusters by default. On a new Standard cluster with the default setup, the install succeeds without the setting, but sandboxes can’t resolve hostnames. Use the setting that matches your DNS setup:

* **Cloud DNS for GKE, with or without NodeLocal DNSCache:** `gke: {dns: cloudDns}`. Autopilot clusters use Cloud DNS. For a Standard cluster, the **DNS provider** field on the cluster’s page in the Google Cloud console shows the provider.
* **kube-dns with [NodeLocal DNSCache](https://docs.cloud.google.com/kubernetes-engine/docs/how-to/nodelocal-dns-cache):** `gke: {dns: nodeLocalCache, kubeDnsUpstreamIP: <address>}`. To print the address, run `kubectl -n kube-system get svc kube-dns-upstream -o jsonpath='{.spec.clusterIP}'`. New Standard clusters have this setup by default. A kube-dns cluster runs the cache if `kubectl -n kube-system get pods` lists `node-local-dns` pods.
* **kube-dns without the cache:** No `gke` setting is necessary.
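
The three cases can be sketched as a small shell function that prints the `gke` line, or nothing when you don’t need one. It assumes that `kubectl` points at the cluster and that you already looked up the DNS provider. The function name and its `cloud-dns` and `kube-dns` arguments are hypothetical.

```bash
# gke_dns_setting and its argument values are hypothetical names.
gke_dns_setting() {
  case "$1" in
    cloud-dns)
      echo 'gke: {dns: cloudDns}'
      ;;
    kube-dns)
      # Stop if kubectl fails, so an error isn't mistaken for "no cache".
      pods="$(kubectl -n kube-system get pods)" || return 1
      if printf '%s\n' "$pods" | grep -q node-local-dns; then
        ip="$(kubectl -n kube-system get svc kube-dns-upstream \
          -o jsonpath='{.spec.clusterIP}')" || return 1
        echo "gke: {dns: nodeLocalCache, kubeDnsUpstreamIP: $ip}"
      fi
      # kube-dns without the cache prints nothing.
      ;;
    *)
      echo "usage: gke_dns_setting cloud-dns|kube-dns" >&2
      return 2
      ;;
  esac
}
```

For example, `gke_dns_setting kube-dns >> cma-values.yaml` appends the line as a top-level key. Run it only once, so that the file doesn’t get a duplicate `gke` key.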

The install guide lists the other settings that depend on your cluster. It also says when `egress.clusterIsPrivate: true` takes the place of `egress.clusterCIDRs`.

Then, install the chart:

```bash
helm install cma \
  oci://us-docker.pkg.dev/anthropic-public-registry/sandboxes/charts/cma-sandboxes \
  --version 0.1.2 \
  --namespace cma \
  -f cma-values.yaml \
  --wait
```

After the install, run the preflight check that the install guide describes.

<Warning>
  Don’t remove the chart with `helm uninstall` alone. That command deletes the network policies and leaves the sessions’ sandboxes running without them. Stop the dispatcher and delete the sandboxes first, in the order that the [Removal section of the install guide](https://github.com/anthropics/anthropic-cli/blob/main/sandboxes/kubernetes/README.md#removal) gives.
</Warning>

### Add tools to the sandbox image

The published sandbox image is Alpine Linux with `bash`, `curl`, `jq`, and the `ant` CLI. The chart runs it with a read-only root filesystem and as a non-root user, so an agent can’t install packages during a session.

To give your agents more tools, such as Python or Git, build both images from the repository at the release’s tag. The [Install section of the install guide](https://github.com/anthropics/anthropic-cli/blob/main/sandboxes/kubernetes/README.md#install) has the commands. Push the images to your registry as `cma-dispatcher` and `cma-sandbox`, with the chart’s version as the tag. Then, set `image.registry` to that registry. If you pin image digests, use the digests of your own images.
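
The push step might look like this sketch. It assumes that you built both images locally with a `local` tag and that the chart pulls them as `<registry>/<name>:<tag>`. The `push_images` name and the example registry are hypothetical.

```bash
# push_images is a hypothetical helper name.
# Arguments: your registry path and the chart's version.
push_images() {
  registry="$1"
  chart_version="$2"
  for image in cma-dispatcher cma-sandbox; do
    # Assumes each image was built locally with the tag "local".
    docker tag "$image:local" "$registry/$image:$chart_version" || return 1
    docker push "$registry/$image:$chart_version" || return 1
  done
}
```

For example, run `push_images registry.example.com/team 0.1.2`. Then, add `--set image.registry=registry.example.com/team` to the Helm command, or set the value in `cma-values.yaml`.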

### Restrict network egress

By default, the chart’s network policies let a sandbox reach the public IPv4 internet. They block private address ranges, the cloud metadata server, and the addresses in `egress.clusterCIDRs`. A prompt-injected agent can send what it reads to any address that its sandbox can reach. [Network egress](https://github.com/anthropics/anthropic-cli/blob/main/sandboxes/kubernetes/README.md#network-egress) in the install guide has the details.

* **GKE with Dataplane V2:** Set `egress.mode` to `fqdnGke` to limit connections to port 443 on the hosts in `egress.fqdnGke.hosts`. Keep `api.anthropic.com` in that list unless sandboxes call the API through a proxy, and add every host that your agents’ commands need. Unlike the default, this mode has no list of blocked ranges. It allows whatever address a listed host’s name resolves to, so list only hosts whose DNS you trust. A sandbox can still send data out inside DNS lookups.
* **Other clusters and GKE without Dataplane V2:** The default is the only mode.
* **Every cluster:** Network policies don’t cover the ports that the cluster’s own nodes listen on. See [Node isolation you own](https://github.com/anthropics/anthropic-cli/blob/main/sandboxes/kubernetes/README.md#node-isolation-you-own) in the install guide.
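
On GKE with Dataplane V2, the hostname allowlist could go in a second values file, as in this sketch. It assumes that `egress.fqdnGke.hosts` takes a list of plain hostnames. The file name and the two Python package hosts are examples, not chart defaults.

```bash
# cma-egress.yaml is a hypothetical file name.
cat > cma-egress.yaml <<'EOF'
egress:
  mode: fqdnGke
  fqdnGke:
    hosts:                        # assumed format: a list of hostnames
      - api.anthropic.com         # keep unless sandboxes use a proxy
      - pypi.org                  # example host for agent commands
      - files.pythonhosted.org    # example host for agent commands
EOF
```

Pass it after the first file, as in `-f cma-values.yaml -f cma-egress.yaml`. Helm merges the `egress` maps from both files, and the later file wins when both set the same key.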

A sandbox can also send data out through `api.anthropic.com`. Code in the sandbox can call the API with a Developer API key of its own. It can then use features that contact other servers, such as the [MCP connector](https://platform.claude.com/docs/en/agents-and-tools/mcp-connector). The chart limits which hosts a sandbox can reach, not what it sends to them, so it doesn’t prevent this.

To prevent it, put a proxy outside each sandbox that forwards only that session’s calls to the API. Block every other route to the API. For an example that uses a spawn script, see the [NVIDIA OpenShell sandbox example](https://github.com/anthropics/claude-quickstarts/tree/main/managed-agents/self-hosted-sandboxes/openshell).

## Launch sandboxes with a spawn script

A poller on the host claims work and calls your script once for each work item. The script launches a sandbox for that one session.

<Steps>
  <Step title="Build the sandbox image">
    Install `ant` and set `ant beta:worker run` as the entrypoint. When a sandbox starts, the worker reads session details from environment variables, handles that session, and exits. The base image must provide `/bin/bash`. The build also needs `curl` and `tar`, but only to download and unpack `ant`.

    <File filename="Dockerfile">
      ```dockerfile
      FROM your-base-image
      ARG ANT_VERSION=2.24.0
      # BuildKit sets TARGETARCH. Any value other than arm64 selects the amd64 build.
      ARG TARGETARCH
      RUN ARCH=$([ "$TARGETARCH" = "arm64" ] && echo arm64 || echo amd64) && \
          curl -fsSL "https://github.com/anthropics/anthropic-cli/releases/download/v${ANT_VERSION}/ant_${ANT_VERSION}_linux_${ARCH}.tar.gz" \
            | tar -xz -C /usr/local/bin ant
      WORKDIR /workspace
      VOLUME /workspace
      ENTRYPOINT ["ant", "beta:worker", "run"]
      ```
    </File>
  </Step>

  <Step title="Write the spawn script">
    The script forwards the session details into a fresh sandbox. It requires `jq` on the poller host.

    <File filename="spawn.sh">
      ```bash
      #!/bin/bash
      # spawn.sh: called once for each claimed work item
      # Stop on a failed command or an unset variable, such as a missing session ID.
      set -euo pipefail
      # The claimed work item arrives as JSON on stdin.
      ANTHROPIC_WORK_SECRET="$(jq -r '.secret // empty')"
      export ANTHROPIC_WORK_SECRET
      mkdir -p "/host/outputs/$ANTHROPIC_SESSION_ID"
      exec docker run --rm \
        -e ANTHROPIC_SESSION_ID -e ANTHROPIC_WORK_ID \
        -e ANTHROPIC_ENVIRONMENT_ID -e ANTHROPIC_BASE_URL \
        -e ANTHROPIC_WORK_SECRET \
        -v "/host/outputs/$ANTHROPIC_SESSION_ID":/workspace \
        your-image
      ```
    </File>

    The poller sets `ANTHROPIC_WORK_ID`, `ANTHROPIC_ENVIRONMENT_ID`, `ANTHROPIC_SESSION_ID`, and `ANTHROPIC_ENVIRONMENT_KEY`. `ANTHROPIC_BASE_URL` reaches the script only if you set it on the poller’s host. The script reads `ANTHROPIC_WORK_SECRET` from the work item’s JSON on standard input. See [Environment variables](https://platform.claude.com/docs/en/managed-agents/self-hosted-sandboxes-reference#environment-variables).

    The script leaves the environment key on the host, and the worker in the sandbox authenticates with the [work item’s secret](https://platform.claude.com/docs/en/managed-agents/self-hosted-sandboxes-per-session#forward-the-work-items-secret). If you replace `docker run`, pass only the five variables that it names with `-e`, not the script’s whole environment.

    `/host/outputs` is a host directory you choose. Mounting it at `/workspace` lets you retrieve the session’s deliverables after the sandbox exits. The mount also picks up the downloaded `skills/` tree and any intermediate files.
  </Step>

  <Step title="Start the poller">
    Make the script executable, then start the poller on the host:

    ```bash
    chmod +x spawn.sh
    ant beta:worker poll --on-work ./spawn.sh
    ```
  </Step>
</Steps>
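
`docker run` forwards only the variables that you name with `-e`, but many other launchers pass their whole environment to the child process. For such a launcher, one approach is to stop exporting every variable except the five that the sandbox needs. This is a minimal Bash sketch, and `launch_scrubbed` and `your-launcher` are hypothetical names.

```bash
# launch_scrubbed is a hypothetical helper name. The parentheses run the body
# in a subshell, so the calling script keeps its own exports.
launch_scrubbed() (
  for name in $(compgen -e); do
    case "$name" in
      ANTHROPIC_SESSION_ID | ANTHROPIC_WORK_ID | ANTHROPIC_ENVIRONMENT_ID) ;;
      ANTHROPIC_BASE_URL | ANTHROPIC_WORK_SECRET) ;;
      # Stop exporting everything else, including ANTHROPIC_ENVIRONMENT_KEY.
      # The shell still sees PATH, so it can find the launcher.
      *) export -n "$name" ;;
    esac
  done
  exec "$@"
)
```

In `spawn.sh`, call `launch_scrubbed your-launcher` in place of the `exec docker run` command. Unlike `env -i NAME=value`, this approach never puts the secret in a command-line argument. Bash can still add a variable of its own, such as `SHLVL`. If the launcher needs `PATH` or `HOME`, add it to the allowlist.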

## Forward the work item’s secret

Each claimed work item can carry a `secret` (csharp, go: `Secret`) that Anthropic issues for that session. When it does, the worker that runs the session authenticates with the secret. The worker also needs it to mount [memory stores](https://platform.claude.com/docs/en/managed-agents/self-hosted-sandboxes-memory).

A worker that claims and runs sessions in one process passes the secret along itself. `EnvironmentWorker` with `run()` (go: `Run()`) is one such worker, and `ant beta:worker poll` without `--on-work` is another. When your own code sits between the claim and the worker, you forward the secret:

| You claim work with | The secret arrives as | Pass it to the worker as |
| ----- | ----- | ----- |
| `ant beta:worker poll --on-work` | The `secret` field of the work item JSON on your script’s standard input | `ANTHROPIC_WORK_SECRET` in the sandbox’s environment |
| The Python, TypeScript, or Go SDK’s `work.poller()` (typescript: `new WorkPoller()`; go: `environments.NewWorkPoller()`) | The `secret` (go: `Secret`) field of each claimed work item | `ANTHROPIC_WORK_SECRET` in the sandbox’s environment or the `work_secret` (typescript: `workSecret`; go: `WorkSecret`) argument to `handle_item()` (typescript: `handleItem()`; go: `HandleItem()`) |

The agent’s commands can read the worker’s environment variables, so limit what you pass into the sandbox:

* **The secret:** Pass it only into the sandbox that serves that session, and never log it.
* **The environment key:** Keep it out of the sandbox. It gives access to every session in the environment.

See [Security model](https://platform.claude.com/docs/en/managed-agents/self-hosted-sandboxes-security) for how the two credentials relate.

To run on the secret alone, the worker in the sandbox needs one of these versions or later:

* `ant` CLI 1.32.0 (1.33.0 to use memory stores)
* Python SDK 1.5.0
* TypeScript SDK 0.125.0
* Go SDK 1.72.0

A worker that has no usable secret and no environment key exits with an error and runs no tool calls. A worker older than these versions exits the same way, even when the secret is present. The error names the environment key, but don’t add the key to the sandbox. Instead, check the worker’s version, and check that the secret reaches the sandbox.
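
Both checks can be sketched as a script that you run inside the sandbox. It assumes that `sort` supports `-V` and that you pass in the `ant` CLI version that the image installed. The function names are hypothetical.

```bash
# version_at_least and check_worker are hypothetical helper names.
# Succeeds when $1 is the same as or later than $2.
version_at_least() {
  [ "$(printf '%s\n%s\n' "$2" "$1" | sort -V | head -n 1)" = "$2" ]
}

# Argument: the installed ant CLI version.
check_worker() {
  rc=0
  # Use 1.33.0 as the minimum if the session mounts memory stores.
  if ! version_at_least "$1" 1.32.0; then
    echo "ant $1 is too old to run on the secret alone" >&2
    rc=1
  fi
  # Test that the secret is present without printing it.
  if [ -z "${ANTHROPIC_WORK_SECRET:-}" ]; then
    echo "ANTHROPIC_WORK_SECRET is empty or unset" >&2
    rc=1
  fi
  return "$rc"
}
```

`sort -V` compares each part of the version as a number, so it orders 1.9.0 before 1.32.0, which a plain string comparison gets wrong.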

## Launch sandboxes from the SDK poller

To claim work from your own code instead of `ant beta:worker poll --on-work`, use the poller in the Python, TypeScript, or Go SDK: `work.poller()` (typescript: `new WorkPoller()`; go: `environments.NewWorkPoller()`). It polls the queue and gives you each claimed session, and you launch the sandbox:

<CodeGroup exclude="shell, csharp, java, php, ruby">
  <CodeGroupItem language="cURL">
    Claiming work in a loop and launching a sandbox for each session needs more logic than a single shell command. From the shell, run `ant beta:worker poll --on-work` with a spawn script, as in [Launch sandboxes with a spawn script](https://platform.claude.com/docs/en/managed-agents/self-hosted-sandboxes-per-session#launch-sandboxes-with-a-spawn-script).
  </CodeGroupItem>

  <CodeGroupItem language="CLI">
    To claim work from the shell and launch a sandbox for each session, run `ant beta:worker poll --on-work` with a spawn script. See [Launch sandboxes with a spawn script](https://platform.claude.com/docs/en/managed-agents/self-hosted-sandboxes-per-session#launch-sandboxes-with-a-spawn-script).
  </CodeGroupItem>

  ```python Python
  import asyncio
  import os

  from anthropic import AsyncAnthropic
  from anthropic.types.beta.environments import BetaSelfHostedWork

  SANDBOX_ENV = (
      "ANTHROPIC_ENVIRONMENT_ID",
      "ANTHROPIC_WORK_ID",
      "ANTHROPIC_SESSION_ID",
      "ANTHROPIC_WORK_SECRET",
      "ANTHROPIC_BASE_URL",  # forwarded only when set on this host
  )


  async def launch_container(work: BetaSelfHostedWork) -> None:
      print(f"claimed session {work.data.id}")
      # Replace `docker run` with your own sandbox launcher. Forward the work item's
      # secret, never the environment key or your API key. The worker inside
      # authenticates with the secret.
      env = os.environ | {
          "ANTHROPIC_WORK_ID": work.id,
          "ANTHROPIC_SESSION_ID": work.data.id,
          "ANTHROPIC_WORK_SECRET": work.secret or "",
      }
      forward = [arg for name in SANDBOX_ENV for arg in ("-e", name)]
      launcher = await asyncio.create_subprocess_exec(
          "docker", "run", "--rm", "--detach", *forward, "your-image", env=env
      )
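      # Fail loudly if the sandbox didn't start.
      if await launcher.wait() != 0:
          raise RuntimeError(f"failed to launch a sandbox for session {work.data.id}")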


  async def main() -> None:
      environment_key = os.environ["ANTHROPIC_ENVIRONMENT_KEY"]
      environment_id = os.environ["ANTHROPIC_ENVIRONMENT_ID"]
      async with AsyncAnthropic(auth_token=environment_key) as client:
          async for work in client.beta.environments.work.poller(
              environment_id=environment_id,
              environment_key=environment_key,
              auto_stop=False,  # the launched sandbox owns the stop call
          ):
              await launch_container(work)


  asyncio.run(main())
  ```

  ```typescript TypeScript
  import { spawn } from "node:child_process";
  import { once } from "node:events";
  import Anthropic from "@anthropic-ai/sdk";
  import { WorkPoller } from "@anthropic-ai/sdk/helpers/beta/environments";
  import type { BetaSelfHostedWork } from "@anthropic-ai/sdk/resources/beta/environments";

  const SANDBOX_ENV = [
    "ANTHROPIC_ENVIRONMENT_ID",
    "ANTHROPIC_WORK_ID",
    "ANTHROPIC_SESSION_ID",
    "ANTHROPIC_WORK_SECRET",
    "ANTHROPIC_BASE_URL" // forwarded only when set on this host
  ];

  const environmentKey = process.env.ANTHROPIC_ENVIRONMENT_KEY!;
  const environmentId = process.env.ANTHROPIC_ENVIRONMENT_ID!;
  const client = new Anthropic({ authToken: environmentKey });

  async function launchContainer(work: BetaSelfHostedWork): Promise<void> {
    console.log(`claimed session ${work.data.id}`);
    // Replace `docker run` with your own sandbox launcher. Forward the work item's
    // secret, never the environment key or your API key. The worker inside
    // authenticates with the secret.
    const env = {
      ...process.env,
      ANTHROPIC_WORK_ID: work.id,
      ANTHROPIC_SESSION_ID: work.data.id,
      ANTHROPIC_WORK_SECRET: work.secret ?? ""
    };
    const forward = SANDBOX_ENV.flatMap((name) => ["-e", name]);
    const launcher = spawn("docker", ["run", "--rm", "--detach", ...forward, "your-image"], {
      env,
      stdio: "inherit"
    });
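    // Fail loudly if the sandbox didn't start.
    const [code] = await once(launcher, "close");
    if (code !== 0) {
      throw new Error(`failed to launch a sandbox for session ${work.data.id}`);
    }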
  }

  const poller = new WorkPoller({
    client,
    environmentId,
    environmentKey,
    autoStop: false // the launched sandbox owns the stop call
  });

  for await (const work of poller) {
    await launchContainer(work);
  }
  ```

  <CodeGroupItem language="C#">
    The C# SDK does not have a helper that polls for work. To claim work from your own code, call the [Environments Work endpoints](https://platform.claude.com/docs/en/api/beta/environments/work) to poll for an item and acknowledge it.
  </CodeGroupItem>

  ```go Go
  package main

  import (
  	"context"
  	"fmt"
  	"log"
  	"os"
  	"os/exec"

  	"github.com/anthropics/anthropic-sdk-go/v2"
  	"github.com/anthropics/anthropic-sdk-go/v2/lib/environments"
  	"github.com/anthropics/anthropic-sdk-go/v2/option"
  	"github.com/anthropics/anthropic-sdk-go/v2/packages/param"
  )

  var sandboxEnv = []string{
  	"ANTHROPIC_ENVIRONMENT_ID",
  	"ANTHROPIC_WORK_ID",
  	"ANTHROPIC_SESSION_ID",
  	"ANTHROPIC_WORK_SECRET",
  	"ANTHROPIC_BASE_URL", // forwarded only when set on this host
  }

  func launchContainer(ctx context.Context, work *anthropic.BetaSelfHostedWork) error {
  	fmt.Printf("claimed session %s\n", work.Data.ID)
  	// Replace `docker run` with your own sandbox launcher. Forward the work item's
  	// secret, never the environment key or your API key. The worker inside
  	// authenticates with the secret.
  	args := []string{"run", "--rm", "--detach"}
  	for _, name := range sandboxEnv {
  		args = append(args, "-e", name)
  	}
  	launcher := exec.CommandContext(ctx, "docker", append(args, "your-image")...)
  	launcher.Env = append(os.Environ(),
  		"ANTHROPIC_WORK_ID="+work.ID,
  		"ANTHROPIC_SESSION_ID="+work.Data.ID,
  		"ANTHROPIC_WORK_SECRET="+work.Secret,
  	)
  	launcher.Stdout, launcher.Stderr = os.Stdout, os.Stderr
  	return launcher.Run()
  }

  func main() {
  	environmentID := os.Getenv("ANTHROPIC_ENVIRONMENT_ID")
  	environmentKey := os.Getenv("ANTHROPIC_ENVIRONMENT_KEY")

  	client := anthropic.NewClient(option.WithAuthToken(environmentKey))

  	ctx := context.Background()

  	poller := environments.NewWorkPoller(ctx, client, environments.WorkPollerOptions{
  		EnvironmentID:  environmentID,
  		EnvironmentKey: environmentKey,
  		AutoStop:       param.NewOpt(false), // the launched sandbox owns the stop call
  	})
  	defer poller.Close()

  	for work, err := range poller.All() {
  		if err != nil {
  			log.Fatal(err)
  		}
  		if err := launchContainer(ctx, work); err != nil {
  			log.Fatal(err)
  		}
  	}
  }
  ```

  <CodeGroupItem language="Java">
    The Java SDK does not have a helper that polls for work. To claim work from your own code, call the [Environments Work endpoints](https://platform.claude.com/docs/en/api/beta/environments/work) to poll for an item and acknowledge it.
  </CodeGroupItem>

  <CodeGroupItem language="PHP">
    The PHP SDK does not have a helper that polls for work. To claim work from your own code, call the [Environments Work endpoints](https://platform.claude.com/docs/en/api/beta/environments/work) to poll for an item and acknowledge it.
  </CodeGroupItem>

  <CodeGroupItem language="Ruby">
    The Ruby SDK does not have a helper that polls for work. To claim work from your own code, call the [Environments Work endpoints](https://platform.claude.com/docs/en/api/beta/environments/work) to poll for an item and acknowledge it.
  </CodeGroupItem>

  <CodeGroupItem language="Rust">
    The Rust SDK does not have a helper that polls for work. To claim work from your own code, call the [Environments Work endpoints](https://platform.claude.com/docs/en/api/beta/environments/work) to poll for an item and acknowledge it.
  </CodeGroupItem>
</CodeGroup>

## Run the SDK worker inside the sandbox

Replace the `ant beta:worker run` entrypoint with an SDK entrypoint when the sandbox must [serve custom tools](https://platform.claude.com/docs/en/managed-agents/self-hosted-sandboxes-custom-tools) or use [non-default memory sync settings](https://platform.claude.com/docs/en/managed-agents/self-hosted-sandboxes-memory#configure-sync). The entrypoint constructs `EnvironmentWorker` and calls `handle_item()` (typescript: `handleItem()`; go: `HandleItem()`), which reads the same `ANTHROPIC_*` variables that the spawn script forwards. The client needs no credential of its own, because the worker authenticates with the [work item’s secret](https://platform.claude.com/docs/en/managed-agents/self-hosted-sandboxes-per-session#forward-the-work-items-secret).

<CodeGroup exclude="shell, csharp, java, php, ruby">
  <CodeGroupItem language="cURL">
    A worker is a long-running process, not a single HTTP request. To serve custom tools or change the memory sync settings, use `EnvironmentWorker` in the Python, TypeScript, or Go SDK.
  </CodeGroupItem>

  <CodeGroupItem language="CLI">
    The `ant` CLI worker (`ant beta:worker run`) can’t serve custom tools or change the memory sync settings. To do either, use `EnvironmentWorker` in the Python, TypeScript, or Go SDK.
  </CodeGroupItem>

  ```python Python
  import asyncio
  import contextlib
  import signal

  from anthropic import AsyncAnthropic
  from anthropic.lib.environments import EnvironmentWorker


  async def main() -> None:
      async with AsyncAnthropic() as client:
          worker = EnvironmentWorker(client, workdir="/workspace")
          # With no arguments, handle_item() reads the ANTHROPIC_* variables the spawn
          # script forwarded. It authenticates with ANTHROPIC_WORK_SECRET.
          task = asyncio.create_task(worker.handle_item())
          # Canceling the task when the container is stopped lets the worker upload
          # changed memory files and remove the store directories before it exits.
          loop = asyncio.get_running_loop()
          for signum in (signal.SIGINT, signal.SIGTERM):
              loop.add_signal_handler(signum, task.cancel)
          with contextlib.suppress(asyncio.CancelledError):
              await task


  asyncio.run(main())
  ```

  ```typescript TypeScript
  import Anthropic from "@anthropic-ai/sdk";
  import { EnvironmentWorker } from "@anthropic-ai/sdk/helpers/beta/environments";

  const client = new Anthropic();
  const controller = new AbortController();
  // Aborting when the container is stopped lets the worker upload changed memory
  // files and remove the store directories before it exits.
  process.once("SIGTERM", () => controller.abort());
  process.once("SIGINT", () => controller.abort());

  // With no arguments, handleItem() reads the ANTHROPIC_* variables the spawn
  // script forwarded. It authenticates with ANTHROPIC_WORK_SECRET.
  await new EnvironmentWorker({
    client,
    workdir: "/workspace",
    signal: controller.signal
  }).handleItem();
  ```

  <CodeGroupItem language="C#">
    The C# SDK does not have `EnvironmentWorker`.
  </CodeGroupItem>

  ```go Go
  package main

  import (
  	"context"
  	"log"
  	"os"
  	"os/signal"
  	"syscall"

  	"github.com/anthropics/anthropic-sdk-go/v2"
  	"github.com/anthropics/anthropic-sdk-go/v2/lib/environments"
  )

  func main() {
  	// Canceling the context when the container is stopped lets the worker upload
  	// changed memory files and remove the store directories before it exits.
  	ctx, stop := signal.NotifyContext(context.Background(), os.Interrupt, syscall.SIGTERM)
  	defer stop()

  	client := anthropic.NewClient()
  	worker := environments.NewEnvironmentWorker(client, environments.EnvironmentWorkerOptions{
  		Workdir: "/workspace",
  	})
  	// With zero-value options, HandleItem reads the ANTHROPIC_* variables the spawn
  	// script forwarded. It authenticates with ANTHROPIC_WORK_SECRET.
  	if err := worker.HandleItem(ctx, environments.HandleItemOptions{}); err != nil {
  		log.Fatalf("worker: %v", err)
  	}
  }
  ```

  <CodeGroupItem language="Java">
    The Java SDK does not have `EnvironmentWorker`.
  </CodeGroupItem>

  <CodeGroupItem language="PHP">
    The PHP SDK does not have `EnvironmentWorker`.
  </CodeGroupItem>

  <CodeGroupItem language="Ruby">
    The Ruby SDK does not have `EnvironmentWorker`.
  </CodeGroupItem>

  <CodeGroupItem language="Rust">
    The Rust SDK does not have `EnvironmentWorker`.
  </CodeGroupItem>
</CodeGroup>

## Stage files for a session

Anthropic doesn’t mount files or GitHub repositories into self-hosted sandboxes. To make session-specific files available:

1. Pass file references, such as an S3 path or commit SHA, in the session’s `metadata` (csharp, go: `Metadata`) field.
2. In your spawn script or `--on-work` handler, retrieve the session (`GET /v1/sessions/{session_id}`) and read `metadata` (csharp, go: `Metadata`). The claimed work item carries the session ID but not the metadata.
3. Stage the files into the working directory before any tool runs.
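
Steps 2 and 3 can be sketched as a function for `spawn.sh`. It reuses the headers and the `input_file` key from the cURL sample on this page. It assumes that the environment key on the host can read the session as a bearer token, and that the host has `jq` and the AWS CLI. `stage_input_file` is a hypothetical helper name.

```bash
# stage_input_file is a hypothetical helper name.
# Argument: the host directory that the sandbox mounts at /workspace.
stage_input_file() {
  workdir="$1"
  base_url="${ANTHROPIC_BASE_URL:-https://api.anthropic.com}"

  # Assumption: the environment key can read the session. "-H @-" reads the
  # header from stdin, which keeps the key out of curl's arguments.
  session="$(printf 'authorization: Bearer %s\n' "$ANTHROPIC_ENVIRONMENT_KEY" |
    curl -sS --fail-with-body -H @- \
      -H "anthropic-version: 2026-10-21" \
      -H "anthropic-beta: managed-agents-2026-04-01" \
      "$base_url/v1/sessions/$ANTHROPIC_SESSION_ID")" || return 1

  source_uri="$(printf '%s' "$session" | jq -r '.metadata.input_file // empty')" || return 1

  case "$source_uri" in
    "") return 0 ;; # the session has no file to stage
    # Copy only from the expected bucket (my-bucket is the example name).
    s3://my-bucket/*) aws s3 cp "$source_uri" "$workdir/" ;;
    *)
      echo "refusing to stage $source_uri" >&2
      return 1
      ;;
  esac
}
```

Call it after `mkdir` and before `docker run`, as in `stage_input_file "/host/outputs/$ANTHROPIC_SESSION_ID" || exit 1`. The bucket check matters because whoever creates the session chooses the path, while the copy runs with the host’s AWS credentials.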

The following samples show step 1: they create a session with a file reference in its metadata. The SDK samples assume that you already have a client, an agent, and an environment.

The cURL sample reads an access token from `ANTHROPIC_AUTH_TOKEN`. To get one, set up Workload Identity Federation with the default `workspace:developer` scope, as [Set up federation](https://platform.claude.com/docs/en/manage-claude/workload-identity-federation#set-up-federation) describes. Then, exchange your workload’s identity token for an access token, as [Authenticate from your workload](https://platform.claude.com/docs/en/manage-claude/workload-identity-federation#authenticate-from-your-workload) shows.

Set `ANTHROPIC_AUTH_TOKEN` only in the shell where you run the cURL sample, because it takes precedence over your federation settings. [Authentication](https://platform.claude.com/docs/en/manage-claude/authentication) lists the other credentials that the API accepts, such as the API key from the quickstart.

<CodeGroup>
  ```bash cURL
  curl -sS --fail-with-body https://api.anthropic.com/v1/sessions \
    -H "authorization: Bearer $ANTHROPIC_AUTH_TOKEN" \
    -H "anthropic-version: 2026-10-21" \
    -H "anthropic-beta: managed-agents-2026-04-01" \
    -H "content-type: application/json" \
    -d '{
      "agent": "agent_011CYm1BLqPXpQRk5khsSXrs",
      "environment_id": "env_01595EKxaaTTGwwY3kyXdtbs",
      "metadata": {"input_file": "s3://my-bucket/data.csv"}
    }'
  ```

  ```bash CLI
  ant beta:sessions create \
    --agent agent_011CYm1BLqPXpQRk5khsSXrs \
    --environment-id env_01595EKxaaTTGwwY3kyXdtbs \
    --metadata '{"input_file": "s3://my-bucket/data.csv"}'
  ```

  ```python Python
  session = client.beta.sessions.create(
      agent=agent.id,
      environment_id=environment.id,
      metadata={"input_file": "s3://my-bucket/data.csv"},
  )
  ```

  ```typescript TypeScript
  const session = await client.beta.sessions.create({
    agent: agent.id,
    environment_id: environment.id,
    metadata: { input_file: "s3://my-bucket/data.csv" }
  });
  ```

  ```csharp C#
  var session = await client.Beta.Sessions.Create(new()
  {
      Agent = agent.ID,
      EnvironmentID = environment.ID,
      Metadata = new Dictionary<string, string> { ["input_file"] = "s3://my-bucket/data.csv" },
  });
  ```

  ```go Go
  session, err := client.Beta.Sessions.New(ctx, anthropic.BetaSessionNewParams{
  	Agent:         anthropic.BetaSessionNewParamsAgentUnion{OfString: anthropic.String(agent.ID)},
  	EnvironmentID: environment.ID,
  	Metadata: map[string]string{
  		"input_file": "s3://my-bucket/data.csv",
  	},
  })
  if err != nil {
  	panic(err)
  }
  ```

  ```java Java
  var session = client.beta().sessions().create(SessionCreateParams.builder()
      .agent(agent.id())
      .environmentId(environment.id())
      .metadata(SessionCreateParams.Metadata.builder()
          .putAdditionalProperty("input_file", JsonValue.from("s3://my-bucket/data.csv"))
          .build())
      .build());
  ```

  ```php PHP
  $session = $client->beta->sessions->create(
      agent: $agent->id,
      environmentID: $environment->id,
      metadata: ['input_file' => 's3://my-bucket/data.csv'],
  );
  ```

  ```ruby Ruby
  session = client.beta.sessions.create(
    agent: agent.id,
    environment_id: environment.id,
    metadata: {input_file: "s3://my-bucket/data.csv"}
  )
  ```

  ```rust Rust
  let params = SessionCreateParams::builder()
      .agent(&agent.id)
      .environment_id(&environment.id)
      .metadata([("input_file", "s3://my-bucket/data.csv")])
      .build();
  let session = client.beta().sessions().create(params).await?;
  ```
</CodeGroup>

## Next steps

<CardGroup cols={2}>
  <Card title="Monitor and troubleshoot self-hosted workers" icon="lightning" href="https://platform.claude.com/docs/en/managed-agents/self-hosted-sandboxes-operations">
    Read queue depth, stop sessions and workers cleanly, and fix common failures.
  </Card>
</CardGroup>