---
title: Security model
url: https://platform.claude.com/docs/en/managed-agents/self-hosted-sandboxes-security
description: Shared responsibility model for self-hosted sandbox environments.
featureMetadata:
  topic:
    title: Managed Agents
    url: https://platform.claude.com/docs/en/managed-agents/overview
  status: beta
  betaHeader: managed-agents-2026-04-01
  zdr:
    eligibility: not-eligible
    note: Not eligible for ZDR, except for self-hosted Managed Agents under Legacy ZDR. Sessions are stateful resources; transcripts persist until you delete them.
  supportedModels:
    - claude-fable-5-2
    - claude-mythos-5-2
    - claude-fable-5-1
    - claude-mythos-5-1
    - claude-fable-5
    - claude-mythos-5
    - claude-mythos-preview
    - claude-opus-5-6
    - claude-opus-5-5
    - claude-opus-5
    - claude-sonnet-5-6
    - claude-sonnet-5-5
    - claude-sonnet-5
    - claude-haiku-5-5
    - claude-haiku-4-5-20251001
    - claude-opus-4-8
    - claude-opus-4-7
    - claude-opus-4-6
    - claude-sonnet-4-6
    - claude-opus-4-5-20251101
  supportedPlatforms:
    Claude API: beta
    Claude Platform on AWS: beta
    Claude Models on Google Cloud (Anthropic managed):
      availability: beta
      note: You write your own worker, which calls the Environments Work endpoints.
---

In every environment, Anthropic secures the parts it runs: session and work queue integrity, multitenant isolation, and agent-context minimization. When you self-host sandboxes, the following responsibilities fall to you.

## What you own

* **Sandbox image quality and runtime hardening.** Anthropic does not inspect or verify your sandbox image. Follow best practices such as dropping unnecessary Linux capabilities, running as a non-root user, and using a read-only root filesystem.

* **Network egress controls.** Your VPC and firewall rules determine your sandbox’s network access. Without egress restrictions, a compromised tool execution can reach arbitrary external hosts. Allow outbound traffic only to the endpoints your tools require.

* **Service key storage and rotation.** The environment service key (`ANTHROPIC_ENVIRONMENT_KEY`) authorizes polling your environment’s work queue and submitting results back to sessions. Store it in a secrets manager, not in environment files or sandbox images. Rotate it immediately if you suspect exposure.

* **Untrusted workload isolation.** The environment service key is scoped to one environment’s work queue. If you run untrusted code inside your sandbox, consider provisioning a separate workspace and environment for each trust boundary, such as each user. Each key then reaches only the sessions in its own trust boundary, rather than every session in a shared environment. On a cloud platform, see [Worker credentials on cloud platforms](https://platform.claude.com/docs/en/managed-agents/self-hosted-sandboxes-security#worker-credentials-on-cloud-platforms).

* **Per-session credentials.** Each work item your worker claims can carry a per-session `secret` (`Secret` in C# and Go), which the worker uses in place of the environment service key. Access to [memory stores](https://platform.claude.com/docs/en/managed-agents/memory) requires the `secret`, because the memory store endpoints reject the environment service key (see [Forward the work item’s secret](https://platform.claude.com/docs/en/managed-agents/self-hosted-sandboxes-per-session#forward-the-work-items-secret)). Pass the `secret` only into the sandbox that serves that session, keep it out of images and shared volumes, and never log it.

* **Tool-execution blast radius.** Tools run inside your sandbox with whatever permissions your process has. Apply least privilege to the process user and mount only the directories your tools require.

* **Log retention and session content.** Conversation content and tool outputs pass through your worker and stay in your environment. You are responsible for retaining, redacting, or deleting that data in compliance with your own policies. Anthropic has no visibility into what your worker does with session content after it is delivered.

* **Memory store contents.** Anthropic hosts [memory stores](https://platform.claude.com/docs/en/managed-agents/memory), including their version history. When a session attaches one, the worker keeps a working copy under `/mnt/memory/` in your sandbox while it serves the session and syncs changes back. The worker deletes that copy when it finishes with the session (see [How the worker handles memory](https://platform.claude.com/docs/en/managed-agents/self-hosted-sandboxes-memory#how-the-worker-handles-memory)). A worker that exits without running its teardown leaves the copy behind. Cleanup of leftover copies, the permissions on that path, and isolation between sessions that share a filesystem are your responsibility.

* **Read-only memory stores.** A store attached with `read_only` access is protected from upload, not from local modification.

  * **What is blocked:** The worker’s `write` and `edit` tools refuse to write under the store’s directory, and the worker uploads nothing from that directory. The memory store endpoints also reject any write to the store that uses the session’s `secret` (`Secret` in C# and Go).
  * **What is not blocked:** Commands that the agent runs through the `bash` tool can change the local copy. So can [custom tools](https://platform.claude.com/docs/en/managed-agents/self-hosted-sandboxes-custom-tools) or MCP servers that you serve from the sandbox, which run with the worker’s permissions.
  * **What happens to a changed file:** For as long as the worker serves the session, later tool calls read the changed file. The worker doesn’t restore it on its own. If that file gets a new version in the store during that time, the worker’s next sync overwrites the local file with that version.
  * **How to prevent local changes too:** Disable the `bash` tool for that agent, and give it no custom tools or MCP servers that write to the sandbox’s filesystem.
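
Several of these responsibilities meet at the point where you launch a sandbox. The following is a minimal sketch, assuming you run one Docker container per session. The `SESSION_SECRET` variable name, UID `10001`, the `/workspace` mount target, and the helper names are hypothetical. The sketch also assumes that `network` names a Docker network whose outbound traffic your firewall rules already restrict.

```python
import os
import subprocess


def sandbox_command(image: str, session_id: str, workdir: str, network: str) -> list[str]:
    """Build a hardened `docker run` command for one session (hypothetical helper)."""
    return [
        "docker", "run", "--rm",
        "--name", f"sandbox-{session_id}",
        # Runtime hardening: non-root user (hypothetical UID), no capabilities,
        # no privilege escalation, and a read-only root filesystem.
        "--user", "10001:10001",
        "--cap-drop", "ALL",
        "--security-opt", "no-new-privileges",
        "--read-only",
        "--tmpfs", "/tmp",
        # A private tmpfs keeps the memory working copy out of shared volumes
        # and discards it when the container stops.
        "--tmpfs", "/mnt/memory:uid=10001,gid=10001,mode=0700",
        # Assumption: firewall rules outside Docker limit egress on this network.
        "--network", network,
        # Mount only the directory this session's tools need (hypothetical target).
        "--mount", f"type=bind,source={workdir},target=/workspace",
        # With no value, Docker copies the variable from the client's environment,
        # so the secret never appears in the command line.
        "--env", "SESSION_SECRET",  # hypothetical variable name
        image,
    ]


def client_env(secret: str) -> dict[str, str]:
    """Environment for the Docker client: add the secret, drop the service key."""
    env = {k: v for k, v in os.environ.items() if k != "ANTHROPIC_ENVIRONMENT_KEY"}
    env["SESSION_SECRET"] = secret
    return env


def launch_sandbox(image: str, session_id: str, workdir: str, network: str, secret: str) -> None:
    """Run the sandbox and raise an exception if it exits with a nonzero status."""
    command = sandbox_command(image, session_id, workdir, network)
    subprocess.run(command, env=client_env(secret), check=True)
```

Anyone with access to the Docker daemon can still read the container’s environment with `docker inspect`, so restrict that access as well.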

## What Anthropic cannot do for you

* **Know that your key leaked.** Anthropic can detect anomalous usage patterns, but it cannot know that your key was compromised. If you suspect `ANTHROPIC_ENVIRONMENT_KEY` leaked, revoke it and generate a replacement immediately. Revocation is checked on every request, so it takes effect on the worker’s next call.
* **Verify your worker build.** Anthropic does not inspect your sandbox image or runtime. A supply-chain compromise in your image is not detectable from Anthropic’s side.
* **Isolate tools inside your sandbox.** Anthropic’s security boundary stops at the sandbox. How you isolate individual tool executions from each other inside that boundary is entirely your responsibility.
* **Enforce a permission policy against code on the worker’s host.** A [permission policy](https://platform.claude.com/docs/en/managed-agents/permission-policies) determines whether the model’s call to a tool runs. It doesn’t stop code on the same host, including `bash` commands that the agent runs, from reaching a custom tool’s code or credentials directly. If a custom tool needs `always_ask` or `auto`, serve it from a process that the sandbox can’t reach.
* **Enforce data retention in your environment.** Once session content reaches your worker, it is outside Anthropic’s data lifecycle controls.
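
Because redaction and retention happen on your side, the worker’s logging setup is one place to enforce them. The following is a minimal sketch, assuming your worker logs through Python’s standard `logging` module and writes `*.log` files to a single directory. The class name, function name, and placeholder text are hypothetical, and the retention period comes from your own policy.

```python
import logging
import time
from collections.abc import Iterable
from pathlib import Path


class RedactingFormatter(logging.Formatter):
    """Replace known credential values in formatted output (hypothetical helper)."""

    def __init__(self, secrets: Iterable[str], fmt: str = "%(levelname)s %(message)s"):
        super().__init__(fmt)
        # Skip empty values, and replace longer values first so that a secret
        # containing another secret is removed whole.
        self._secrets = sorted((s for s in secrets if s), key=len, reverse=True)

    def format(self, record: logging.LogRecord) -> str:
        # Redact after formatting so that arguments and tracebacks are covered too.
        text = super().format(record)
        for secret in self._secrets:
            text = text.replace(secret, "[REDACTED]")
        return text


def purge_expired(log_dir: Path, max_age_days: float) -> list[Path]:
    """Delete log files last modified before the retention cutoff."""
    cutoff = time.time() - max_age_days * 86400
    removed = []
    # Assumption: all session logs are *.log files directly under log_dir.
    for path in sorted(log_dir.glob("*.log")):
        if path.is_file() and path.stat().st_mtime < cutoff:
            path.unlink()
            removed.append(path)
    return removed
```

Attach the formatter to each handler with `handler.setFormatter(...)`. It matches exact values only, so it misses encoded or partial copies of a credential. Treat it as a backstop rather than a substitute for keeping credentials out of log calls.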

## Worker credentials on cloud platforms

If you use Managed Agents through a cloud platform, your worker authenticates with that platform’s credentials instead of the environment service key. See [Worker authentication on cloud platforms](https://platform.claude.com/docs/en/managed-agents/self-hosted-sandboxes#worker-authentication-on-cloud-platforms).

On every cloud platform, run tool calls where they can’t reach the worker’s cloud credentials or the cloud metadata server. Code that reaches either one can act with the worker’s cloud permissions.
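
One way to check this is to run a probe from the same place your tool calls run. The following is a minimal sketch, assuming AWS or Google Cloud. The endpoint and variable lists cover common defaults and are not exhaustive, and the helper names are hypothetical.

```python
import socket
from collections.abc import Iterable, Mapping

# Assumption: common metadata endpoints on AWS and Google Cloud, not an exhaustive list.
METADATA_ENDPOINTS = [
    ("169.254.169.254", 80),
    ("metadata.google.internal", 80),
]

# Assumption: common variables that hold or point to cloud credentials.
CREDENTIAL_VARS = [
    "AWS_ACCESS_KEY_ID",
    "AWS_SECRET_ACCESS_KEY",
    "AWS_SESSION_TOKEN",
    "AWS_WEB_IDENTITY_TOKEN_FILE",
    "GOOGLE_APPLICATION_CREDENTIALS",
]


def can_connect(host: str, port: int, timeout: float = 2.0) -> bool:
    """Return True if a TCP connection to host:port succeeds."""
    try:
        with socket.create_connection((host, port), timeout=timeout):
            return True
    except OSError:  # covers refused connections, timeouts, and DNS failures
        return False


def find_exposures(env: Mapping[str, str], endpoints: Iterable[tuple[str, int]]) -> list[str]:
    """List credential variables that are set and endpoints that are reachable."""
    found = [f"set: {name}" for name in CREDENTIAL_VARS if env.get(name)]
    found += [f"reachable: {host}:{port}" for host, port in endpoints if can_connect(host, port)]
    return found
```

Call `find_exposures(os.environ, METADATA_ENDPOINTS)` at sandbox startup and refuse to serve the session if it returns anything. An empty result doesn’t prove isolation. For example, the probe doesn’t look for credential files mounted into the sandbox.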

On Claude Models on Google Cloud (Anthropic managed), use a separate Google Cloud project for each untrusted workload. The worker’s IAM role applies to every workspace in the project, so separate workspaces in one project don’t limit what the worker can reach. See [Access on cloud platforms](https://platform.claude.com/docs/en/manage-claude/workspaces#access-on-cloud-platforms).
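
You can check this rule before you deploy. The following is a minimal sketch, assuming you keep your own inventory of workloads and the project each one runs in. The `Workload` type, its fields, and the function name are hypothetical.

```python
from collections import defaultdict
from collections.abc import Iterable
from dataclasses import dataclass


@dataclass(frozen=True)
class Workload:
    """One entry in a hypothetical deployment inventory."""

    name: str
    project: str
    untrusted: bool


def shared_projects(workloads: Iterable[Workload]) -> dict[str, list[str]]:
    """Return projects in which an untrusted workload runs alongside another workload."""
    by_project = defaultdict(list)
    # Group by project, not workspace, because the IAM role covers the whole project.
    for workload in workloads:
        by_project[workload.project].append(workload)
    return {
        project: sorted(w.name for w in members)
        for project, members in by_project.items()
        if len(members) > 1 and any(w.untrusted for w in members)
    }
```

Failing the deployment when the result is non-empty keeps an untrusted workload from landing in a shared project by mistake.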