---
title: Self-hosted sandboxes
url: https://platform.claude.com/docs/en/managed-agents/self-hosted-sandboxes
description: Run Claude Managed Agents sessions in self-hosted sandboxes, keeping tool execution, files, and network egress in your own infrastructure.
featureMetadata:
  topic:
    title: Managed Agents
    url: https://platform.claude.com/docs/en/managed-agents/overview
  status: beta
  betaHeader: managed-agents-2026-04-01
  zdr:
    eligibility: not-eligible
    note: Not eligible for ZDR, except for self-hosted Managed Agents under Legacy ZDR. Sessions are stateful resources; transcripts persist until you delete them.
  supportedModels:
    - claude-fable-5-2
    - claude-mythos-5-2
    - claude-fable-5-1
    - claude-mythos-5-1
    - claude-fable-5
    - claude-mythos-5
    - claude-mythos-preview
    - claude-opus-5-6
    - claude-opus-5-5
    - claude-opus-5
    - claude-sonnet-5-6
    - claude-sonnet-5-5
    - claude-sonnet-5
    - claude-haiku-5-5
    - claude-haiku-4-5-20251001
    - claude-opus-4-8
    - claude-opus-4-7
    - claude-opus-4-6
    - claude-sonnet-4-6
    - claude-opus-4-5-20251101
  supportedPlatforms:
    Claude API: beta
    Claude Platform on AWS: beta
    Claude Models on Google Cloud (Anthropic managed):
      availability: beta
      note: You write your own worker, which calls the Environments Work endpoints.
---

Self-hosted sandboxes move the agent’s tool execution from Anthropic-managed cloud sandboxes into infrastructure you control, while Anthropic keeps running the agent. To learn what that means and decide whether it fits your agent, see [Choosing an agent environment](https://platform.claude.com/docs/en/managed-agents/choosing-an-environment).

To run the whole Managed Agents service on your own infrastructure, not only the sandboxes, see [self-hosted Claude Managed Agents](https://platform.claude.com/docs/en/managed-agents/self-hosted).

## How it works

A `self_hosted` environment acts as a work queue. You run an **environment worker**, a process on your own infrastructure that serves that queue:

1. You create a [session](https://platform.claude.com/docs/en/managed-agents/sessions) that targets the environment. Anthropic enqueues the session as a work item.
2. Your worker claims the work item and downloads the agent’s [skills](https://platform.claude.com/docs/en/managed-agents/skills) and the session’s [memory stores](https://platform.claude.com/docs/en/managed-agents/memory).
3. Claude runs on Anthropic’s side and requests tool calls. Your worker runs each call locally and posts the result back.
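
The loop above can be sketched as a toy, in-process model. It is an illustration of the flow, not the prebuilt worker or the Environments Work API: `WorkItem`, `run_tool`, and `serve_queue` are hypothetical names, a local `queue.Queue` stands in for the environment, and the skill and memory store downloads are left out.

```python
import queue
import subprocess
import tempfile
from dataclasses import dataclass, field


@dataclass
class WorkItem:
    """Hypothetical stand-in for a queued session."""

    session_id: str
    # Simplification: the calls are fixed up front. In a real session, Claude
    # chooses each call after it receives the previous result.
    tool_calls: list[str]
    results: list[str] = field(default_factory=list)


def run_tool(command: str, workdir: str) -> str:
    """Run one tool call on this host and return its stdout and stderr."""
    completed = subprocess.run(
        ["/bin/bash", "-c", command],
        cwd=workdir,
        capture_output=True,
        text=True,
        timeout=60,
    )
    return completed.stdout + completed.stderr


def serve_queue(work_queue: queue.Queue, workdir: str) -> list[WorkItem]:
    """Claim work items until the queue is empty (a real worker keeps polling)."""
    finished = []
    while True:
        try:
            item = work_queue.get_nowait()  # Step 2: claim the work item.
        except queue.Empty:
            return finished
        for command in item.tool_calls:
            # Step 3: run the call locally. Appending stands in for posting back.
            item.results.append(run_tool(command, workdir))
        finished.append(item)


if __name__ == "__main__":
    pending = queue.Queue()
    pending.put(WorkItem("session-1", ["echo hello"]))  # Step 1: enqueue.
    with tempfile.TemporaryDirectory() as demo_dir:
        for done_item in serve_queue(pending, demo_dir):
            print(done_item.session_id, done_item.results)  # session-1 ['hello\n']
```

The worker pulls work from the queue rather than accepting inbound connections, which is consistent with it needing only outbound HTTPS.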

Tool inputs and outputs still flow to Managed Agents on Anthropic’s side, so the model can receive results and decide what to do next. Anthropic stores skills and memory stores, and your sandbox holds a copy of them for the session. To learn where each part of a session runs, see [What the sandbox can and cannot do](https://platform.claude.com/docs/en/managed-agents/secure-deployment-risks#what-the-sandbox-can-and-cannot-do).

Self-hosted sandboxes support every Claude model available in Managed Agents. You configure the model on the agent, not the environment.

The `ant` CLI and the Python, TypeScript, and Go SDKs ship prebuilt workers. Sandbox providers such as Cloudflare, Daytona, and Modal also publish their own [platform guides](https://platform.claude.com/docs/en/managed-agents/self-hosted-sandboxes#platform-guides).

## Quickstart

This quickstart runs one always-on worker with the `ant` CLI, sends it a session, and confirms that the agent’s tool calls ran on your host.

### Prerequisites

These steps use the Claude API and the `ant` worker. For what changes on a cloud platform, see [Worker authentication on cloud platforms](https://platform.claude.com/docs/en/managed-agents/self-hosted-sandboxes#worker-authentication-on-cloud-platforms).

* **An agent:** If you don’t have one, complete [Get started with Claude Managed Agents](https://platform.claude.com/docs/en/managed-agents/quickstart) first and note the agent ID.
* **A Linux or macOS host:** The host needs `/bin/bash` at that exact path. The worker needs only outbound HTTPS.
* **A Claude API key:** You use it from your own machine to create sessions and read queue stats. Keep it off the worker host, where agent tool calls could read it.
* **The `ant` CLI or the SDK on your own machine:** The stats and session steps in this quickstart run there, not on the worker host. Install the CLI with the same commands that [Run your first session](https://platform.claude.com/docs/en/managed-agents/self-hosted-sandboxes#run-your-first-session) uses for the worker host, or install the SDK as described in [SDKs, CLI, and libraries](https://platform.claude.com/docs/en/cli-sdks-libraries/overview).

<Note>
  On macOS, the worker’s bash tool runs the system Bash 3.2 at `/bin/bash`, even if you install a newer Bash with Homebrew. To use memory stores on macOS, first [prepare the macOS host](https://platform.claude.com/docs/en/managed-agents/self-hosted-sandboxes-memory#prepare-a-macos-host).
</Note>
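
You can check the host prerequisites before you start the worker. The following is a minimal sketch to run on the worker host. `preflight` is a hypothetical helper, and it assumes that a stray Claude API key would appear as the `ANTHROPIC_API_KEY` environment variable, so it doesn’t find keys stored in files.

```python
import os
import platform
from collections.abc import Mapping


def preflight(
    env: Mapping[str, str], system: str, bash_path: str = "/bin/bash"
) -> list[str]:
    """Hypothetical helper: return a list of problems with the worker host."""
    problems = []
    # platform.system() reports "Darwin" on macOS.
    if system not in ("Linux", "Darwin"):
        problems.append(f"unsupported operating system: {system}")
    # The worker needs Bash at this exact path, not just somewhere on PATH.
    if not os.access(bash_path, os.X_OK):
        problems.append(f"{bash_path} is missing or not executable")
    # Assumption: only the environment variable is checked, not files on disk.
    if env.get("ANTHROPIC_API_KEY"):
        problems.append("ANTHROPIC_API_KEY is set where tool calls could read it")
    return problems


if __name__ == "__main__":
    found = preflight(os.environ, platform.system())
    print("\n".join(found) if found else "Host looks ready.")
```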

### Run your first session

<Steps>
  <Step title="Create a self-hosted environment">
    In the Claude Console, go to the [Environments](https://platform.claude.com/environments) page (`platform.claude.com/environments`), click **Create environment**, and under **Hosting** select **Self-hosted**.

    You can also create the environment through the API. Either way, note the environment ID, because later steps use it.

    <CodeGroup defaultLanguage="CLI">
      ```bash cURL
      curl -sS --fail-with-body https://api.anthropic.com/v1/environments \
        -H "x-api-key: $ANTHROPIC_API_KEY" \
        -H "anthropic-version: 2026-10-21" \
        -H "anthropic-beta: managed-agents-2026-04-01" \
        -H "content-type: application/json" \
        -d '{
          "name": "self-hosted",
          "config": {"type": "self_hosted"}
        }'
      ```

      <CodeGroupItem>
        ```bash CLI
        ant apply environment.yaml
        ```

        <File filename="environment.yaml">
          ```yaml
          # yaml-language-server: $schema=https://platform.claude.com/schemas/ant/beta/environment.json
          name: self-hosted
          config:
            type: self_hosted
          ```
        </File>
      </CodeGroupItem>

      ```python Python
      import anthropic

      client = anthropic.Anthropic()

      environment = client.beta.environments.create(
          name="self-hosted", config={"type": "self_hosted"}
      )
      print(environment.id)
      ```

      ```typescript TypeScript
      import Anthropic from "@anthropic-ai/sdk";

      const client = new Anthropic();

      const environment = await client.beta.environments.create({
        name: "self-hosted",
        config: { type: "self_hosted" }
      });
      console.log(environment.id);
      ```

      ```csharp C#
      using Anthropic;
      using Anthropic.Models.Beta.Environments;

      var client = new AnthropicClient();

      var environment = await client.Beta.Environments.Create(
          new EnvironmentCreateParams
          {
              Name = "self-hosted",
              Config = new BetaSelfHostedConfigParams(),
          }
      );
      Console.WriteLine(environment.ID);
      ```

      ```go Go
      package main

      import (
      	"context"
      	"fmt"

      	"github.com/anthropics/anthropic-sdk-go/v2"
      )

      func main() {
      	client := anthropic.NewClient()

      	environment, err := client.Beta.Environments.New(context.Background(), anthropic.BetaEnvironmentNewParams{
      		Name: "self-hosted",
      		Config: anthropic.BetaEnvironmentNewParamsConfigUnion{
      			OfSelfHosted: &anthropic.BetaSelfHostedConfigParams{},
      		},
      	})
      	if err != nil {
      		panic(err)
      	}
      	fmt.Println(environment.ID)
      }
      ```

      ```java Java
      import com.anthropic.client.okhttp.AnthropicOkHttpClient;
      import com.anthropic.models.beta.environments.BetaSelfHostedConfigParams;
      import com.anthropic.models.beta.environments.EnvironmentCreateParams;

      void main() {
          var client = AnthropicOkHttpClient.fromEnv();

          var environment = client.beta().environments().create(
              EnvironmentCreateParams.builder()
                  .name("self-hosted")
                  .config(BetaSelfHostedConfigParams.builder().build())
                  .build()
          );
          IO.println(environment.id());
      }
      ```

      ```php PHP
      use Anthropic\Client;

      $client = new Client();

      $environment = $client->beta->environments->create(
          name: 'self-hosted',
          config: ['type' => 'self_hosted'],
      );
      echo $environment->id, PHP_EOL;
      ```

      ```ruby Ruby
      require "anthropic"

      client = Anthropic::Client.new

      environment = client.beta.environments.create(
        name: "self-hosted",
        config: {type: :self_hosted}
      )
      puts environment.id
      ```

      ```rust Rust
      use anthropic::{
          Client,
          types::beta::environments::{BetaSelfHostedConfigParams, EnvironmentCreateParams},
      };

      #[tokio::main]
      async fn main() -> anthropic::Result<()> {
          let client = Client::from_env()?;

          let config = BetaSelfHostedConfigParams::new();
          let params = EnvironmentCreateParams::new("self-hosted").config(config);
          let environment = client.beta().environments().create(params).await?;
          println!("{}", environment.id);
          Ok(())
      }
      ```

      ```hcl Terraform
      resource "anthropic_beta_environment" "self_hosted" {
        name = "self-hosted"
        config = {
          self_hosted = {}
        }
      }
      ```
    </CodeGroup>
  </Step>

  <Step title="Generate an environment key">
    In the Console, open the environment and click **Generate environment key**. The environment key authenticates the worker to its queue. You can generate one only in the Console, even for an environment you created through the API.

    Export the environment ID and key on the worker host:

    ```bash
    export ANTHROPIC_ENVIRONMENT_KEY="sk-ant-oat01-..."
    export ANTHROPIC_ENVIRONMENT_ID="env_..."
    ```
  </Step>

  <Step title="Install the ant CLI">
    Run this on the worker host.

    <Tabs noDeepLinks>
      <Tab title="curl (macOS, Linux, WSL)">
        ```bash
        curl -fsSL https://platform.claude.com/install/ant.sh | sh
        ```
      </Tab>

      <Tab title="Homebrew (macOS)">
        ```bash
        brew install anthropics/tap/ant
        ```
      </Tab>

      <Tab title="go install">
        You can also install the CLI from source with `go install`, which requires Go 1.26.11 or later.

        ```bash
        go install github.com/anthropics/anthropic-cli/v2/cmd/ant@latest
        ```

        `go install` places the binary in `$(go env GOPATH)/bin`. Add that directory to your `PATH` if it isn’t already there:

        ```bash
        export PATH="$PATH:$(go env GOPATH)/bin"
        ```
      </Tab>
    </Tabs>

    On Windows, you can install the CLI inside [Windows Subsystem for Linux (WSL)](https://learn.microsoft.com/windows/wsl/install) with the curl command. If you sign in with the CLI inside WSL, also run your code there so that it finds your sign-in.

    Check the installation:

    ```bash
    ant --version
    ```
  </Step>

  <Step title="Start the worker">
    Create the working directory, then start the worker with `--workdir` set to it. Without the flag, the worker uses the current directory.

    <Tabs>
      <Tab title="Linux">
        Use `/workspace`, where Anthropic’s cloud sandboxes keep skills and repositories.

        ```bash
        sudo mkdir -p /workspace && sudo chown "$USER" /workspace
        ant beta:worker poll --workdir /workspace
        ```
      </Tab>

      <Tab title="macOS">
        The root volume is read-only, so `mkdir` can’t create `/workspace`. Use a directory under your home directory instead. If the agent uses skills, add this directory’s full path (`echo ~/workspace` prints it) to the agent’s system prompt, as described in [Sandbox filesystem](https://platform.claude.com/docs/en/managed-agents/self-hosted-sandboxes-reference#sandbox-filesystem).

        ```bash
        mkdir -p ~/workspace
        ant beta:worker poll --workdir ~/workspace
        ```
      </Tab>
    </Tabs>

    The worker reads the two variables you exported and polls until you stop it.
  </Step>

  <Step title="Verify the worker is connected">
    On your own machine, set `ANTHROPIC_API_KEY` to your Claude API key (not the environment key) and `ANTHROPIC_ENVIRONMENT_ID` to the environment ID. In the SDK examples, the environment ID variable is `environment_id` (Python, Ruby, Rust), `environmentId` (TypeScript, Java, C#), `environmentID` (Go), or `$environmentId` (PHP). Then confirm that `workers_polling` (`workersPolling` in Java and PHP, `WorkersPolling` in C# and Go) is at least 1:

    <CodeGroup>
      ```bash cURL
      curl -sS --fail-with-body "https://api.anthropic.com/v1/environments/$ANTHROPIC_ENVIRONMENT_ID/work/stats" \
        -H "x-api-key: $ANTHROPIC_API_KEY" \
        -H "anthropic-version: 2026-10-21" \
        -H "anthropic-beta: managed-agents-2026-04-01"
      ```

      ```bash CLI
      ant beta:environments:work stats --environment-id "$ANTHROPIC_ENVIRONMENT_ID"
      ```

      ```python Python
      import anthropic

      client = anthropic.Anthropic()

      stats = client.beta.environments.work.stats(environment_id)
      print(f"workers_polling={stats.workers_polling}")
      ```

      ```typescript TypeScript
      import Anthropic from "@anthropic-ai/sdk";

      const client = new Anthropic();

      const stats = await client.beta.environments.work.stats(environmentId);

      console.log(`workers_polling=${stats.workers_polling}`);
      ```

      ```csharp C#
      using Anthropic;

      var client = new AnthropicClient();

      var stats = await client.Beta.Environments.Work.Stats(environmentId);

      Console.WriteLine($"workers_polling={stats.WorkersPolling}");
      ```

      ```go Go
      client := anthropic.NewClient()

      stats, err := client.Beta.Environments.Work.Stats(
      	context.Background(),
      	environmentID,
      	anthropic.BetaEnvironmentWorkStatsParams{},
      )
      if err != nil {
      	panic(err)
      }

      fmt.Printf("workers_polling=%d\n", stats.WorkersPolling)
      ```

      ```java Java
      var client = AnthropicOkHttpClient.fromEnv();

      var stats = client.beta().environments().work().stats(environmentId);

      IO.println("workers_polling=" + stats.workersPolling().orElse(null));
      ```

      ```php PHP
      use Anthropic\Client;

      $client = new Client();

      $stats = $client->beta->environments->work->stats($environmentId);

      printf("workers_polling=%d\n", $stats->workersPolling);
      ```

      ```ruby Ruby
      require "anthropic"

      client = Anthropic::Client.new

      stats = client.beta.environments.work.stats(environment_id)

      puts "workers_polling=#{stats.workers_polling}"
      ```

      ```rust Rust
      let client = anthropic::Client::from_env()?;

      let work = client.beta().environments().work();
      let stats = work.stats(environment_id).await?;

      println!("workers_polling={}", stats.workers_polling.unwrap_or(0));
      ```
    </CodeGroup>

    If `workers_polling` (java, php: `workersPolling`; csharp, go: `WorkersPolling`) stays at 0, see [Troubleshooting](https://platform.claude.com/docs/en/managed-agents/self-hosted-sandboxes-operations#troubleshooting).
  </Step>

  <Step title="Start a session">
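    On your own machine, set `AGENT_ID` to your agent’s ID. In the SDK examples, the variable is `agent_id` (Python, Ruby, Rust), `agentId` (TypeScript, Java, C#), `agentID` (Go), or `$agentId` (PHP), and the client is the one from the previous step. Create a session that targets the environment, then send it a task: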

    <CodeGroup>
      ```bash cURL
      # Create a session and capture its ID from the response (requires jq)
      SESSION_ID=$(curl -sS --fail-with-body https://api.anthropic.com/v1/sessions \
        -H "x-api-key: $ANTHROPIC_API_KEY" \
        -H "anthropic-version: 2026-10-21" \
        -H "anthropic-beta: managed-agents-2026-04-01" \
        -H "content-type: application/json" \
        -d '{
          "agent": "'"$AGENT_ID"'",
          "environment_id": "'"$ANTHROPIC_ENVIRONMENT_ID"'"
        }' | jq -r '.id')

      # Send it a task
      curl -sS --fail-with-body "https://api.anthropic.com/v1/sessions/$SESSION_ID/events" \
        -H "x-api-key: $ANTHROPIC_API_KEY" \
        -H "anthropic-version: 2026-10-21" \
        -H "anthropic-beta: managed-agents-2026-04-01" \
        -H "content-type: application/json" \
        -d '{
          "events": [
            {
              "type": "user.message",
              "content": [
                {
                  "type": "text",
                  "text": "Write the output of \"uname -a\" to hello.txt in your working directory."
                }
              ]
            }
          ]
        }'
      ```

      ```bash CLI
      # Create a session
      ant beta:sessions create \
        --agent "$AGENT_ID" \
        --environment-id "$ANTHROPIC_ENVIRONMENT_ID"

      # Send it a task: SESSION_ID is the ID from the create response
      ant beta:sessions:events send --session-id "$SESSION_ID" <<'YAML'
      events:
        - type: user.message
          content:
            - type: text
              text: Write the output of "uname -a" to hello.txt in your working directory.
      YAML
      ```

      ```python Python
      session = client.beta.sessions.create(
          agent=agent_id,
          environment_id=environment_id,
      )

      client.beta.sessions.events.send(
          session.id,
          events=[
              {
                  "type": "user.message",
                  "content": [
                      {
                          "type": "text",
                          "text": 'Write the output of "uname -a" to hello.txt in your working directory.',
                      },
                  ],
              },
          ],
      )
      ```

      ```typescript TypeScript
      const session = await client.beta.sessions.create({
        agent: agentId,
        environment_id: environmentId
      });

      await client.beta.sessions.events.send(session.id, {
        events: [
          {
            type: "user.message",
            content: [
              {
                type: "text",
                text: 'Write the output of "uname -a" to hello.txt in your working directory.'
              }
            ]
          }
        ]
      });
      ```

      ```csharp C#
      var session = await client.Beta.Sessions.Create(new()
      {
          Agent = agentId,
          EnvironmentID = environmentId,
      });

      await client.Beta.Sessions.Events.Send(session.ID, new()
      {
          Events =
          [
              new BetaManagedAgentsUserMessageEventParams
              {
                  Content =
                  [
                      new BetaManagedAgentsTextBlock
                      {
                          Text = "Write the output of \"uname -a\" to hello.txt in your working directory.",
                      },
                  ],
              },
          ],
      });
      ```

      ```go Go
      session, err := client.Beta.Sessions.New(context.Background(), anthropic.BetaSessionNewParams{
      	Agent:         anthropic.BetaSessionNewParamsAgentUnion{OfString: anthropic.String(agentID)},
      	EnvironmentID: environmentID,
      })
      if err != nil {
      	panic(err)
      }

      _, err = client.Beta.Sessions.Events.Send(context.Background(), session.ID, anthropic.BetaSessionEventSendParams{
      	Events: []anthropic.BetaManagedAgentsEventParamsUnion{{
      		OfUserMessage: &anthropic.BetaManagedAgentsUserMessageEventParams{
      			Content: []anthropic.BetaManagedAgentsUserMessageEventParamsContentUnion{{
      				OfText: &anthropic.BetaManagedAgentsTextBlockParam{
      					Text: "Write the output of \"uname -a\" to hello.txt in your working directory.",
      				},
      			}},
      		},
      	}},
      })
      if err != nil {
      	panic(err)
      }
      ```

      ```java Java
      var session = client.beta().sessions().create(SessionCreateParams.builder()
          .agent(agentId)
          .environmentId(environmentId)
          .build());

      client.beta().sessions().events().send(
          session.id(),
          EventSendParams.builder()
              .addEvent(BetaManagedAgentsUserMessageEventParams.builder()
                  .addTextContent("Write the output of \"uname -a\" to hello.txt in your working directory.")
                  .build())
              .build());
      ```

      ```php PHP
      $session = $client->beta->sessions->create(
          agent: $agentId,
          environmentID: $environmentId,
      );

      $client->beta->sessions->events->send(
          $session->id,
          events: [
              [
                  'type' => 'user.message',
                  'content' => [['type' => 'text', 'text' => 'Write the output of "uname -a" to hello.txt in your working directory.']],
              ],
          ],
      );
      ```

      ```ruby Ruby
      session = client.beta.sessions.create(
        agent: agent_id,
        environment_id: environment_id
      )

      client.beta.sessions.events.send_(
        session.id,
        events: [
          {
            type: :"user.message",
            content: [{type: :text, text: 'Write the output of "uname -a" to hello.txt in your working directory.'}]
          }
        ]
      )
      ```

      ```rust Rust
      let params = SessionCreateParams::builder()
          .agent(agent_id)
          .environment_id(environment_id)
          .build();
      let session = client.beta().sessions().create(params).await?;

      let task = r#"Write the output of "uname -a" to hello.txt in your working directory."#;
      let params = EventSendParams::builder()
          .session_id(&session.id)
          .add_event(BetaManagedAgentsEventParams::user_message(task))
          .build();
      client.beta().sessions().events().send(params).await?;
      ```
    </CodeGroup>

    The session waits in the environment’s queue until a worker claims it. If no worker is connected, the session stays queued rather than failing.
  </Step>

  <Step title="Confirm the tools ran on your host">
    On the worker host, read the file the agent wrote:

    <Tabs>
      <Tab title="Linux">
        ```bash
        cat /workspace/hello.txt
        ```
      </Tab>

      <Tab title="macOS">
        ```bash
        cat ~/workspace/hello.txt
        ```
      </Tab>
    </Tabs>

    The file describes your own host’s kernel, so the agent’s tool calls ran there. To follow the agent’s work in real time, see [Session event stream](https://platform.claude.com/docs/en/managed-agents/events-and-streaming).
  </Step>
</Steps>
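
A session stays queued until a worker claims it, so a script that automates the quickstart has to wait at two points: for the worker to connect, and for `hello.txt` to appear. The following is a minimal sketch of both checks. `wait_until`, `has_polling_worker`, and `ran_on_this_host` are hypothetical helpers, and the timeout and interval are arbitrary values.

```python
import subprocess
import time
from collections.abc import Callable
from pathlib import Path
from typing import Optional


def wait_until(
    check: Callable[[], bool], timeout_s: float = 120.0, interval_s: float = 2.0
) -> bool:
    """Hypothetical helper: retry check until it passes or the timeout expires."""
    deadline = time.monotonic() + timeout_s  # Defaults are arbitrary assumptions.
    while True:
        if check():
            return True
        if time.monotonic() >= deadline:
            return False
        time.sleep(interval_s)


def has_polling_worker(workers_polling: Optional[int]) -> bool:
    """Treat a missing count as 0 workers."""
    return (workers_polling or 0) >= 1


def ran_on_this_host(path: Path) -> bool:
    """Return True if the file contains this host's own `uname -a` output."""
    if not path.is_file():
        return False
    local = subprocess.run(
        ["uname", "-a"], capture_output=True, text=True, check=True
    ).stdout.strip()
    return local in path.read_text()


if __name__ == "__main__":
    # Simulated stats readings: the worker connects on the third check.
    readings = iter([None, 0, 1])
    print(wait_until(lambda: has_polling_worker(next(readings)), interval_s=0.01))  # True
```

On your own machine, pass `client.beta.environments.work.stats(environment_id).workers_polling` to `has_polling_worker` inside the lambda. On the worker host, use `wait_until(lambda: ran_on_this_host(Path("/workspace/hello.txt")))`, or `Path.home() / "workspace" / "hello.txt"` on macOS.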

## Worker authentication on cloud platforms

If you use Managed Agents through one of the following cloud platforms, your worker authenticates with that platform’s credentials. Environment keys generated in the Claude Console don’t work there. The calls you make from your own machine also use the platform’s credentials instead of a Claude API key. For how those calls change, see [Making requests on Claude Models on Google Cloud (Anthropic managed)](https://platform.claude.com/docs/en/build-with-claude/claude-models-on-google-cloud/anthropic-managed#making-requests) or [Making requests on Claude Platform on AWS](https://platform.claude.com/docs/en/build-with-claude/claude-platform-on-aws#making-requests).

### Claude Platform on AWS

On [Claude Platform on AWS](https://platform.claude.com/docs/en/build-with-claude/claude-platform-on-aws), the worker authenticates with AWS IAM (SigV4) or an [API key generated in the AWS Console](https://platform.claude.com/docs/en/build-with-claude/claude-platform-on-aws#api-key-authentication).

Attach the [`AnthropicSelfHostedEnvironmentAccess`](https://platform.claude.com/docs/en/api/claude-platform-on-aws-iam-actions#managed-policies) managed policy to the IAM principal your worker runs as. That principal also needs two AWS Security Token Service (AWS STS) actions: `sts:GetWebIdentityToken` and `sts:TagGetWebIdentityToken`. Grant both in a policy of your own, as shown in [IAM policies](https://platform.claude.com/docs/en/build-with-claude/claude-platform-on-aws#iam-policies).
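
As a rough sketch, the following script prints an IAM policy document that allows those two actions. The `sts_policy` function is hypothetical. The `"Resource": "*"` scope and the conditions on `sts:GetWebIdentityToken` follow the example policy on the linked page.

```python
import json


def sts_policy() -> dict:
    """Hypothetical helper: build a policy with the two AWS STS actions."""
    return {
        "Version": "2012-10-17",  # IAM policy language version.
        "Statement": [
            {
                "Effect": "Allow",
                "Action": "sts:TagGetWebIdentityToken",
                "Resource": "*",
            },
            {
                "Effect": "Allow",
                "Action": "sts:GetWebIdentityToken",
                "Resource": "*",
                "Condition": {
                    "ForAnyValue:StringEquals": {
                        "sts:IdentityTokenAudience": [
                            "https://api.anthropic.com",
                            "https://platform.claude.com",
                        ]
                    },
                    "StringEquals": {
                        "aws:CalledViaLast": "aws-external-anthropic.amazonaws.com"
                    },
                },
            },
        ],
    }


if __name__ == "__main__":
    print(json.dumps(sts_policy(), indent=2))
```

Attach the resulting policy alongside the managed policy, not in place of it.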

### Claude Models on Google Cloud (Anthropic managed)

On [Claude Models on Google Cloud (Anthropic managed)](https://platform.claude.com/docs/en/build-with-claude/claude-models-on-google-cloud/anthropic-managed), you write your own worker instead of running a prebuilt one. Your worker calls the [Environments Work endpoints](https://platform.claude.com/docs/en/api/beta/environments/work) directly and authenticates with [Google Cloud credentials](https://platform.claude.com/docs/en/build-with-claude/claude-models-on-google-cloud/anthropic-managed#authentication).

Grant the worker’s Google Cloud identity `roles/claude.user` on the project. That role includes every permission that a worker needs. For the permission that each call needs, see [IAM permissions for environments](https://platform.claude.com/docs/en/api/claude-models-on-google-cloud-anthropic-managed-iam-permissions#environments). Keep the worker’s credentials out of reach of tool calls, as [Worker credentials on cloud platforms](https://platform.claude.com/docs/en/managed-agents/self-hosted-sandboxes-security#worker-credentials-on-cloud-platforms) describes.
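
One way to grant the role is with `gcloud projects add-iam-policy-binding`. This sketch assumes that the worker runs as a service account, and it prints the command for review instead of running it. The `grant_command` function, the project ID, and the service account address are hypothetical.

```python
import shlex


def grant_command(project_id: str, service_account: str) -> list[str]:
    """Hypothetical helper: build the gcloud arguments that grant the role."""
    return [
        "gcloud",
        "projects",
        "add-iam-policy-binding",
        project_id,
        # Assumption: the worker's identity is a service account.
        f"--member=serviceAccount:{service_account}",
        "--role=roles/claude.user",
    ]


if __name__ == "__main__":
    # Hypothetical project and service account.
    args = grant_command("my-project", "worker@my-project.iam.gserviceaccount.com")
    print(shlex.join(args))
```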

To follow [Run your first session](https://platform.claude.com/docs/en/managed-agents/self-hosted-sandboxes#run-your-first-session) with your own worker, make these changes:

* Skip “Generate an environment key,” “Install the ant CLI,” and “Start the worker.” Start your own worker instead, and give it the environment ID.
* Give your worker an ID that no other worker uses. Have it send that same ID in the `Anthropic-Worker-ID` header each time it [polls for work](https://platform.claude.com/docs/en/api/beta/environments/work/poll). The step “Verify the worker is connected” counts only workers that send this header.
* In the last step, look for the file in your worker’s working directory.

You still need the `ant` CLI or the SDK on your own machine, as [Prerequisites](https://platform.claude.com/docs/en/managed-agents/self-hosted-sandboxes#prerequisites) describes.
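
The worker ID must be unique across workers but stable across one worker’s polls. A minimal sketch is to generate the ID once at startup and reuse it on every poll request. The `WorkerIdentity` class and the `worker-` ID format are hypothetical, and authentication headers are left to your own code.

```python
import uuid


class WorkerIdentity:
    """Hypothetical helper: holds one ID for the lifetime of a worker process."""

    def __init__(self) -> None:
        # Generated once at startup. The "worker-<hex>" format is an assumption.
        self.worker_id = f"worker-{uuid.uuid4().hex}"

    def poll_headers(self, base_headers: dict[str, str]) -> dict[str, str]:
        """Return a copy of base_headers with the worker ID header added."""
        return {**base_headers, "Anthropic-Worker-ID": self.worker_id}


if __name__ == "__main__":
    identity = WorkerIdentity()
    # base_headers would carry your Google Cloud credentials in a real worker.
    print(identity.poll_headers({"accept": "application/json"}))
```

Create one `WorkerIdentity` per worker process, outside the polling loop, so that every poll sends the same value.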

## Session resources

Self-hosted sandboxes support `memory_store` resources only. If a session on a self-hosted environment includes a `file` or `github_repository` resource, the API rejects it with a 400 error. The message refers to `resources` in general and doesn’t name the type:

```text wrap
Environment env_... is a self-hosted environment. `resources` are not supported with self-hosted environments.
```

[Scheduled deployments](https://platform.claude.com/docs/en/managed-agents/scheduled-deployments) that target a self-hosted environment follow the same rule. To give a session its own input files, see [Stage files for a session](https://platform.claude.com/docs/en/managed-agents/self-hosted-sandboxes-per-session#stage-files-for-a-session).
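
Because the error message doesn’t name the rejected type, a check in your own code before you create the session can give a more specific answer. This is a minimal sketch: `unsupported_resource_types` is a hypothetical helper, and it assumes that each resource is a dictionary with a `type` field.

```python
# The only resource type that self-hosted sandboxes support.
SELF_HOSTED_RESOURCE_TYPES = {"memory_store"}


def unsupported_resource_types(resources: list[dict]) -> list[str]:
    """Hypothetical helper: list the types a self-hosted environment would reject."""
    # Assumption: each resource names its kind in a "type" field.
    requested = {resource["type"] for resource in resources}
    return sorted(requested - SELF_HOSTED_RESOURCE_TYPES)


if __name__ == "__main__":
    # Other resource fields are omitted for brevity.
    planned = [
        {"type": "memory_store"},
        {"type": "github_repository"},
        {"type": "file"},
    ]
    print(unsupported_resource_types(planned))  # ['file', 'github_repository']
```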

## Self-hosted sandboxes and MCP tunnels

Self-hosting controls *where the agent’s code runs*. [MCP tunnels](https://platform.claude.com/docs/en/agents-and-tools/mcp-tunnels/overview) control *how Anthropic reaches MCP servers in your network*. The two are independent:

* A session in Anthropic’s cloud sandboxes can reach private MCP servers through a tunnel. For example, a private MCP server might sit in front of a database or an internal API behind your firewall.
* A self-hosted session can use either tunneled or public MCP servers.

Use both when you want execution and tool access to stay inside your boundary. To skip the tunnel, [wrap the MCP server as custom tools](https://platform.claude.com/docs/en/managed-agents/self-hosted-sandboxes-custom-tools#wrap-an-mcp-server-as-custom-tools) that your worker serves.

## Platform guides

The self-hosted sandbox pages describe how to build a worker on any sandboxing platform. For Kubernetes, use the Helm chart in [Run sandboxes on Kubernetes](https://platform.claude.com/docs/en/managed-agents/self-hosted-sandboxes-per-session#run-sandboxes-on-kubernetes). The following providers also publish guides for their own platforms:

* [AWS Lambda MicroVMs](https://docs.aws.amazon.com/lambda/latest/dg/microvms-integrations-claude-managed-agents.html)
* [Blaxel](https://docs.blaxel.ai/Tutorials/Claude-Managed-Agents)
* [Cloudflare](https://developers.cloudflare.com/sandbox/claude-managed-agents/)
* [Daytona](https://www.daytona.io/docs/en/guides/claude/claude-managed-agents)
* [E2B](https://e2b.dev/docs/agents/claude-managed-agents)
* [Fly.io](https://docs.sprites.dev/integrations/claude-managed-agents/)
* [GKE Agent Sandbox](https://github.com/GoogleCloudPlatform/kubernetes-engine-samples/tree/main/ai-ml/anthropic-agent-sandbox)
* [Modal](https://github.com/modal-labs/claude-managed-agents-modal-sandbox)
* [Namespace](https://namespace.so/docs/integrations/claude)
* [Superserve](https://docs.superserve.ai/integrations/managed-agents/claude-managed-agents)
* [Vercel](https://vercel.com/kb/guide/run-claude-managed-agent-tools-with-vercel-sandbox)

## Next steps

<CardGroup cols={2}>
  <Card title="Deploy self-hosted workers" icon="play" href="https://platform.claude.com/docs/en/managed-agents/self-hosted-sandboxes-workers">
    Choose a deployment pattern, run an always-on worker, or trigger workers from webhooks.
  </Card>

  <Card title="Run one sandbox per session" icon="cube" href="https://platform.claude.com/docs/en/managed-agents/self-hosted-sandboxes-per-session">
    Launch sandboxes with the Helm chart on Kubernetes, a spawn script, or the SDK poller.
  </Card>

  <Card title="Memory stores in self-hosted sandboxes" icon="brain" href="https://platform.claude.com/docs/en/managed-agents/self-hosted-sandboxes-memory">
    Prepare the host, configure sync, and handle read-only stores and conflicts.
  </Card>

  <Card title="Custom tools in self-hosted sandboxes" icon="tool" href="https://platform.claude.com/docs/en/managed-agents/self-hosted-sandboxes-custom-tools">
    Serve your own tools from the worker, including tools from an MCP server inside your network.
  </Card>

  <Card title="Monitor and troubleshoot self-hosted workers" icon="lightning" href="https://platform.claude.com/docs/en/managed-agents/self-hosted-sandboxes-operations">
    Read queue depth, stop sessions and workers cleanly, and fix common failures.
  </Card>

  <Card title="Self-hosted worker reference" icon="book" href="https://platform.claude.com/docs/en/managed-agents/self-hosted-sandboxes-reference">
    CLI flags, environment variables, filesystem paths, and SDK helper options.
  </Card>

  <Card title="Security model" icon="lock" href="https://platform.claude.com/docs/en/managed-agents/self-hosted-sandboxes-security">
    Shared responsibility model for self-hosted sandbox environments.
  </Card>
</CardGroup>

## Availability

Self-hosted sandboxes are in beta on every model.

### API support

#### Claude API, [Claude Platform on AWS](https://platform.claude.com/docs/en/build-with-claude/claude-platform-on-aws)

| API | Status | Models |
| ----- | ----- | ----- |
| [Managed Agents](https://platform.claude.com/docs/en/managed-agents/overview) | Beta | [All models](https://platform.claude.com/docs/en/models/overview) |

#### [Claude Models on Google Cloud (Anthropic managed)](https://platform.claude.com/docs/en/build-with-claude/claude-models-on-google-cloud/anthropic-managed)

| API | Status | Models |
| ----- | ----- | ----- |
| [Managed Agents](https://platform.claude.com/docs/en/managed-agents/overview) | Beta<sup>1</sup> | All models |

1. You write your own worker, which calls the Environments Work endpoints.

### Required beta headers

[Beta headers overview](https://platform.claude.com/docs/en/api/beta-headers)

Beta headers let you use experimental features and new model capabilities before they become part of the standard API. This feature requires the following header value:

* `managed-agents-2026-04-01`

### Data handling

[Data handling overview](https://platform.claude.com/docs/en/manage-claude/api-and-data-retention#feature-eligibility)

| Item | Zero data retention | HIPAA |
| ----- | ----- | ----- |
| Status | Not eligible | Not eligible |
| Details | Not eligible for ZDR, except for self-hosted Managed Agents under Legacy ZDR. Sessions are stateful resources; transcripts persist until you delete them. [Learn more](https://platform.claude.com/docs/en/managed-agents/self-hosted-data-and-access#how-long-data-is-kept) | Not eligible for HIPAA. Applies to all Managed Agents sub-features. |

Applicable endpoints:

* `/v1/agents`
* `/v1/sessions`
* `/v1/environments`