---
title: Self-hosted worker reference
url: https://platform.claude.com/docs/en/managed-agents/self-hosted-sandboxes-reference
description: "Reference for self-hosted sandbox workers: ant CLI flags, environment variables, host requirements, filesystem paths, and SDK helper options."
featureMetadata:
  topic:
    title: Managed Agents
    url: https://platform.claude.com/docs/en/managed-agents/overview
  status: beta
  betaHeader: managed-agents-2026-04-01
  zdr:
    eligibility: not-eligible
    note: Not eligible for ZDR, except for self-hosted Managed Agents under Legacy ZDR. Sessions are stateful resources; transcripts persist until you delete them.
  supportedModels:
    - claude-fable-5-2
    - claude-mythos-5-2
    - claude-fable-5-1
    - claude-mythos-5-1
    - claude-fable-5
    - claude-mythos-5
    - claude-mythos-preview
    - claude-opus-5-6
    - claude-opus-5-5
    - claude-opus-5
    - claude-sonnet-5-6
    - claude-sonnet-5-5
    - claude-sonnet-5
    - claude-haiku-5-5
    - claude-haiku-4-5-20251001
    - claude-opus-4-8
    - claude-opus-4-7
    - claude-opus-4-6
    - claude-sonnet-4-6
    - claude-opus-4-5-20251101
  supportedPlatforms:
    Claude API: beta
    Claude Platform on AWS: beta
---

This page documents the prebuilt workers that serve a `self_hosted` environment. For task-oriented guides, start with [Self-hosted sandboxes](https://platform.claude.com/docs/en/managed-agents/self-hosted-sandboxes) and [Deploy self-hosted workers](https://platform.claude.com/docs/en/managed-agents/self-hosted-sandboxes-workers).

## CLI commands and flags

| Command | Description |
| ----- | ----- |
| `ant beta:worker poll` | Claims work items from the environment’s queue and runs each session in process. With `--on-work`, calls your script for each work item instead. |
| `ant beta:worker run` | Handles one claimed session and exits. Use it as the entrypoint of a per-session sandbox. |

| Flag | Description |
| ----- | ----- |
| `--environment-id` | The environment to poll for work. Also reads from `ANTHROPIC_ENVIRONMENT_ID`. |
| `--environment-key` | Authenticates the worker with this environment. Also reads from `ANTHROPIC_ENVIRONMENT_KEY`. |
| `--workdir` | Directory where the worker downloads skills and where tools read and write files. Defaults to `.` (the current directory). The directory must exist before the worker starts. |
| `--on-work` | Script to call for each claimed work item instead of running tools in process. Receives session details as environment variables and the work item as JSON on standard input. |
| `--max-idle` | How long the worker waits while a session is idle before `ant beta:worker run` exits or `ant beta:worker poll` moves on to the next work item. Idle time with a [`requires_action` stop reason](https://platform.claude.com/docs/en/managed-agents/events-and-streaming#respond-when-the-session-goes-idle) does not count. Defaults to `60s`. Set it to `0` to turn off the timeout. With an `--on-work` script, `ant beta:worker poll` ignores this flag. Pass it instead to the `ant beta:worker run` command that your script starts. |
| `--max-concurrent-calls` | How many tool calls of a session can run at the same time. Defaults to `1`, so calls run one at a time. With a higher value, calls run concurrently under the [same rules as in the SDK](https://platform.claude.com/docs/en/managed-agents/self-hosted-sandboxes-reference#environment-worker). Set it to `-1` to turn the limit off. With an `--on-work` script, `ant beta:worker poll` ignores this flag. Pass it instead to the `ant beta:worker run` command that your script starts. |
| `--log-format` | Log output format. Use `json` for structured log ingestion. Defaults to `text`. |
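
The following minimal sketch shows where `--max-idle` and `--max-concurrent-calls` belong with and without `--on-work`. The `worker_commands` helper, the `./spawn.sh` script, and the flag values are hypothetical. The sketch assumes that flags take space-separated values, that `ant beta:worker run` accepts `--workdir`, and that the environment ID and key come from environment variables.

```python
import shlex
from typing import List, Optional, Tuple


def worker_commands(on_work: Optional[str]) -> Tuple[List[str], Optional[List[str]]]:
    """Hypothetical helper: return the poll command and the per-session run command."""
    # Example values. Assumes both commands accept these flags in this form.
    session_flags = [
        "--workdir", "/workspace",
        "--max-idle", "300s",
        "--max-concurrent-calls", "4",
    ]
    poll = ["ant", "beta:worker", "poll", "--log-format", "json"]
    if on_work is None:
        # The poller runs each session in process, so it takes the session flags.
        return poll + session_flags, None
    # With a script, the session flags go to the run command that the script starts.
    run = ["ant", "beta:worker", "run"] + session_flags
    return poll + ["--on-work", on_work], run


poll_cmd, run_cmd = worker_commands("./spawn.sh")  # hypothetical script path
print(shlex.join(poll_cmd))
print(shlex.join(run_cmd))
```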

## Environment variables

| Variable | Description | Set by |
| ----- | ----- | ----- |
| `ANTHROPIC_ENVIRONMENT_ID` | The environment whose queue the worker serves. | You, on the worker host. The poller passes it to the `--on-work` script. |
| `ANTHROPIC_ENVIRONMENT_KEY` | Authenticates the worker to its queue. | You, on the worker host. The poller passes it to the `--on-work` script. |
| `ANTHROPIC_SESSION_ID` | The session that a claimed work item represents. | The poller, for the `--on-work` script. |
| `ANTHROPIC_WORK_ID` | The claimed work item. | The poller, for the `--on-work` script. |
| `ANTHROPIC_WORK_SECRET` | The work item’s secret for its session. | You. The poller does not set it. See [Forward the work item’s secret](https://platform.claude.com/docs/en/managed-agents/self-hosted-sandboxes-per-session#forward-the-work-items-secret). |
| `ANTHROPIC_BASE_URL` | Overrides the default API endpoint. Optional. | You, on the worker host. |
| `ANTHROPIC_WEBHOOK_SIGNING_KEY` | Verifies incoming webhook payloads. | You, on a webhook handler host. |
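
As a rough sketch, an `--on-work` script might build the environment for a per-session sandbox like this. The `sandbox_env` helper and all values are hypothetical. The sketch assumes that you have already obtained the work item’s secret, so it takes the secret as an argument.

```python
from typing import Dict, Mapping

# Variables from the poller to pass into the sandbox.
# ANTHROPIC_ENVIRONMENT_KEY stays on the host.
FORWARDED = (
    "ANTHROPIC_ENVIRONMENT_ID",
    "ANTHROPIC_SESSION_ID",
    "ANTHROPIC_WORK_ID",
)


def sandbox_env(script_env: Mapping[str, str], work_secret: str) -> Dict[str, str]:
    """Hypothetical helper: build the environment to pass into the sandbox."""
    env = {name: script_env[name] for name in FORWARDED}
    # Optional, so copy it only when it is set.
    if "ANTHROPIC_BASE_URL" in script_env:
        env["ANTHROPIC_BASE_URL"] = script_env["ANTHROPIC_BASE_URL"]
    # The poller does not set this variable, so the script adds it.
    env["ANTHROPIC_WORK_SECRET"] = work_secret
    return env


# Placeholder values. A real script would pass os.environ.
example = {name: "placeholder" for name in FORWARDED}
print(sorted(sandbox_env(example, "placeholder-secret")))
```

Copying a fixed list of names, rather than the whole environment, keeps unrelated host variables out of the sandbox.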

## Host requirements

| Worker | Requirement |
| ----- | ----- |
| All workers | A Linux or macOS host with `/bin/bash` at that exact path. The worker’s `bash` tool runs it directly, without consulting `PATH`. On macOS, that is the system Bash 3.2. |
| TypeScript SDK | `unzip` and `tar` on the `PATH`, and Node.js 22 or later. |
| Python and Go SDKs | No additional binaries. These SDKs use their standard libraries for archive extraction. |

[Memory stores](https://platform.claude.com/docs/en/managed-agents/self-hosted-sandboxes-memory#requirements) add their own requirements.

On macOS, the root volume is read-only, so `mkdir` can’t create `/workspace`. Set the worker’s working directory to one that you can write to, such as a `workspace` directory in your home directory. To use memory stores on macOS, first [prepare the macOS host](https://platform.claude.com/docs/en/managed-agents/self-hosted-sandboxes-memory#prepare-a-macos-host).
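
To catch a misconfigured host before the worker starts, you could run a check like this minimal sketch. The `preflight` helper is hypothetical and not part of any SDK. It assumes that the Node.js binary is named `node`, and it does not check the Node.js version or the memory store requirements.

```python
import os
import platform
import shutil
from typing import List


def preflight(workdir: str, typescript_sdk: bool = False) -> List[str]:
    """Hypothetical helper: return a list of problems, empty if none are found."""
    problems = []
    if platform.system() not in ("Linux", "Darwin"):
        problems.append("host must run Linux or macOS")
    # Check the exact path, because the bash tool does not consult PATH.
    if not os.access("/bin/bash", os.X_OK):
        problems.append("/bin/bash is missing or not executable")
    if typescript_sdk:
        # Assumes the Node.js binary is named "node". The version is not checked.
        for binary in ("unzip", "tar", "node"):
            if shutil.which(binary) is None:
                problems.append(f"{binary} is not on PATH")
    if not os.path.isdir(workdir):
        problems.append(f"workdir {workdir} does not exist")
    elif not os.access(workdir, os.W_OK):
        problems.append(f"workdir {workdir} is not writable")
    return problems


print(preflight(os.path.expanduser("~/workspace")))
```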

## Sandbox filesystem

| Path | Contents |
| ----- | ----- |
| `/workspace` | The working directory in the samples on the self-hosted sandboxes pages. It is not the worker’s default: the worker uses the current directory unless you set `--workdir` or `workdir` (go: `Workdir`). Anthropic’s cloud sandboxes keep skills and repositories in `/workspace`. If you use a different working directory, update your agent’s system prompt so Claude can locate the skill files. |
| `<workdir>/skills/<name>/` | The agent’s downloaded skills. |
| `/mnt/memory/<store>/` | A local copy of each attached memory store, one directory per store. The API returns each directory’s full path in the `mount_path` (java, php: `mountPath`; csharp, go: `MountPath`) field of the session’s memory store resource (for example, `/mnt/memory/user-preferences/`). |

The worker creates the memory store directories when it claims a session. It removes the directories when it finishes with that session or when you [stop the worker gracefully](https://platform.claude.com/docs/en/managed-agents/self-hosted-sandboxes-operations#stop-workers-gracefully). Only the local copies are removed. The memories stay in the store.

Skills can include executables that the agent can run directly. The CLI and SDK workers preserve the executable permissions recorded in the skill bundle when they extract it. If you download skills yourself, you must also set those permissions.
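
For example, Python’s `zipfile` module does not restore file permissions on extraction. The following minimal sketch reapplies them when it extracts a ZIP archive with Unix permissions recorded. The `extract_skill` helper is hypothetical.

```python
import os
import zipfile
from pathlib import Path


def extract_skill(bundle: Path, dest: Path) -> Path:
    """Hypothetical helper: extract a ZIP archive into dest and keep its permissions."""
    dest.mkdir(parents=True, exist_ok=True)
    with zipfile.ZipFile(bundle) as archive:
        for info in archive.infolist():
            path = archive.extract(info, dest)
            # The Unix mode is stored in the high 16 bits of external_attr.
            # Masking with 0o777 drops the setuid, setgid, and sticky bits.
            mode = (info.external_attr >> 16) & 0o777
            if mode and not info.is_dir():
                os.chmod(path, mode)
    return dest
```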

### When the worker finishes with a session

The worker finishes with a session in any of these cases:

* The session ends.
* You [stop the session’s work item](https://platform.claude.com/docs/en/managed-agents/self-hosted-sandboxes-operations#stop-a-session-gracefully).
* The session stays idle for the worker’s idle limit. The session itself stays open. When you later send it a new event, such as a user message, the same worker or another one claims the session and downloads the memory stores again.

The idle limit is 60 seconds by default. To change it, use [`--max-idle`](https://platform.claude.com/docs/en/managed-agents/self-hosted-sandboxes-reference#cli-commands-and-flags) for the `ant` CLI worker or [`max_idle` (typescript: `maxIdleMs`; go: `MaxIdle`)](https://platform.claude.com/docs/en/managed-agents/self-hosted-sandboxes-reference#environment-worker) for `EnvironmentWorker`. The [`cma-sandboxes` Helm chart](https://platform.claude.com/docs/en/managed-agents/self-hosted-sandboxes-per-session#run-sandboxes-on-kubernetes) starts its workers with a limit of 30 minutes instead. To change that limit, set the chart’s `sandbox.idleTimeout` value.
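
These rules can be modeled roughly as a single predicate. This sketch is a simplified model, not the worker’s implementation. The `worker_finishes` function and its parameters other than `max_idle` are hypothetical, and it assumes that `idle_seconds` measures the current idle period.

```python
from typing import Optional


def worker_finishes(
    session_ended: bool,
    work_stopped: bool,
    idle_seconds: float,
    stop_reason: Optional[str],
    max_idle: Optional[float] = 60.0,  # None turns the limit off, as in the Python SDK
) -> bool:
    """Hypothetical model of when the worker finishes with a session."""
    if session_ended or work_stopped:
        return True
    # Idle time with a requires_action stop reason does not count.
    if max_idle is None or stop_reason == "requires_action":
        return False
    return idle_seconds >= max_idle


print(worker_finishes(False, False, 90, None))  # True
print(worker_finishes(False, False, 90, "requires_action"))  # False
```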

### Final deliverables

Self-hosted sandboxes have no `/mnt/session/outputs` directory. On Anthropic’s cloud sandboxes, the session’s system prompt tells the agent to copy final deliverables there. On self-hosted environments, the system prompt leaves that instruction out. Final deliverables stay wherever the agent writes them, typically under the working directory, and the worker doesn’t upload them.

To collect final deliverables in one place, give the full path of a directory in your agent’s system prompt. Choose a directory that the worker’s file tools can write to:

* **Inside the working directory:** For example, `/workspace/outputs` if the working directory is `/workspace`.
* **Anywhere else, with an SDK worker only:** Add the directory to `allowed_roots` (typescript: `allowedRoots`; go: `AllowedRoots`). See [AgentToolContext and the agent toolset](https://platform.claude.com/docs/en/managed-agents/self-hosted-sandboxes-reference#agent-tool-context-and-the-agent-toolset).
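
The first option might look like this minimal sketch, which creates the directory, builds a system prompt sentence that gives its full path, and lists the files afterward. Both helpers, the `outputs` directory name, and the prompt wording are hypothetical choices.

```python
from pathlib import Path
from typing import List, Tuple


def prepare_outputs(workdir: Path) -> Tuple[Path, str]:
    """Hypothetical helper: create the directory and a system prompt sentence."""
    # Inside the working directory, so the file tools can write to it.
    outputs = workdir.resolve() / "outputs"  # example directory name
    outputs.mkdir(parents=True, exist_ok=True)
    return outputs, f"Save all final deliverables in {outputs}."


def list_deliverables(outputs: Path) -> List[Path]:
    """Hypothetical helper: list the files to copy out of the sandbox yourself."""
    return sorted(path for path in outputs.rglob("*") if path.is_file())
```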

## SDK helpers

The Python, TypeScript, and Go SDKs provide three helpers at different levels of control:

| Helper | What it does | Use it when |
| ----- | ----- | ----- |
| [`EnvironmentWorker`](https://platform.claude.com/docs/en/managed-agents/self-hosted-sandboxes-reference#environment-worker) | Handles polling, setup, and tool runs end to end. | You want the SDK to handle each session for you. This fits most cases. |
| [`work.poller()` (typescript: `new WorkPoller()`; go: `environments.NewWorkPoller()`)](https://platform.claude.com/docs/en/managed-agents/self-hosted-sandboxes-reference#work-poller) | Polls the work queue and gives you each claimed session. | You determine how to handle each session, for example by launching a sandbox rather than running tools in process. |
| [`client.beta.sessions.events.tool_runner()` (typescript: `client.beta.sessions.events.toolRunner()`; go: `client.Beta.Sessions.Events.NewToolRunner()`)](https://platform.claude.com/docs/en/managed-agents/self-hosted-sandboxes-reference#session-tool-runner) | Runs tool calls for a single session, given the session ID and a tool list. | You’ve already claimed the work and only need to run the tools. |

### EnvironmentWorker

| Method | Description |
| ----- | ----- |
| `run()` (go: `Run()`) | Runs indefinitely, picking up sessions as they arrive. |
| `handle_item()` (typescript: `handleItem()`; go: `HandleItem()`) | Handles one work item already claimed by a poller. The poller can be `ant beta:worker poll --on-work` or your own code. The method returns when the worker finishes with the item’s session. You can pass `work_id` (typescript: `workId`; go: `WorkID`), `session_id` (typescript: `sessionId`; go: `SessionID`), `environment_id` (typescript: `environmentId`; go: `EnvironmentID`), and `work_secret` (typescript: `workSecret`; go: `WorkSecret`). For each one that you leave out, the method reads the matching [`ANTHROPIC_*` variable](https://platform.claude.com/docs/en/managed-agents/self-hosted-sandboxes-reference#environment-variables). |
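
The fallback from arguments to environment variables can be sketched as follows. The `resolve_item_args` helper is hypothetical.

```python
from typing import Dict, Mapping

# Each handle_item() argument and the variable it falls back to.
ENV_NAMES = {
    "work_id": "ANTHROPIC_WORK_ID",
    "session_id": "ANTHROPIC_SESSION_ID",
    "environment_id": "ANTHROPIC_ENVIRONMENT_ID",
    "work_secret": "ANTHROPIC_WORK_SECRET",
}


def resolve_item_args(passed: Mapping[str, str], environ: Mapping[str, str]) -> Dict[str, str]:
    """Hypothetical model: an argument you pass wins over the variable."""
    return {
        arg: passed[arg] if arg in passed else environ[name]
        for arg, name in ENV_NAMES.items()
    }


# Placeholder values. A real caller would pass os.environ.
environ = {name: "from-env" for name in ENV_NAMES.values()}
print(resolve_item_args({"work_secret": "from-argument"}, environ))
```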

| Option | Description |
| ----- | ----- |
| `tools` (go: `ToolsFunc`) | A factory that receives the session’s `AgentToolContext` and returns the tool list. Defaults to the standard agent toolset. |
| `max_idle` (typescript: `maxIdleMs`; go: `MaxIdle`) | How long the worker waits while a session is idle before it finishes with the session. Idle time with a [`requires_action` stop reason](https://platform.claude.com/docs/en/managed-agents/events-and-streaming#respond-when-the-session-goes-idle) does not count. Defaults to 60 seconds. To wait 5 minutes, set it to `300` (typescript: `300_000`; go: `anthropic.Ptr(5 * time.Minute)`). To turn the limit off, set it to `None` (typescript: `0`; go: `new(time.Duration)`). |
| `max_concurrent_calls` (typescript: `maxConcurrentCalls`; go: `MaxConcurrentCalls`) | How many tool calls of a session can run at the same time. Defaults to 1, so calls run one at a time. With a higher value, the calls of different [session threads](https://platform.claude.com/docs/en/managed-agents/session-threads) run concurrently, so your tools must be safe to call concurrently. The calls of one thread still run one at a time, except in a session with [async tools](https://platform.claude.com/docs/en/managed-agents/async-tools). There, only calls to the same built-in tool run one at a time, and `write` and `edit` count as one tool. To turn the limit off, set it to `None` (typescript: `null`; go: `-1`). |
| `memory_sync_interval` (typescript: `memorySyncIntervalMs`; go: `MemorySyncInterval`) | The shortest time between two syncs of the attached memory stores while the session runs. The worker checks the interval after each call to a tool that runs in your sandbox, not on a timer. Defaults to 15 seconds. See [Sync interval](https://platform.claude.com/docs/en/managed-agents/self-hosted-sandboxes-memory#sync-interval). |
| `memory_sync_deletions` (typescript: `memorySyncDeletions`; go: `MemorySyncDeletions`) | Whether files the agent deletes locally are also deleted from the store. See [Deletions](https://platform.claude.com/docs/en/managed-agents/self-hosted-sandboxes-memory#deletions). |
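
One way to picture `max_concurrent_calls` in a session without async tools is a lock for each thread plus a semaphore for the whole session. This sketch is a simplified model, not the SDK’s scheduler. The `peak_concurrency` function and the thread IDs are hypothetical.

```python
import asyncio
from collections import defaultdict
from typing import List, Optional


async def peak_concurrency(thread_ids: List[str], max_concurrent_calls: Optional[int]) -> int:
    """Hypothetical model: run one fake call per entry and return the peak overlap."""
    thread_locks = defaultdict(asyncio.Lock)  # one call at a time per thread
    # None turns the limit off, modeled here as one slot per call.
    limit = len(thread_ids) if max_concurrent_calls is None else max_concurrent_calls
    slots = asyncio.Semaphore(limit)
    running = peak = 0

    async def call(thread_id: str) -> None:
        nonlocal running, peak
        async with thread_locks[thread_id], slots:
            running += 1
            peak = max(peak, running)
            await asyncio.sleep(0.01)  # stands in for the tool's work
            running -= 1

    await asyncio.gather(*(call(thread_id) for thread_id in thread_ids))
    return peak


calls = ["a", "a", "b", "c"]  # four calls from three threads
print(asyncio.run(peak_concurrency(calls, 1)))  # 1
print(asyncio.run(peak_concurrency(calls, None)))  # 3
```

Even with the limit off, the peak in this model is three rather than four, because the two calls from thread `a` run one after the other.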

`EnvironmentWorker` manages the `AgentToolContext` and the toolset automatically. Pass a `tools` (go: `ToolsFunc`) factory to customize the tool list:

<CodeGroup exclude="shell, csharp, java, php, ruby">
  <CodeGroupItem language="cURL">
    A worker is a long-running process, not a single HTTP request. To customize the tool list, use `EnvironmentWorker` in the Python, TypeScript, or Go SDK.
  </CodeGroupItem>

  <CodeGroupItem language="CLI">
    The `ant` CLI worker always uses the standard agent toolset. To customize the tool list, use `EnvironmentWorker` in the Python, TypeScript, or Go SDK.
  </CodeGroupItem>

  ```python Python
  import asyncio
  import contextlib
  import os
  import signal
  from anthropic import AsyncAnthropic, beta_async_tool
  from anthropic.lib.environments import EnvironmentWorker
  from anthropic.lib.tools.agent_toolset import beta_bash_tool


  @beta_async_tool
  async def get_order_status(order_id: str) -> str:
      """Look up an order in the internal fulfillment system by order ID."""
      return f"Order {order_id}: shipped"


  async def main() -> None:
      environment_key = os.environ["ANTHROPIC_ENVIRONMENT_KEY"]
      environment_id = os.environ["ANTHROPIC_ENVIRONMENT_ID"]
      async with AsyncAnthropic(auth_token=environment_key) as client:
          worker = EnvironmentWorker(
              client,
              environment_id=environment_id,
              environment_key=environment_key,
              # List every tool that the agent can call. The worker answers calls to these tools only.
              tools=lambda env: [beta_bash_tool(env), get_order_status],
          )
          task = asyncio.create_task(worker.run())
          loop = asyncio.get_running_loop()
          for signum in (signal.SIGINT, signal.SIGTERM):
              loop.add_signal_handler(signum, task.cancel)
          with contextlib.suppress(asyncio.CancelledError):
              await task


  asyncio.run(main())
  ```

  ```typescript TypeScript
  import Anthropic from "@anthropic-ai/sdk";
  import { EnvironmentWorker } from "@anthropic-ai/sdk/helpers/beta/environments";
  import { betaTool } from "@anthropic-ai/sdk/helpers/beta/json-schema";
  import { betaBashTool } from "@anthropic-ai/sdk/tools/agent-toolset/node";

  const getOrderStatus = betaTool({
    name: "get_order_status",
    description: "Look up an order in the internal fulfillment system by order ID.",
    inputSchema: {
      type: "object",
      properties: { order_id: { type: "string", description: "The order ID" } },
      required: ["order_id"]
    },
    run: async ({ order_id }) => `Order ${order_id}: shipped`
  });

  const environmentKey = process.env.ANTHROPIC_ENVIRONMENT_KEY!;
  const environmentId = process.env.ANTHROPIC_ENVIRONMENT_ID!;
  const client = new Anthropic({ authToken: environmentKey });
  const controller = new AbortController();
  process.once("SIGINT", () => controller.abort());
  process.once("SIGTERM", () => controller.abort());

  await new EnvironmentWorker({
    client,
    environmentId,
    environmentKey,
    signal: controller.signal,
    // List every tool that the agent can call. The worker answers calls to these tools only.
    tools: (ctx) => [betaBashTool(ctx), getOrderStatus]
  }).run();
  ```

  <CodeGroupItem language="C#">
    The C# SDK does not have `EnvironmentWorker`. To answer custom tool calls from your own code, send each result on the session’s event stream, as in [Return a custom tool result](https://platform.claude.com/docs/en/managed-agents/events-and-streaming#return-a-custom-tool-result).
  </CodeGroupItem>

  ```go Go
  package main

  import (
  	"context"
  	"log"
  	"os"
  	"os/signal"
  	"syscall"

  	"github.com/anthropics/anthropic-sdk-go/v2"
  	"github.com/anthropics/anthropic-sdk-go/v2/lib/environments"
  	"github.com/anthropics/anthropic-sdk-go/v2/option"
  	"github.com/anthropics/anthropic-sdk-go/v2/toolrunner"
  	"github.com/anthropics/anthropic-sdk-go/v2/tools/agenttoolset"
  )

  type orderStatusInput struct {
  	OrderID string `json:"order_id"`
  }

  func main() {
  	environmentKey := os.Getenv("ANTHROPIC_ENVIRONMENT_KEY")
  	environmentID := os.Getenv("ANTHROPIC_ENVIRONMENT_ID")

  	ctx, stop := signal.NotifyContext(context.Background(), os.Interrupt, syscall.SIGTERM)
  	defer stop()

  	getOrderStatus := toolrunner.NewBetaTool(
  		"get_order_status",
  		"Look up an order in the internal fulfillment system by order ID.",
  		anthropic.BetaToolInputSchemaParam{
  			Properties: map[string]any{
  				"order_id": map[string]any{"type": "string", "description": "The order ID"},
  			},
  			Required: []string{"order_id"},
  		},
  		func(ctx context.Context, input orderStatusInput) (anthropic.BetaToolResultBlockParamContentUnion, error) {
  			return anthropic.BetaToolResultBlockParamContentUnion{
  				OfText: &anthropic.BetaTextBlockParam{Text: "Order " + input.OrderID + ": shipped"},
  			}, nil
  		},
  	)

  	client := anthropic.NewClient(option.WithAuthToken(environmentKey))

  	worker := environments.NewEnvironmentWorker(client, environments.EnvironmentWorkerOptions{
  		EnvironmentID:  environmentID,
  		EnvironmentKey: environmentKey,
  		// List every tool that the agent can call. The worker answers calls to these tools only.
  		ToolsFunc: func(env *agenttoolset.AgentToolContext) []anthropic.BetaTool {
  			return []anthropic.BetaTool{agenttoolset.BetaBashTool(env), getOrderStatus}
  		},
  	})
  	if err := worker.Run(ctx); err != nil {
  		log.Fatalf("worker: %v", err)
  	}
  }
  ```

  <CodeGroupItem language="Java">
    The Java SDK does not have `EnvironmentWorker`. To answer custom tool calls from your own code, send each result on the session’s event stream, as in [Return a custom tool result](https://platform.claude.com/docs/en/managed-agents/events-and-streaming#return-a-custom-tool-result).
  </CodeGroupItem>

  <CodeGroupItem language="PHP">
    The PHP SDK does not have `EnvironmentWorker`. To answer custom tool calls from your own code, send each result on the session’s event stream, as in [Return a custom tool result](https://platform.claude.com/docs/en/managed-agents/events-and-streaming#return-a-custom-tool-result).
  </CodeGroupItem>

  <CodeGroupItem language="Ruby">
    The Ruby SDK does not have `EnvironmentWorker`. To answer custom tool calls from your own code, send each result on the session’s event stream, as in [Return a custom tool result](https://platform.claude.com/docs/en/managed-agents/events-and-streaming#return-a-custom-tool-result).
  </CodeGroupItem>

  <CodeGroupItem language="Rust">
    The Rust SDK does not have `EnvironmentWorker`. To answer custom tool calls from your own code, send each result on the session’s event stream, as in [Return a custom tool result](https://platform.claude.com/docs/en/managed-agents/events-and-streaming#return-a-custom-tool-result).
  </CodeGroupItem>
</CodeGroup>
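
Because the worker checks `memory_sync_interval` after tool calls rather than on a timer, the interval is a lower bound on the time between syncs. The following sketch models that check. The `SyncGate` class is hypothetical, and it takes the time of the previous sync as an argument.

```python
import time
from typing import Callable


class SyncGate:
    """Hypothetical model of the check that runs after each sandbox tool call."""

    def __init__(self, last_sync: float, interval: float = 15.0, clock: Callable[[], float] = time.monotonic):
        self.interval = interval
        self.clock = clock
        self.last_sync = last_sync  # time of the previous sync

    def after_tool_call(self) -> bool:
        """Return True when enough time has passed to sync again."""
        now = self.clock()
        if now - self.last_sync < self.interval:
            return False
        self.last_sync = now
        return True


# A fake clock: previous sync at 0 s, then tool calls at 5, 16, 20, and 100 s.
gate = SyncGate(last_sync=0, clock=iter([5, 16, 20, 100]).__next__)
print([gate.after_tool_call() for _ in range(4)])  # [False, True, False, True]
```

In this model, no sync happens between 16 and 100 seconds, because the only tool call in that range comes too soon after the previous sync.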

### Work poller

| Option | Description |
| ----- | ----- |
| `drain` (go: `Drain`) | Whether to stop polling once the queue is empty rather than waiting for new work. |
| `block_ms` (typescript: `blockMs`; go: `BlockMs`) | How long each poll waits for work to arrive before returning, in milliseconds. Must be between 1 and 999. The helper polls again automatically. Pass `null` (python: `None`; go: `param.Null[int64]()`) for a non-blocking check. Defaults to a 999 ms long poll. |
| `reclaim_older_than_ms` (typescript: `reclaimOlderThanMs`; go: `ReclaimOlderThanMs`) | Reclaims work items that were claimed but not acknowledged within this many milliseconds. |
| `auto_stop` (typescript: `autoStop`; go: `AutoStop`) | Whether the poller posts a stop signal for each work item once your loop body finishes with it. Defaults to `true` (python: `True`). Set it to `false` (python: `False`; go: `param.NewOpt(false)`) in the two cases that follow this table. |

Set `auto_stop` (typescript: `autoStop`; go: `AutoStop`) to `false` (python: `False`; go: `param.NewOpt(false)`) in two cases:

1. Your loop calls `handle_item()` (typescript: `handleItem()`; go: `HandleItem()`), which posts the stop itself.
2. Your loop launches a sandbox for the item and moves on. The worker in that sandbox must post the stop when the session’s work ends, as `ant beta:worker run` and `handle_item()` (typescript: `handleItem()`; go: `HandleItem()`) do.
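
The following sketch shows why the second case needs `auto_stop` turned off. It uses an in-memory queue in place of the real work queue and is not the SDK’s poller. The `fake_poller` function and the item names are hypothetical.

```python
from collections import deque
from typing import Deque, Iterator, List


def fake_poller(queue: Deque[str], stopped: List[str], auto_stop: bool = True) -> Iterator[str]:
    """Hypothetical model that stops when the queue is empty, like `drain`."""
    while queue:
        item = queue.popleft()
        yield item  # your loop body runs here
        if auto_stop:
            stopped.append(item)  # stands in for posting the stop signal


for auto_stop in (True, False):
    stopped: List[str] = []
    for item in fake_poller(deque(["work-1", "work-2"]), stopped, auto_stop):
        pass  # imagine launching a sandbox here and moving on
    print(auto_stop, stopped)
```

With `auto_stop` on, each item is stopped as soon as the loop body returns, while its sandbox might still be working. With it off, nothing is stopped until the worker in the sandbox posts the stop.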

For a complete example, see [Launch sandboxes from the SDK poller](https://platform.claude.com/docs/en/managed-agents/self-hosted-sandboxes-per-session#launch-sandboxes-from-the-sdk-poller).

### Session tool runner

`client.beta.sessions.events.tool_runner()` (typescript: `client.beta.sessions.events.toolRunner()`; go: `client.Beta.Sessions.Events.NewToolRunner()`) takes the same [`max_concurrent_calls` (typescript: `maxConcurrentCalls`; go: `MaxConcurrentCalls`)](https://platform.claude.com/docs/en/managed-agents/self-hosted-sandboxes-reference#environment-worker) option as `EnvironmentWorker`. It also takes a tool list as `tools` (go: `Tools`). To build that list, set up `AgentToolContext` yourself and call `beta_agent_toolset_20260401(env)` (typescript: `betaAgentToolset20260401(ctx)`; go: `agenttoolset.BetaAgentToolset20260401(env)`):

<CodeGroup exclude="shell, csharp, java, php, ruby">
  <CodeGroupItem language="cURL">
    `AgentToolContext` is a helper in the Python, TypeScript, and Go SDKs. cURL has no equivalent. Use one of those SDKs.
  </CodeGroupItem>

  <CodeGroupItem language="CLI">
    `AgentToolContext` is a helper in the Python, TypeScript, and Go SDKs. The `ant` CLI has no equivalent. Use one of those SDKs.
  </CodeGroupItem>

  ```python Python
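  from anthropic import AsyncAnthropic
  from anthropic.lib.tools.agent_toolset import (
      AgentToolContext,
      beta_agent_toolset_20260401,
  )


  # `handle_session` is an example name. `work` is a work item you already claimed.
  async def handle_session(client: AsyncAnthropic, work) -> None:
      async with AgentToolContext(
          workdir="/workspace", client=client, session_id=work.data.id
      ) as env:
          # Skills are downloaded to /workspace/skills/<name>/.
          tools = beta_agent_toolset_20260401(env)
          # Pass `tools` to the tool runner here.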
  ```

  ```typescript TypeScript
  import {
    setupSkills,
    betaAgentToolset20260401
  } from "@anthropic-ai/sdk/tools/agent-toolset/node";

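  // Assumes `client` is your SDK client and `work` is a work item you already claimed.
  const ctx = { workdir: "/workspace", client, sessionId: work.data.id };
  // Skills are downloaded to /workspace/skills/<name>/.
  await setupSkills(ctx);
  const tools = betaAgentToolset20260401(ctx);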
  ```

  <CodeGroupItem language="C#">
    The C# SDK does not have `AgentToolContext`.
  </CodeGroupItem>

  ```go Go
  // Assumes ctx, client, and work (a work item you already claimed) are in scope.
  env := &agenttoolset.AgentToolContext{Workdir: "/workspace"}
  if err := env.SetupSkills(ctx, client, work.Data.ID); err != nil {
  	panic(err)
  }
  // Skills are downloaded to /workspace/skills/<name>/.
  tools := agenttoolset.BetaAgentToolset20260401(env)
  ```

  <CodeGroupItem language="Java">
    The Java SDK does not have `AgentToolContext`.
  </CodeGroupItem>

  <CodeGroupItem language="PHP">
    The PHP SDK does not have `AgentToolContext`.
  </CodeGroupItem>

  <CodeGroupItem language="Ruby">
    The Ruby SDK does not have `AgentToolContext`.
  </CodeGroupItem>

  <CodeGroupItem language="Rust">
    The Rust SDK does not have `AgentToolContext`.
  </CodeGroupItem>
</CodeGroup>

### AgentToolContext and the agent toolset

`AgentToolContext` is the execution context for tool calls. It defines the working directory and path policy, and can download the session’s skills.

| Option | Description |
| ----- | ----- |
| `allowed_roots` (typescript: `allowedRoots`; go: `AllowedRoots`) | Directories, in addition to the working directory, that the file tools (`read`, `write`, `edit`, `glob`, `grep`) can reach. |
| `read_only_roots` (typescript: `readOnlyRoots`; go: `ReadOnlyRoots`) | Directories under which `write` and `edit` refuse paths. |

`EnvironmentWorker` automatically adds the session’s memory store directories to `allowed_roots` (typescript: `allowedRoots`; go: `AllowedRoots`). It also adds the directories of stores attached with `access: "read_only"` to `read_only_roots` (typescript: `readOnlyRoots`; go: `ReadOnlyRoots`).

The confinement is a guardrail for the file tools only, not a sandbox. It does not constrain `bash`.
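
The path policy for the file tools can be approximated as follows. This sketch is not the SDK’s implementation. The `file_tool_allows` helper is hypothetical, and it takes absolute paths that contain no symbolic links or `..` segments.

```python
from pathlib import Path
from typing import Iterable

WRITE_TOOLS = {"write", "edit"}


def _is_under(target: Path, roots: Iterable[str]) -> bool:
    """Return True if target is one of the roots or is inside one."""
    root_paths = [Path(root) for root in roots]
    return any(target == root or root in target.parents for root in root_paths)


def file_tool_allows(
    tool: str,
    path: str,
    workdir: str,
    allowed_roots: Iterable[str] = (),
    read_only_roots: Iterable[str] = (),
) -> bool:
    """Hypothetical model of the file tool path check."""
    target = Path(path)
    if not _is_under(target, [workdir, *allowed_roots]):
        return False
    return not (tool in WRITE_TOOLS and _is_under(target, read_only_roots))


# A read-only memory store appears in both lists.
store = ["/mnt/memory/user-preferences"]
note = "/mnt/memory/user-preferences/note.md"  # example file name
print(file_tool_allows("read", note, "/workspace", store, store))  # True
print(file_tool_allows("edit", note, "/workspace", store, store))  # False
```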

`beta_agent_toolset_20260401(env)` (typescript: `betaAgentToolset20260401(ctx)`; go: `agenttoolset.BetaAgentToolset20260401(env)`) takes an `AgentToolContext` and returns the standard tool implementations (`bash`, `read`, `write`, `edit`, `glob`, `grep`).
