---
title: Authenticate with vaults
url: https://platform.claude.com/docs/en/managed-agents/vaults
description: Register per-user credentials when creating sessions.
featureMetadata:
  topic:
    title: Managed Agents
    url: https://platform.claude.com/docs/en/managed-agents/overview
  status: beta
  betaHeader: managed-agents-2026-04-01
  zdr:
    eligibility: not-eligible
    note: Not eligible for ZDR, except for self-hosted Managed Agents under Legacy ZDR. Sessions are stateful resources; transcripts persist until you delete them.
  supportedModels:
    - claude-fable-5-2
    - claude-mythos-5-2
    - claude-fable-5-1
    - claude-mythos-5-1
    - claude-fable-5
    - claude-mythos-5
    - claude-mythos-preview
    - claude-opus-5-6
    - claude-opus-5-5
    - claude-opus-5
    - claude-sonnet-5-6
    - claude-sonnet-5-5
    - claude-sonnet-5
    - claude-haiku-5-5
    - claude-haiku-4-5-20251001
    - claude-opus-4-8
    - claude-opus-4-7
    - claude-opus-4-6
    - claude-sonnet-4-6
    - claude-opus-4-5-20251101
  supportedPlatforms:
    Claude API: beta
    Claude Platform on AWS: beta
    Claude Models on Google Cloud (Anthropic managed): beta
---

Vaults and credentials are authentication primitives that let you register credentials for third-party services once and reference them by ID at session creation. You don’t need to run your own secret store or transmit tokens on every call, and you keep track of which end user an agent acted on behalf of.

The vault reference is a per-session parameter, so you can manage your product at the level of the `agent` resource and your users at the level of the `session` resource.

## Create a vault

<Warning>
  Vaults and credentials are workspace-scoped, meaning any API key with workspace access can reference them when creating a session. To revoke access, delete the vault or credential.
</Warning>

A vault is the collection of `credentials` associated with an end user. Give it a `display_name` (java, php: `displayName`; csharp, go: `DisplayName`) and optionally tag it with `metadata` (csharp, go: `Metadata`) so you can map it back to your own user records.

<CodeGroup>
  ```bash cURL
  curl --fail-with-body -sS https://api.anthropic.com/v1/vaults \
    -H "x-api-key: $ANTHROPIC_API_KEY" \
    -H "anthropic-version: 2026-10-21" \
    -H "anthropic-beta: managed-agents-2026-04-01" \
    -H "content-type: application/json" \
    -d '{
      "display_name": "Alice",
      "metadata": {"external_user_id": "usr_abc123"}
    }'
  ```

  <CodeGroupItem>
    ```bash CLI
    ant apply vaults/service_accounts.yaml
    ```

    <File filename="vaults/service_accounts.yaml">
      ```yaml
      # yaml-language-server: $schema=https://platform.claude.com/schemas/ant/beta/vault.json
      display_name: Service accounts
      ```
    </File>

    [`ant apply`](https://platform.claude.com/docs/en/cli-sdks-libraries/cli/apply) creates the vault from `vaults/service_accounts.yaml`, prints its ID, and records it in `claude-lock.json`. To see the vault record, run `ant beta:vaults retrieve`.
  </CodeGroupItem>

  ```python Python
  vault = client.beta.vaults.create(
      display_name="Alice",
      metadata={"external_user_id": "usr_abc123"},
  )
  print(vault.id)  # "vlt_01ABC..."
  ```

  ```typescript TypeScript
  const vault = await client.beta.vaults.create({
    display_name: "Alice",
    metadata: { external_user_id: "usr_abc123" }
  });
  console.log(vault.id); // "vlt_01ABC..."
  ```

  ```csharp C#
  var vault = await client.Beta.Vaults.Create(new()
  {
      DisplayName = "Alice",
      Metadata = new Dictionary<string, string> { ["external_user_id"] = "usr_abc123" },
  });
  Console.WriteLine(vault.ID); // "vlt_01ABC..."
  ```

  ```go Go
  vault, err := client.Beta.Vaults.New(ctx, anthropic.BetaVaultNewParams{
  	DisplayName: "Alice",
  	Metadata:    map[string]string{"external_user_id": "usr_abc123"},
  })
  if err != nil {
  	panic(err)
  }
  fmt.Println(vault.ID) // "vlt_01ABC..."
  ```

  ```java Java
  var vault = client.beta().vaults().create(VaultCreateParams.builder()
      .displayName("Alice")
      .metadata(VaultCreateParams.Metadata.builder()
          .putAdditionalProperty("external_user_id", JsonValue.from("usr_abc123"))
          .build())
      .build());
  IO.println(vault.id()); // "vlt_01ABC..."
  ```

  ```php PHP
  $vault = $client->beta->vaults->create(
      displayName: 'Alice',
      metadata: ['external_user_id' => 'usr_abc123'],
  );
  echo $vault->id . "\n"; // "vlt_01ABC..."
  ```

  ```ruby Ruby
  vault = client.beta.vaults.create(
    display_name: "Alice",
    metadata: {external_user_id: "usr_abc123"}
  )
  puts vault.id # "vlt_01ABC..."
  ```

  ```rust Rust
  let params = VaultCreateParams::new("Alice").metadata([("external_user_id", "usr_abc123")]);
  let vault = client.beta().vaults().create(params).await?;
  println!("{}", vault.id); // "vlt_01ABC..."
  ```

  ```hcl Terraform
  resource "anthropic_beta_vault" "service_accounts" {
    display_name = "Service accounts"
  }
  ```
</CodeGroup>

The response is the full vault record:

```json
{
  "type": "vault",
  "id": "vlt_01ABC...",
  "display_name": "Alice",
  "metadata": { "external_user_id": "usr_abc123" },
  "created_at": "2026-03-18T10:00:00Z",
  "updated_at": "2026-03-18T10:00:00Z",
  "archived_at": null
}
```
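Because the record echoes your `metadata`, you can use it to find the right vault for a user when you create a session. The following is a minimal sketch of that lookup. The `indexVaultsByUser` helper, the second sample record, and the rule that a non-null `archived_at` marks a vault to skip are assumptions for illustration, not part of the SDK.

```typescript
// The subset of vault record fields this sketch reads.
interface VaultRecord {
  id: string;
  display_name: string;
  metadata: Record<string, string>;
  archived_at: string | null;
}

// Hypothetical helper: maps your own user IDs to vault IDs.
function indexVaultsByUser(vaults: VaultRecord[]): Map<string, string> {
  const index = new Map<string, string>();
  for (const vault of vaults) {
    const userId = vault.metadata["external_user_id"];
    // Skip untagged vaults and (assumption) vaults with a non-null archived_at.
    if (userId === undefined || vault.archived_at !== null) continue;
    index.set(userId, vault.id);
  }
  return index;
}

const vaultsByUser = indexVaultsByUser([
  {
    id: "vlt_01ABC...",
    display_name: "Alice",
    metadata: { external_user_id: "usr_abc123" },
    archived_at: null
  },
  // Hypothetical vault with no user tag; it is left out of the index.
  { id: "vlt_example", display_name: "Service accounts", metadata: {}, archived_at: null }
]);
console.log(vaultsByUser.get("usr_abc123")); // vlt_01ABC...
```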

## Add a credential

Two credential categories are supported:

* **MCP credentials** (`mcp_oauth`, `static_bearer`, `wag`): each credential is keyed by an `mcp_server_url` (java: `mcpServerUrl`; php: `mcpServerURL`; csharp: `McpServerUrl`; go: `MCPServerURL`). When the agent connects to a server at that URL at session runtime, the token is injected automatically. With `wag`, you store no token, and the agent calls an OAuth-protected server as itself instead of as a user. To set it up, see [Workload authorization grants](https://platform.claude.com/docs/en/managed-agents/workload-authorization-grants).
* **Environment variables** (`environment_variable`): each credential is keyed by a `secret_name` (java, php: `secretName`; csharp, go: `SecretName`), which is the environment variable name, and is stored in the sandbox as an opaque placeholder. When the agent sends an outbound request, the placeholder is replaced with the real secret at egress, so the agent never sees the secret value. Use this for any client that reads its credentials from an environment variable, such as a CLI, an SDK, or code that makes direct API calls.
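The two keying rules can be modeled as a small lookup. This is a sketch of the idea rather than the platform’s matching logic: the `normalizeUrl`, `credentialKey`, and `findCredential` helpers are hypothetical. MCP server URLs are normalized before matching: scheme and host are lowercased, and default ports and trailing slashes are stripped.

```typescript
// Only the fields that identify a credential are modeled here.
type CredentialAuth =
  | { type: "mcp_oauth" | "static_bearer" | "wag"; mcp_server_url: string }
  | { type: "environment_variable"; secret_name: string };

// Hypothetical helper: lowercases scheme and host, strips default ports and trailing slashes.
function normalizeUrl(url: string): string {
  const parsed = new URL(url);
  return `${parsed.protocol}//${parsed.host}${parsed.pathname.replace(/\/+$/, "")}${parsed.search}`;
}

// Hypothetical helper: returns the value a credential is keyed by.
function credentialKey(auth: CredentialAuth): string {
  return auth.type === "environment_variable" ? auth.secret_name : normalizeUrl(auth.mcp_server_url);
}

// Hypothetical helper: URL keys are normalized before they are compared.
function findCredential(credentials: CredentialAuth[], key: string): CredentialAuth | undefined {
  const wanted = URL.canParse(key) ? normalizeUrl(key) : key;
  return credentials.find((auth) => credentialKey(auth) === wanted);
}

const registered: CredentialAuth[] = [
  { type: "static_bearer", mcp_server_url: "https://mcp.linear.app/mcp" },
  { type: "environment_variable", secret_name: "NOTION_API_KEY" }
];
console.log(findCredential(registered, "https://mcp.linear.app/mcp")?.type); // static_bearer
```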

The credential values you supply in the following fields are treated as sensitive and write-only, and are never returned in API responses:

* `token` (csharp, go: `Token`)
* `access_token` (java, php: `accessToken`; csharp, go: `AccessToken`)
* `refresh_token` (java, php: `refreshToken`; csharp, go: `RefreshToken`)
* `client_secret` (java, php: `clientSecret`; csharp, go: `ClientSecret`)
* `secret_value` (java, php: `secretValue`; csharp, go: `SecretValue`)
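These values still pass through your own code on the way in, so you may want to mask the same fields before logging a request payload. The sketch below is one way to do that; the `redactForLogging` helper and the `[redacted]` marker are hypothetical, and it assumes the payload uses the snake_case field names.

```typescript
// Write-only field names, in their snake_case form.
const WRITE_ONLY_FIELDS = new Set([
  "token",
  "access_token",
  "refresh_token",
  "client_secret",
  "secret_value"
]);

// Hypothetical helper: serializes a payload, masking write-only fields at any depth.
function redactForLogging(payload: unknown): string {
  return JSON.stringify(payload, (key, value) =>
    WRITE_ONLY_FIELDS.has(key) ? "[redacted]" : value
  );
}

console.log(redactForLogging({ type: "static_bearer", token: "lin_api_your_linear_key" }));
// {"type":"static_bearer","token":"[redacted]"}
```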

<Note>
  Environment variable credentials (`environment_variable`) are not yet supported with [self-hosted sandboxes](https://platform.claude.com/docs/en/managed-agents/self-hosted-sandboxes).
</Note>

To get the same placeholder substitution with a self-hosted sandbox, you can run your own proxy that replaces placeholder values with the real secrets at egress.
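The core step of such a proxy might look like the following minimal sketch, which rewrites request headers only for hosts you approve. The `ProxySecret` shape, the `substituteHeaders` function, the placeholder format, and exact hostname matching are all assumptions for illustration, not Anthropic’s implementation.

```typescript
// Hypothetical record held by the proxy, outside the sandbox.
interface ProxySecret {
  placeholder: string; // The value the sandbox sees.
  value: string; // The real secret.
  allowedHosts: string[]; // Assumption: matched by exact hostname.
}

// Returns a copy of the headers with placeholders replaced for allowed hosts.
function substituteHeaders(
  url: string,
  headers: Record<string, string>,
  secrets: ProxySecret[]
): Record<string, string> {
  const host = new URL(url).hostname;
  const result: Record<string, string> = {};
  for (const [headerName, original] of Object.entries(headers)) {
    let value = original;
    for (const secret of secrets) {
      if (secret.allowedHosts.includes(host)) {
        // Replace every literal occurrence of the placeholder.
        value = value.split(secret.placeholder).join(secret.value);
      }
    }
    result[headerName] = value;
  }
  return result;
}

const proxySecrets: ProxySecret[] = [
  { placeholder: "placeholder_notion", value: "ntn_your-secret-here", allowedHosts: ["api.notion.com"] }
];
const outbound = { authorization: "Bearer placeholder_notion" };
console.log(substituteHeaders("https://api.notion.com/", outbound, proxySecrets).authorization);
// Bearer ntn_your-secret-here
```

To edit headers on HTTPS traffic, the proxy has to terminate TLS, which this sketch leaves out.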

<Tabs>
  <Tab title="MCP OAuth">
    Use `mcp_oauth` when the MCP server uses OAuth 2.0. If you supply a `refresh` (csharp, go: `Refresh`) block, Anthropic refreshes the access token on your behalf when it expires.

    The `refresh.token_endpoint_auth.type` field indicates how to authenticate the refresh call:

    * `none`: public client
    * `client_secret_basic`: HTTP Basic authentication with the client secret
    * `client_secret_post`: client secret in the POST body
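    To help you pick the value your provider expects, the sketch below shows where each option places the client credentials in a standard OAuth 2.0 refresh request (RFC 6749). You don’t send this request yourself. The `buildRefreshRequest` helper is hypothetical, and the exact request Anthropic sends may differ.

    ```typescript
    type TokenEndpointAuth =
      | { type: "none" }
      | { type: "client_secret_basic" | "client_secret_post"; client_secret: string };

    // Form-encodes one value; slice(2) drops the leading "v=".
    const formEncode = (value: string): string =>
      new URLSearchParams({ v: value }).toString().slice(2);

    // Hypothetical helper: builds the headers and body of an RFC 6749 refresh request.
    function buildRefreshRequest(clientId: string, refreshToken: string, auth: TokenEndpointAuth) {
      const headers: Record<string, string> = {
        "content-type": "application/x-www-form-urlencoded"
      };
      const body = new URLSearchParams({ grant_type: "refresh_token", refresh_token: refreshToken });

      if (auth.type === "client_secret_basic") {
        // Client ID and secret travel in the Authorization header.
        const pair = `${formEncode(clientId)}:${formEncode(auth.client_secret)}`;
        headers["authorization"] = `Basic ${btoa(pair)}`;
      } else {
        // Public and POST clients identify themselves in the body.
        body.set("client_id", clientId);
        if (auth.type === "client_secret_post") {
          body.set("client_secret", auth.client_secret);
        }
      }
      return { headers, body: body.toString() };
    }

    console.log(buildRefreshRequest("client1", "rt1", { type: "none" }).body);
    // grant_type=refresh_token&refresh_token=rt1&client_id=client1
    ```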

    <CodeGroup>
      ```bash cURL
      curl --fail-with-body -sS "https://api.anthropic.com/v1/vaults/$VAULT_ID/credentials" \
        -H "x-api-key: $ANTHROPIC_API_KEY" \
        -H "anthropic-version: 2026-10-21" \
        -H "anthropic-beta: managed-agents-2026-04-01" \
        -H "content-type: application/json" \
        -d @- <<'EOF'
      {
        "display_name": "Alice's Slack",
        "auth": {
          "type": "mcp_oauth",
          "mcp_server_url": "https://mcp.slack.com/mcp",
          "access_token": "xoxp-...",
          "expires_at": "2099-12-31T23:59:59Z",
          "refresh": {
            "token_endpoint": "https://slack.com/api/oauth.v2.user.access",
            "client_id": "1234567890.0987654321",
            "scope": "channels:read chat:write",
            "refresh_token": "xoxe-1-...",
            "token_endpoint_auth": {"type": "client_secret_post", "client_secret": "abc123..."}
          }
        }
      }
      EOF
      ```

      ```bash CLI
      ant beta:vaults:credentials create \
        --vault-id "$VAULT_ID" \
        --display-name "Slack" <<'YAML'
      auth:
        type: mcp_oauth
        mcp_server_url: https://mcp.slack.com/mcp
        access_token: xoxp-...
        expires_at: "2099-12-31T23:59:59Z"
        refresh:
          token_endpoint: https://slack.com/api/oauth.v2.user.access
          client_id: "1234567890.0987654321"
          scope: channels:read chat:write
          refresh_token: xoxe-1-...
          token_endpoint_auth:
            type: client_secret_post
            client_secret: abc123...
      YAML
      ```

      ```python Python
      credential = client.beta.vaults.credentials.create(
          vault_id=vault.id,
          display_name="Alice's Slack",
          auth={
              "type": "mcp_oauth",
              "mcp_server_url": "https://mcp.slack.com/mcp",
              "access_token": "xoxp-...",
              "expires_at": "2099-12-31T23:59:59Z",
              "refresh": {
                  "token_endpoint": "https://slack.com/api/oauth.v2.user.access",
                  "client_id": "1234567890.0987654321",
                  "scope": "channels:read chat:write",
                  "refresh_token": "xoxe-1-...",
                  "token_endpoint_auth": {
                      "type": "client_secret_post",
                      "client_secret": "abc123...",
                  },
              },
          },
      )
      ```

      ```typescript TypeScript
      const credential = await client.beta.vaults.credentials.create(vault.id, {
        display_name: "Alice's Slack",
        auth: {
          type: "mcp_oauth",
          mcp_server_url: "https://mcp.slack.com/mcp",
          access_token: "xoxp-...",
          expires_at: "2099-12-31T23:59:59Z",
          refresh: {
            token_endpoint: "https://slack.com/api/oauth.v2.user.access",
            client_id: "1234567890.0987654321",
            scope: "channels:read chat:write",
            refresh_token: "xoxe-1-...",
            token_endpoint_auth: {
              type: "client_secret_post",
              client_secret: "abc123..."
            }
          }
        }
      });
      ```

      ```csharp C#
      var credential = await client.Beta.Vaults.Credentials.Create(vault.ID, new()
      {
          DisplayName = "Alice's Slack",
          Auth = new BetaManagedAgentsMcpOAuthCreateParams
          {
              McpServerUrl = "https://mcp.slack.com/mcp",
              AccessToken = "xoxp-...",
              ExpiresAt = DateTimeOffset.Parse("2099-12-31T23:59:59Z"),
              Refresh = new()
              {
                  TokenEndpoint = "https://slack.com/api/oauth.v2.user.access",
                  ClientID = "1234567890.0987654321",
                  Scope = "channels:read chat:write",
                  RefreshToken = "xoxe-1-...",
                  TokenEndpointAuth = new BetaManagedAgentsTokenEndpointAuthPostParam
                  {
                      ClientSecret = "abc123...",
                  },
              },
          },
      });
      ```

      ```go Go
      credential, err := client.Beta.Vaults.Credentials.New(ctx, vault.ID, anthropic.BetaVaultCredentialNewParams{
      	DisplayName: anthropic.String("Alice's Slack"),
      	Auth: anthropic.BetaVaultCredentialNewParamsAuthUnion{
      		OfMCPOAuth: &anthropic.BetaManagedAgentsMCPOAuthCreateParams{
      			MCPServerURL: "https://mcp.slack.com/mcp",
      			AccessToken:  "xoxp-...",
      			ExpiresAt:    anthropic.Time(time.Date(2099, time.December, 31, 23, 59, 59, 0, time.UTC)),
      			Refresh: anthropic.BetaManagedAgentsMCPOAuthRefreshParams{
      				TokenEndpoint: "https://slack.com/api/oauth.v2.user.access",
      				ClientID:      "1234567890.0987654321",
      				Scope:         anthropic.String("channels:read chat:write"),
      				RefreshToken:  "xoxe-1-...",
      				TokenEndpointAuth: anthropic.BetaManagedAgentsMCPOAuthRefreshParamsTokenEndpointAuthUnion{
      					OfClientSecretPost: &anthropic.BetaManagedAgentsTokenEndpointAuthPostParam{
      						ClientSecret: "abc123...",
      					},
      				},
      			},
      		},
      	},
      })
      if err != nil {
      	panic(err)
      }
      ```

      ```java Java
      var credential = client.beta().vaults().credentials().create(vault.id(),
          CredentialCreateParams.builder()
              .displayName("Alice's Slack")
              .auth(BetaManagedAgentsMcpOAuthCreateParams.builder()
                  .mcpServerUrl("https://mcp.slack.com/mcp")
                  .accessToken("xoxp-...")
                  .expiresAt(OffsetDateTime.parse("2099-12-31T23:59:59Z"))
                  .refresh(BetaManagedAgentsMcpOAuthRefreshParams.builder()
                      .tokenEndpoint("https://slack.com/api/oauth.v2.user.access")
                      .clientId("1234567890.0987654321")
                      .scope("channels:read chat:write")
                      .refreshToken("xoxe-1-...")
                      .clientSecretPostTokenEndpointAuth("abc123...")
                      .build())
                  .build())
              .build());
      ```

      ```php PHP
      $credential = $client->beta->vaults->credentials->create(
          vaultID: $vault->id,
          displayName: "Alice's Slack",
          auth: ManagedAgentsMCPOAuthCreateParams::with(
              mcpServerURL: 'https://mcp.slack.com/mcp',
              accessToken: 'xoxp-...',
              expiresAt: new \DateTimeImmutable('2099-12-31T23:59:59Z'),
              refresh: ManagedAgentsMCPOAuthRefreshParams::with(
                  tokenEndpoint: 'https://slack.com/api/oauth.v2.user.access',
                  clientID: '1234567890.0987654321',
                  scope: 'channels:read chat:write',
                  refreshToken: 'xoxe-1-...',
                  tokenEndpointAuth: ManagedAgentsTokenEndpointAuthPostParam::with(
                      clientSecret: 'abc123...',
                  ),
              ),
          ),
      );
      ```

      ```ruby Ruby
      credential = client.beta.vaults.credentials.create(
        vault.id,
        display_name: "Alice's Slack",
        auth: {
          type: "mcp_oauth",
          mcp_server_url: "https://mcp.slack.com/mcp",
          access_token: "xoxp-...",
          expires_at: "2099-12-31T23:59:59Z",
          refresh: {
            token_endpoint: "https://slack.com/api/oauth.v2.user.access",
            client_id: "1234567890.0987654321",
            scope: "channels:read chat:write",
            refresh_token: "xoxe-1-...",
            token_endpoint_auth: {
              type: "client_secret_post",
              client_secret: "abc123..."
            }
          }
        }
      )
      ```

      ```rust Rust
      let client_secret_post = BetaManagedAgentsTokenEndpointAuthPostParam::new("abc123...");
      let refresh = BetaManagedAgentsMcpOAuthRefreshParams::builder()
          .token_endpoint("https://slack.com/api/oauth.v2.user.access")
          .client_id("1234567890.0987654321")
          .scope("channels:read chat:write")
          .refresh_token("xoxe-1-...")
          .token_endpoint_auth(client_secret_post)
          .build();
      let auth = BetaManagedAgentsMcpOAuthCreateParams::builder()
          .mcp_server_url("https://mcp.slack.com/mcp")
          .access_token("xoxp-...")
          .expires_at("2099-12-31T23:59:59Z".parse::<Timestamp>()?)
          .refresh(refresh)
          .build();
      let params = CredentialCreateParams::builder()
          .vault_id(&vault.id)
          .display_name("Alice's Slack")
          .auth(auth)
          .build();
      let credential = client.beta().vaults().credentials().create(params).await?;
      ```

      ```hcl Terraform
      # Needs Terraform 1.11 or later for write-only arguments.
      variable "slack_access_token" {
        type      = string
        sensitive = true
        ephemeral = true
      }

      variable "slack_refresh_token" {
        type      = string
        sensitive = true
        ephemeral = true
      }

      variable "slack_client_secret" {
        type      = string
        sensitive = true
        ephemeral = true
      }

      resource "anthropic_beta_vault_credential" "slack" {
        vault_id     = anthropic_beta_vault.service_accounts.id
        display_name = "Slack"

        auth = {
          mcp_oauth = {
            mcp_server_url          = "https://mcp.slack.com/mcp"
            access_token_wo         = var.slack_access_token
            access_token_wo_version = 1
            refresh = {
              token_endpoint           = "https://slack.com/api/oauth.v2.user.access"
              client_id                = "1234567890.0987654321"
              scope                    = "channels:read chat:write"
              refresh_token_wo         = var.slack_refresh_token
              refresh_token_wo_version = 1
              token_endpoint_auth = {
                client_secret_post = {
                  client_secret_wo         = var.slack_client_secret
                  client_secret_wo_version = 1
                }
              }
            }
          }
        }
      }
      ```
    </CodeGroup>

    Set `refresh.token_endpoint` (java, php: `refresh.tokenEndpoint`; csharp, go: `Refresh.TokenEndpoint`) to the token endpoint of the OAuth flow that issued the refresh token. Anthropic sends every refresh request to that URL, and you can’t change the field after the credential is created.
  </Tab>

  <Tab title="MCP static bearer">
    Use `static_bearer` when the MCP server accepts a fixed bearer token (API key, personal access token, or similar). No refresh flow is needed.

    <CodeGroup>
      ```bash cURL
      curl --fail-with-body -sS "https://api.anthropic.com/v1/vaults/$VAULT_ID/credentials" \
        -H "x-api-key: $ANTHROPIC_API_KEY" \
        -H "anthropic-version: 2026-10-21" \
        -H "anthropic-beta: managed-agents-2026-04-01" \
        -H "content-type: application/json" \
        -d @- <<'EOF'
      {
        "display_name": "Linear API key",
        "auth": {
          "type": "static_bearer",
          "mcp_server_url": "https://mcp.linear.app/mcp",
          "token": "lin_api_your_linear_key"
        }
      }
      EOF
      ```

      ```bash CLI
      ant beta:vaults:credentials create --vault-id "$VAULT_ID" <<'YAML'
      display_name: Linear API key
      auth:
        type: static_bearer
        mcp_server_url: https://mcp.linear.app/mcp
        token: lin_api_your_linear_key
      YAML
      ```

      ```python Python
      bearer_credential = client.beta.vaults.credentials.create(
          vault_id=vault.id,
          display_name="Linear API key",
          auth={
              "type": "static_bearer",
              "mcp_server_url": "https://mcp.linear.app/mcp",
              "token": "lin_api_your_linear_key",
          },
      )
      ```

      ```typescript TypeScript
      const bearerCredential = await client.beta.vaults.credentials.create(vault.id, {
        display_name: "Linear API key",
        auth: {
          type: "static_bearer",
          mcp_server_url: "https://mcp.linear.app/mcp",
          token: "lin_api_your_linear_key"
        }
      });
      ```

      ```csharp C#
      var bearerCredential = await client.Beta.Vaults.Credentials.Create(vault.ID, new()
      {
          DisplayName = "Linear API key",
          Auth = new BetaManagedAgentsStaticBearerCreateParams
          {
              McpServerUrl = "https://mcp.linear.app/mcp",
              Token = "lin_api_your_linear_key",
          },
      });
      ```

      ```go Go
      bearerCredential, err := client.Beta.Vaults.Credentials.New(ctx, vault.ID, anthropic.BetaVaultCredentialNewParams{
      	DisplayName: anthropic.String("Linear API key"),
      	Auth: anthropic.BetaVaultCredentialNewParamsAuthUnion{
      		OfStaticBearer: &anthropic.BetaManagedAgentsStaticBearerCreateParams{
      			MCPServerURL: "https://mcp.linear.app/mcp",
      			Token:        "lin_api_your_linear_key",
      		},
      	},
      })
      if err != nil {
      	panic(err)
      }
      ```

      ```java Java
      var bearerCredential = client.beta().vaults().credentials().create(vault.id(),
          CredentialCreateParams.builder()
              .displayName("Linear API key")
              .auth(BetaManagedAgentsStaticBearerCreateParams.builder()
                  .mcpServerUrl("https://mcp.linear.app/mcp")
                  .token("lin_api_your_linear_key")
                  .build())
              .build());
      ```

      ```php PHP
      $bearerCredential = $client->beta->vaults->credentials->create(
          vaultID: $vault->id,
          displayName: 'Linear API key',
          auth: ManagedAgentsStaticBearerCreateParams::with(
              mcpServerURL: 'https://mcp.linear.app/mcp',
              token: 'lin_api_your_linear_key',
          ),
      );
      ```

      ```ruby Ruby
      bearer_credential = client.beta.vaults.credentials.create(
        vault.id,
        display_name: "Linear API key",
        auth: {
          type: "static_bearer",
          mcp_server_url: "https://mcp.linear.app/mcp",
          token: "lin_api_your_linear_key"
        }
      )
      ```

      ```rust Rust
      let auth = BetaManagedAgentsStaticBearerCreateParams::builder()
          .mcp_server_url("https://mcp.linear.app/mcp")
          .token("lin_api_your_linear_key")
          .build();
      let params = CredentialCreateParams::builder()
          .vault_id(&vault.id)
          .display_name("Linear API key")
          .auth(auth)
          .build();
      let bearer_credential = client.beta().vaults().credentials().create(params).await?;
      ```

      ```hcl Terraform
      # Needs Terraform 1.11 or later for write-only arguments.
      variable "linear_api_key" {
        type      = string
        sensitive = true
        ephemeral = true
      }

      resource "anthropic_beta_vault_credential" "linear" {
        vault_id     = anthropic_beta_vault.service_accounts.id
        display_name = "Linear API key"

        auth = {
          static_bearer = {
            mcp_server_url   = "https://mcp.linear.app/mcp"
            token_wo         = var.linear_api_key
            token_wo_version = 1
          }
        }
      }
      ```
    </CodeGroup>
  </Tab>

  <Tab title="Environment variable">
    Use `environment_variable` when a client such as a CLI, an SDK, or code that makes direct API calls authenticates to an external service through an environment variable. These credentials work only for clients that send the secret value verbatim in an outbound request, so check the client eligibility criteria in this tab before configuring one.
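    The sketch below illustrates what verbatim use means, comparing a value sent unchanged with one the client transforms first. The placeholder value and the `carriesPlaceholder` helper are hypothetical.

    ```typescript
    // Hypothetical stand-in for the opaque value the sandbox exposes.
    const placeholder = "placeholder_example";

    // Checks whether the header value carries the placeholder verbatim.
    function carriesPlaceholder(headerValue: string): boolean {
      return headerValue.includes(placeholder);
    }

    // Sent verbatim, so the placeholder is still present at egress.
    const bearerHeader = `Bearer ${placeholder}`;
    // Base64-encoded by the client, so the literal placeholder no longer appears.
    const basicHeader = `Basic ${btoa("user:" + placeholder)}`;

    console.log(carriesPlaceholder(bearerHeader)); // true
    console.log(carriesPlaceholder(basicHeader)); // false
    ```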

    The `allowed_hosts` (java, php: `allowedHosts`; csharp, go: `AllowedHosts`) array in `networking` (csharp, go: `Networking`) controls which outbound hosts the secret can be substituted for. Use `"type": "limited"` with a specific list, or `"type": "unrestricted"` if the caller reaches domains you can’t enumerate in advance.

    Limiting hosts is strongly recommended because it prevents your secret from being sent to unauthorized hosts.

    <Note>
      `allowed_hosts` (java, php: `allowedHosts`; csharp, go: `AllowedHosts`) in `networking` (csharp, go: `Networking`) on a vault credential controls which requests use the secret, not which requests are allowed. For the agent to actually reach a domain, it must also be allowed at the [environment level](https://platform.claude.com/docs/en/managed-agents/environments). Both levels must include the domain (either through `unrestricted` networking or by explicitly listing the domain in `allowed_hosts` (java, php: `allowedHosts`; csharp, go: `AllowedHosts`)) for a secret-substituted request to succeed.
    </Note>
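    The interaction between the two levels can be sketched as follows. The `classifyRequest` helper and its outcome labels are hypothetical, and the sketch leaves out `*.` wildcard entries, which a credential’s `allowed_hosts` also accepts.

    ```typescript
    // Each level includes a host through unrestricted networking or through allowed_hosts.
    type NetworkPolicy = { type: "unrestricted" } | { type: "limited"; allowed_hosts: string[] };

    // Wildcard entries such as *.example.com are not modeled here.
    function allowsHost(policy: NetworkPolicy, host: string): boolean {
      return policy.type === "unrestricted" || policy.allowed_hosts.includes(host);
    }

    // Hypothetical helper: the environment gates reachability, the credential gates substitution.
    function classifyRequest(environment: NetworkPolicy, credential: NetworkPolicy, host: string): string {
      if (!allowsHost(environment, host)) return "blocked";
      return allowsHost(credential, host) ? "sent with secret" : "sent without secret";
    }

    const notionOnly: NetworkPolicy = { type: "limited", allowed_hosts: ["api.notion.com"] };
    const anyHost: NetworkPolicy = { type: "unrestricted" };

    console.log(classifyRequest(anyHost, notionOnly, "api.notion.com")); // sent with secret
    console.log(classifyRequest(anyHost, notionOnly, "example.com")); // sent without secret
    console.log(classifyRequest(notionOnly, anyHost, "example.com")); // blocked
    ```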

    The optional `injection_location` (java, php: `injectionLocation`; csharp, go: `InjectionLocation`) field scopes where the secret is substituted; the full semantics follow the example.

    <CodeGroup>
      ```bash cURL
      curl --fail-with-body -sS "https://api.anthropic.com/v1/vaults/$VAULT_ID/credentials" \
        -H "x-api-key: $ANTHROPIC_API_KEY" \
        -H "anthropic-version: 2026-10-21" \
        -H "anthropic-beta: managed-agents-2026-04-01" \
        -H "content-type: application/json" \
        -d @- <<'EOF'
      {
        "auth": {
          "type": "environment_variable",
          "secret_name": "NOTION_API_KEY",
          "secret_value": "ntn_your-secret-here",
          "networking": {
            "type": "limited",
            "allowed_hosts": ["api.notion.com"]
          },
          "injection_location": {"header": true}
        },
        "display_name": "Notion API key for sandbox"
      }
      EOF
      ```

      ```bash CLI
      ant beta:vaults:credentials create --vault-id "$VAULT_ID" <<'YAML'
      display_name: Notion API key for sandbox
      auth:
        type: environment_variable
        secret_name: NOTION_API_KEY
        secret_value: ntn_your-secret-here
        injection_location:
          header: true
        networking:
          type: limited
          allowed_hosts: [api.notion.com]
      YAML
      ```

      ```python Python
      env_credential = client.beta.vaults.credentials.create(
          vault_id=vault.id,
          display_name="Notion API key for sandbox",
          auth={
              "type": "environment_variable",
              "secret_name": "NOTION_API_KEY",
              "secret_value": "ntn_your-secret-here",
              "networking": {
                  "type": "limited",
                  "allowed_hosts": ["api.notion.com"],
              },
              "injection_location": {"header": True},
          },
      )
      if env_credential.auth.type == "environment_variable":
          location = env_credential.auth.injection_location
          print(
              f"header: {location.header}, body: {location.body}"
          )  # header: True, body: False
      ```

      ```typescript TypeScript
      const envVarCredential = await client.beta.vaults.credentials.create(vault.id, {
        display_name: "Notion API key for sandbox",
        auth: {
          type: "environment_variable",
          secret_name: "NOTION_API_KEY",
          secret_value: "ntn_your-secret-here",
          networking: {
            type: "limited",
            allowed_hosts: ["api.notion.com"]
          },
          injection_location: { header: true }
        }
      });
      if (envVarCredential.auth.type === "environment_variable") {
        console.log(envVarCredential.auth.injection_location); // { header: true, body: false }
      }
      ```

      ```csharp C#
      var envVarCredential = await client.Beta.Vaults.Credentials.Create(vault.ID, new()
      {
          DisplayName = "Notion API key for sandbox",
          Auth = new BetaManagedAgentsEnvironmentVariableCreateParams
          {
              SecretName = "NOTION_API_KEY",
              SecretValue = "ntn_your-secret-here",
              Networking = new BetaManagedAgentsLimitedCredentialNetworkingParams
              {
                  AllowedHosts = ["api.notion.com"],
              },
              InjectionLocation = new() { Header = true },
          },
      });
      if (envVarCredential.Auth.TryPickBetaManagedAgentsEnvironmentVariableAuthResponse(out var envVarAuth))
      {
          var injectionLocation = envVarAuth.InjectionLocation;
          Console.WriteLine($"Header: {injectionLocation.Header}, Body: {injectionLocation.Body}"); // "Header: True, Body: False"
      }
      ```

      ```go Go
      envVarCredential, err := client.Beta.Vaults.Credentials.New(ctx, vault.ID, anthropic.BetaVaultCredentialNewParams{
      	DisplayName: anthropic.String("Notion API key for sandbox"),
      	Auth: anthropic.BetaVaultCredentialNewParamsAuthUnion{
      		OfEnvironmentVariable: &anthropic.BetaManagedAgentsEnvironmentVariableCreateParams{
      			SecretName:  "NOTION_API_KEY",
      			SecretValue: "ntn_your-secret-here",
      			Networking: anthropic.BetaManagedAgentsCredentialNetworkingParamsUnion{
      				OfLimited: &anthropic.BetaManagedAgentsLimitedCredentialNetworkingParams{
      					AllowedHosts: []string{"api.notion.com"},
      				},
      			},
      			InjectionLocation: anthropic.BetaManagedAgentsInjectionLocationParams{
      				Header: anthropic.Bool(true),
      			},
      		},
      	},
      })
      if err != nil {
      	panic(err)
      }
      if envVarAuth, ok := envVarCredential.Auth.AsAny().(anthropic.BetaManagedAgentsEnvironmentVariableAuthResponse); ok {
      	injectionLocation := envVarAuth.InjectionLocation
      	fmt.Printf("Header:%t Body:%t\n", injectionLocation.Header, injectionLocation.Body) // "Header:true Body:false"
      }
      ```

      ```java Java
      var envVarCredential = client.beta().vaults().credentials().create(vault.id(),
          CredentialCreateParams.builder()
              .displayName("Notion API key for sandbox")
              .auth(BetaManagedAgentsEnvironmentVariableCreateParams.builder()
                  .secretName("NOTION_API_KEY")
                  .secretValue("ntn_your-secret-here")
                  .limitedNetworking(List.of("api.notion.com"))
                  .injectionLocation(BetaManagedAgentsInjectionLocationParams.builder()
                      .header(true)
                      .build())
                  .build())
              .build());
      envVarCredential.auth().environmentVariable().ifPresent(envVarAuth -> {
          var injectionLocation = envVarAuth.injectionLocation();
          IO.println("header=" + injectionLocation.header() + " body=" + injectionLocation.body()); // header=true body=false
      });
      ```

      ```php PHP
      $envVarCredential = $client->beta->vaults->credentials->create(
          vaultID: $vault->id,
          displayName: 'Notion API key for sandbox',
          auth: ManagedAgentsEnvironmentVariableCreateParams::with(
              secretName: 'NOTION_API_KEY',
              secretValue: 'ntn_your-secret-here',
              networking: ManagedAgentsLimitedCredentialNetworkingParams::with(
                  allowedHosts: ['api.notion.com'],
              ),
              injectionLocation: ManagedAgentsInjectionLocationParams::with(header: true),
          ),
      );
      if ($envVarCredential->auth instanceof \Anthropic\Beta\Vaults\Credentials\ManagedAgentsEnvironmentVariableAuthResponse) {
          $injectionLocation = $envVarCredential->auth->injectionLocation;
          echo 'header: ' . json_encode($injectionLocation->header) . "\n"; // header: true
          echo 'body: ' . json_encode($injectionLocation->body) . "\n"; // body: false
      }
      ```

      ```ruby Ruby
      env_credential = client.beta.vaults.credentials.create(
        vault.id,
        display_name: "Notion API key for sandbox",
        auth: {
          type: "environment_variable",
          secret_name: "NOTION_API_KEY",
          secret_value: "ntn_your-secret-here",
          networking: {
            type: "limited",
            allowed_hosts: ["api.notion.com"]
          },
          injection_location: {header: true}
        }
      )
      if env_credential.auth.type == :environment_variable
        env_credential.auth.injection_location => {header:, body:}
        puts "header: #{header}, body: #{body}" # header: true, body: false
      end
      ```

      ```rust Rust
      let networking = BetaManagedAgentsCredentialNetworkingParams::limited(["api.notion.com"]);
      let auth = BetaManagedAgentsEnvironmentVariableCreateParams::builder()
          .secret_name("NOTION_API_KEY")
          .secret_value("ntn_your-secret-here")
          .networking(networking)
          .injection_location(BetaManagedAgentsInjectionLocationParams::new().header(true))
          .build();
      let params = CredentialCreateParams::builder()
          .vault_id(&vault.id)
          .display_name("Notion API key for sandbox")
          .auth(auth)
          .build();
      let env_credential = client.beta().vaults().credentials().create(params).await?;

      if let BetaManagedAgentsCredentialAuth::EnvironmentVariable(auth) = env_credential.auth {
          let location = auth.injection_location;
          // header: true, body: false
          println!("header: {}, body: {}", location.header, location.body);
      }
      ```

      ```hcl Terraform
      # Needs Terraform 1.11 or later for write-only arguments.
      variable "notion_api_key" {
        type      = string
        sensitive = true
        ephemeral = true
      }

      resource "anthropic_beta_vault_credential" "notion" {
        vault_id     = anthropic_beta_vault.service_accounts.id
        display_name = "Notion API key for sandbox"

        auth = {
          environment_variable = {
            secret_name             = "NOTION_API_KEY"
            secret_value_wo         = var.notion_api_key
            secret_value_wo_version = 1
            injection_location = {
              header = true
            }
            networking = {
              limited = {
                allowed_hosts = ["api.notion.com"]
              }
            }
          }
        }
      }
      ```
    </CodeGroup>

    The credential’s `injection_location` (java, php: `injectionLocation`; csharp, go: `InjectionLocation`) controls which parts of an outbound request the secret is substituted into. It is an optional object, a sibling of `networking` (csharp, go: `Networking`), with two boolean fields: `header` (csharp, go: `Header`) for request headers and `body` (csharp, go: `Body`) for the request body. It is independent of `allowed_hosts` (java, php: `allowedHosts`; csharp, go: `AllowedHosts`) in `networking`: `allowed_hosts` scopes which hosts the secret is substituted for, and `injection_location` scopes which parts of the request it is substituted into.

    Request payloads are often assembled from content the agent is working with, so the request body is the broader exposure surface. Most services read an API key from a request header, so enabling only `header` (csharp, go: `Header`) is the narrower configuration: it limits substitution for that credential to request header values.

    `injection_location` (java, php: `injectionLocation`; csharp, go: `InjectionLocation`) behaves differently on create and on update:

    | Operation | `injection_location` behavior |
    | ----- | ----- |
    | Create credential | If you provide the object, any field you omit inside it defaults to `false`: `{"header": true}` creates a header-only credential. Omit the object entirely and both locations are enabled. |
    | Update credential | Fields merge individually: `{"body": false}` disables body substitution and leaves `header` unchanged. |

    A credential must have at least one location enabled, so a create or update that would disable both locations returns a 400 error. Passing an explicit `null` for the `injection_location` (java, php: `injectionLocation`; csharp, go: `InjectionLocation`) object or for either field also returns a 400 error (“omit the field instead”). The response always returns both fields with their resolved values.

    A placeholder in a disabled location is neither substituted nor stripped, so the third party receives the literal placeholder string in that location. If you see the placeholder arrive at the third party, either that location is disabled for the credential or the destination host is not covered by the `allowed_hosts` (java, php: `allowedHosts`; csharp, go: `AllowedHosts`) in the credential’s `networking` (csharp, go: `Networking`).

    <Note>
      Credentials created in the Claude Console enable header injection only. If your client sends the secret in the request body, such as a form-encoded token request, the placeholder passes through literally and the service rejects it with its own authentication error. Enable body injection in the Console form when you create the credential, or update the credential with `{"injection_location": {"body": true}}`.
    </Note>

    The substitution occurs at egress, not inside the sandbox. Anything that processes the credential locally sees the opaque placeholder, not the real value: clients that validate the credential format at startup might reject it, and clients that compute a request signature from the secret (for example, AWS SigV4) produce an invalid signature. Environment variable credentials work for clients that send the secret value verbatim in an outbound request, in a location the credential’s `injection_location` (java, php: `injectionLocation`; csharp, go: `InjectionLocation`) enables.

    Substitution is outbound only. If a client uses the stored secret to fetch a session token (for example, an OAuth client-credentials grant), the returned token arrives in the sandbox unredacted. For exchange-based flows, perform the exchange yourself and store the resulting token in the vault instead.

    <Tip>
      Scope the API key to only the permissions the agent needs. The agent can do anything the key allows, so a key with broader permissions than necessary increases the potential damage if the agent behaves unexpectedly.
    </Tip>
  </Tab>
</Tabs>
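
For environment variable credentials, the `injection_location` rules and egress substitution can be modeled locally. This is a minimal sketch, not the service’s implementation: the function names and the `PLACEHOLDER` string are hypothetical, and it leaves out `*.` wildcard entries, which `allowed_hosts` also accepts.

```python
from typing import Optional
from urllib.parse import urlsplit


def resolve_locations(auth: dict, current: Optional[dict] = None) -> dict:
    """Hypothetical model. Pass current=None for a create, or the stored value for an update."""
    if "injection_location" not in auth:
        # Create: both locations enabled. Update: a location left out keeps its current setting.
        return {"header": True, "body": True} if current is None else dict(current)
    requested = auth["injection_location"]
    if requested is None or None in requested.values():
        raise ValueError("400: omit the field instead")
    # Create fills omitted fields with False; update merges over the stored value.
    base = {"header": False, "body": False} if current is None else current
    resolved = {**base, **requested}
    if not any(resolved.values()):
        raise ValueError("400: at least one location must be enabled")
    return resolved


def apply_egress(url, headers, body, placeholder, secret, locations, allowed_hosts):
    """Hypothetical model of substitution as the request leaves the sandbox."""
    # Wildcard entries such as *.example.com are not modeled here.
    if urlsplit(url).hostname not in allowed_hosts:
        return headers, body  # Host not allowed: the placeholder is sent as is.
    if locations["header"]:
        headers = {k: v.replace(placeholder, secret) for k, v in headers.items()}
    if locations["body"]:
        body = body.replace(placeholder, secret)
    return headers, body


locations = resolve_locations({"injection_location": {"header": True}})
headers, body = apply_egress(
    "https://api.notion.com/",
    {"Authorization": "Bearer PLACEHOLDER"},
    "token=PLACEHOLDER",
    "PLACEHOLDER",  # Hypothetical stand-in for the opaque placeholder.
    "ntn_your-secret-here",
    locations,
    ["api.notion.com"],
)
print(headers["Authorization"])  # Bearer ntn_your-secret-here
print(body)  # token=PLACEHOLDER
```

The model also shows why request signing fails: a signature computed in the sandbox is derived from the placeholder but does not contain it, so there is nothing to replace at egress.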

Credentials are stored as provided and are not validated until session runtime. An invalid credential surfaces during the session as an authentication or downstream error. The error is emitted, but it does not stop the session.

Constraints:

* **Unique key per vault.** The key is `mcp_server_url` (java: `mcpServerUrl`; php: `mcpServerURL`; csharp: `McpServerUrl`; go: `MCPServerURL`) for MCP credentials and `secret_name` (java, php: `secretName`; csharp, go: `SecretName`) for environment variable credentials. It must be unique among active credentials in a vault. Creating a duplicate returns a 409 error.
* **Keys are immutable.** To change `mcp_server_url` (java: `mcpServerUrl`; php: `mcpServerURL`; csharp: `McpServerUrl`; go: `MCPServerURL`) or `secret_name` (java, php: `secretName`; csharp, go: `SecretName`), archive the credential and create a new one.
* **Maximum 20 credentials per vault.**
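
You can check the uniqueness and size constraints on your side before calling create. This is a minimal sketch with hypothetical helper names. It catches a key that an active credential already uses and a vault that already holds 20 active credentials; the API remains the source of truth.

```python
from typing import Optional

MAX_CREDENTIALS = 20


def credential_key(auth: dict) -> tuple:
    """Hypothetical helper: return the (field, value) pair that must be unique."""
    for field in ("mcp_server_url", "secret_name"):
        if field in auth:
            return field, auth[field]
    raise ValueError("auth has neither mcp_server_url nor secret_name")


def create_conflict(active: list, new: dict) -> Optional[str]:
    """Hypothetical helper: explain why `new` would be rejected, or return None."""
    if credential_key(new) in {credential_key(auth) for auth in active}:
        return "duplicate key"
    if len(active) >= MAX_CREDENTIALS:
        return "vault is full"
    return None


active = [{"secret_name": "NOTION_API_KEY"}]
print(create_conflict(active, {"secret_name": "NOTION_API_KEY"}))  # duplicate key
```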

## Reference the vault at session creation

Pass `vault_ids` (java: `vaultIds`; php: `vaultIDs`; csharp: `VaultIds`; go: `VaultIDs`) when creating a session:

<CodeGroup>
  ```bash cURL
  curl --fail-with-body -sS https://api.anthropic.com/v1/sessions \
    -H "x-api-key: $ANTHROPIC_API_KEY" \
    -H "anthropic-version: 2026-10-21" \
    -H "anthropic-beta: managed-agents-2026-04-01" \
    -H "content-type: application/json" \
    -d '{
      "agent": "'"$AGENT_ID"'",
      "environment_id": "'"$ENVIRONMENT_ID"'",
      "vault_ids": ["'"$VAULT_ID"'"],
      "title": "Slack digest for Alice"
    }'
  ```

  ```bash CLI
  ant beta:sessions create \
    --agent "$AGENT_ID" \
    --environment-id "$ENVIRONMENT_ID" \
    --vault-id "$VAULT_ID" \
    --title "Slack digest"
  ```

  ```python Python
  session = client.beta.sessions.create(
      agent=agent.id,
      environment_id=environment.id,
      vault_ids=[vault.id],
      title="Alice's Slack digest",
  )
  ```

  ```typescript TypeScript
  const session = await client.beta.sessions.create({
    agent: agent.id,
    environment_id: environment.id,
    vault_ids: [vault.id],
    title: "Alice's Slack digest"
  });
  ```

  ```csharp C#
  var session = await client.Beta.Sessions.Create(new()
  {
      Agent = agent.ID,
      EnvironmentID = environment.ID,
      VaultIds = [vault.ID],
      Title = "Alice's Slack digest",
  });
  ```

  ```go Go
  session, err := client.Beta.Sessions.New(ctx, anthropic.BetaSessionNewParams{
  	Agent: anthropic.BetaSessionNewParamsAgentUnion{
  		OfString: anthropic.String(agent.ID),
  	},
  	EnvironmentID: environment.ID,
  	VaultIDs:      []string{vault.ID},
  	Title:         anthropic.String("Alice's Slack digest"),
  })
  if err != nil {
  	panic(err)
  }
  ```

  ```java Java
  var session = client.beta().sessions().create(SessionCreateParams.builder()
      .agent(agent.id())
      .environmentId(environment.id())
      .vaultIds(List.of(vault.id()))
      .title("Alice's Slack digest")
      .build());
  ```

  ```php PHP
  $session = $client->beta->sessions->create(
      agent: $agent->id,
      environmentID: $environment->id,
      vaultIDs: [$vault->id],
      title: "Alice's Slack digest",
  );
  ```

  ```ruby Ruby
  session = client.beta.sessions.create(
    agent: agent.id,
    environment_id: environment.id,
    vault_ids: [vault.id],
    title: "Alice's Slack digest"
  )
  ```

  ```rust Rust
  let params = SessionCreateParams::builder()
      .agent(&agent.id)
      .environment_id(&environment.id)
      .add_vault_id(&vault.id)
      .title("Alice's Slack digest")
      .build();
  let session = client.beta().sessions().create(params).await?;
  ```
</CodeGroup>

Runtime behavior:

* When no MCP credential matches by `mcp_server_url` (java: `mcpServerUrl`; php: `mcpServerURL`; csharp: `McpServerUrl`; go: `MCPServerURL`), the connection is attempted without authentication and fails if the server requires it.
* When multiple vaults contain a matching credential, the first vault with a match wins.
* In [multiagent sessions](https://platform.claude.com/docs/en/managed-agents/multiagent-orchestration), vault credentials apply to every thread. An agent whose own definition declares the matching MCP server authenticates with these credentials. See [Connect agents to MCP servers](https://platform.claude.com/docs/en/managed-agents/multiagent-orchestration#connect-agents-to-mcp-servers).
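
The matching rules can be sketched as a first-match lookup. This is an illustrative model, not the service’s code: URLs are normalized before matching (scheme and host are lowercased, and default ports and trailing slashes are stripped). The function names, vault IDs, credential IDs, and server URL are hypothetical.

```python
from typing import Optional
from urllib.parse import urlsplit


def normalize_url(url: str) -> tuple:
    """Lowercase scheme and host, strip default ports and trailing slashes."""
    parts = urlsplit(url)
    scheme = parts.scheme.lower()
    default_port = {"http": 80, "https": 443}.get(scheme)
    port = None if parts.port == default_port else parts.port
    return scheme, parts.hostname, port, parts.path.rstrip("/"), parts.query


def find_mcp_credential(search_order: list, vaults: dict, server_url: str) -> Optional[dict]:
    """Hypothetical model: return the first matching credential, or None."""
    for vault_id in search_order:  # The first vault with a match wins.
        for credential in vaults.get(vault_id, []):
            # URLs are normalized before they are compared.
            stored = credential.get("mcp_server_url")
            if stored and normalize_url(stored) == normalize_url(server_url):
                return credential
    return None  # No match: the connection is attempted without authentication.


# Hypothetical data: both vaults hold a credential for the same server.
url = "https://mcp.example.com/mcp"
vaults = {
    "vlt_user": [{"id": "vcrd_user", "mcp_server_url": url}],
    "vlt_shared": [{"id": "vcrd_shared", "mcp_server_url": url}],
}
match = find_mcp_credential(["vlt_user", "vlt_shared"], vaults, url)
print(match["id"])  # vcrd_user
```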

## Rotate a credential

You can update secret values, `display_name` (java, php: `displayName`; csharp, go: `DisplayName`), and, on environment variable credentials, `injection_location` (java, php: `injectionLocation`; csharp, go: `InjectionLocation`).

Updates to `injection_location` merge field by field, as described in the **Environment variable** tab of [Add a credential](https://platform.claude.com/docs/en/managed-agents/vaults#add-a-credential). For a running session, such an update takes effect the same way as a secret rotation: the session’s credentials are re-resolved without a restart, as described in [Credential lifecycle](https://platform.claude.com/docs/en/managed-agents/vaults#credential-lifecycle), and the updated locations apply to the session’s subsequent outbound requests.

The structural fields `mcp_server_url` (java: `mcpServerUrl`; php: `mcpServerURL`; csharp: `McpServerUrl`; go: `MCPServerURL`), `secret_name` (java, php: `secretName`; csharp, go: `SecretName`), `token_endpoint` (java, php: `tokenEndpoint`; csharp, go: `TokenEndpoint`), and `client_id` (java: `clientId`; php: `clientID`; csharp, go: `ClientID`) are locked after creation. To change them, archive the credential and create a new one.

<CodeGroup>
  ```bash cURL
  curl --fail-with-body -sS \
    "https://api.anthropic.com/v1/vaults/$VAULT_ID/credentials/$CREDENTIAL_ID" \
    -H "x-api-key: $ANTHROPIC_API_KEY" \
    -H "anthropic-version: 2026-10-21" \
    -H "anthropic-beta: managed-agents-2026-04-01" \
    -H "content-type: application/json" \
    -d @- <<'EOF'
  {
    "auth": {
      "type": "mcp_oauth",
      "access_token": "xoxp-new-...",
      "expires_at": "2099-12-31T23:59:59Z",
      "refresh": {"refresh_token": "xoxe-1-new-..."}
    }
  }
  EOF
  ```

  ```bash CLI
  ant beta:vaults:credentials update \
    --vault-id "$VAULT_ID" \
    --credential-id "$CREDENTIAL_ID" <<'YAML'
  auth:
    type: mcp_oauth
    access_token: xoxp-new-...
    expires_at: "2099-12-31T23:59:59Z"
    refresh:
      refresh_token: xoxe-1-new-...
  YAML
  ```

  ```python Python
  client.beta.vaults.credentials.update(
      credential.id,
      vault_id=vault.id,
      auth={
          "type": "mcp_oauth",
          "access_token": "xoxp-new-...",
          "expires_at": "2099-12-31T23:59:59Z",
          "refresh": {"refresh_token": "xoxe-1-new-..."},
      },
  )
  ```

  ```typescript TypeScript
  await client.beta.vaults.credentials.update(credential.id, {
    vault_id: vault.id,
    auth: {
      type: "mcp_oauth",
      access_token: "xoxp-new-...",
      expires_at: "2099-12-31T23:59:59Z",
      refresh: {
        refresh_token: "xoxe-1-new-..."
      }
    }
  });
  ```

  ```csharp C#
  await client.Beta.Vaults.Credentials.Update(credential.ID, new()
  {
      VaultID = vault.ID,
      Auth = new BetaManagedAgentsMcpOAuthUpdateParams
      {
          AccessToken = "xoxp-new-...",
          ExpiresAt = DateTimeOffset.Parse("2099-12-31T23:59:59Z"),
          Refresh = new() { RefreshToken = "xoxe-1-new-..." },
      },
  });
  ```

  ```go Go
  _, err = client.Beta.Vaults.Credentials.Update(ctx, credential.ID, anthropic.BetaVaultCredentialUpdateParams{
  	VaultID: vault.ID,
  	Auth: anthropic.BetaVaultCredentialUpdateParamsAuthUnion{
  		OfMCPOAuth: &anthropic.BetaManagedAgentsMCPOAuthUpdateParams{
  			AccessToken: anthropic.String("xoxp-new-..."),
  			ExpiresAt:   anthropic.Time(time.Date(2099, time.December, 31, 23, 59, 59, 0, time.UTC)),
  			Refresh: anthropic.BetaManagedAgentsMCPOAuthRefreshUpdateParams{
  				RefreshToken: anthropic.String("xoxe-1-new-..."),
  			},
  		},
  	},
  })
  if err != nil {
  	panic(err)
  }
  ```

  ```java Java
  client.beta().vaults().credentials().update(credential.id(),
      CredentialUpdateParams.builder()
          .vaultId(vault.id())
          .auth(BetaManagedAgentsMcpOAuthUpdateParams.builder()
              .accessToken("xoxp-new-...")
              .expiresAt(OffsetDateTime.parse("2099-12-31T23:59:59Z"))
              .refresh(BetaManagedAgentsMcpOAuthRefreshUpdateParams.builder()
                  .refreshToken("xoxe-1-new-...")
                  .build())
              .build())
          .build());
  ```

  ```php PHP
  $client->beta->vaults->credentials->update(
      $credential->id,
      vaultID: $vault->id,
      auth: ManagedAgentsMCPOAuthUpdateParams::with(
          accessToken: 'xoxp-new-...',
          expiresAt: new \DateTimeImmutable('2099-12-31T23:59:59Z'),
          refresh: ManagedAgentsMCPOAuthRefreshUpdateParams::with(refreshToken: 'xoxe-1-new-...'),
      ),
  );
  ```

  ```ruby Ruby
  client.beta.vaults.credentials.update(
    credential.id,
    vault_id: vault.id,
    auth: {
      type: "mcp_oauth",
      access_token: "xoxp-new-...",
      expires_at: "2099-12-31T23:59:59Z",
      refresh: {refresh_token: "xoxe-1-new-..."}
    }
  )
  ```

  ```rust Rust
  let refresh =
      BetaManagedAgentsMcpOAuthRefreshUpdateParams::new().refresh_token("xoxe-1-new-...");
  let auth = BetaManagedAgentsMcpOAuthUpdateParams::new()
      .access_token("xoxp-new-...")
      .expires_at("2099-12-31T23:59:59Z".parse::<Timestamp>()?)
      .refresh(refresh);
  let params = CredentialUpdateParams::builder()
      .vault_id(&vault.id)
      .credential_id(&credential.id)
      .auth(auth)
      .build();
  client.beta().vaults().credentials().update(params).await?;
  ```
</CodeGroup>
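
To choose between updating a credential and replacing it, you can scan the intended change for locked fields. This is a minimal sketch: `locked_fields` is a hypothetical helper, and it assumes any locked field present in the payload, at any nesting depth, is an attempt to change that field.

```python
LOCKED = {"mcp_server_url", "secret_name", "token_endpoint", "client_id"}


def locked_fields(payload: dict) -> list:
    """Hypothetical helper: list locked fields found anywhere in an update payload."""
    found = set()
    for key, value in payload.items():
        # Assumption: including a locked field means trying to change it.
        if key in LOCKED:
            found.add(key)
        if isinstance(value, dict):
            found.update(locked_fields(value))  # Also check nested objects such as refresh.
    return sorted(found)


rotation = {
    "type": "mcp_oauth",
    "access_token": "xoxp-new-...",
    "refresh": {"refresh_token": "xoxe-1-new-..."},
}
print(locked_fields(rotation))  # []
print(locked_fields({"refresh": {"client_id": "hypothetical-id"}}))  # ['client_id']
```

An empty result means the change touches no locked field; otherwise, archive the credential and create a new one.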

## Credential lifecycle

Credentials are re-resolved periodically, both during a session and during the vault lifecycle, so rotating, archiving, or deleting a credential takes effect in running sessions without a restart.

To be notified when a credential is archived, is deleted, or fails to refresh, subscribe to the vault and credential [webhooks](https://platform.claude.com/docs/en/managed-agents/webhooks) for those lifecycle changes.

| Event | Trigger |
| ----- | ----- |
| `vault.archived` | Vault archived. A `vault_credential.archived` event is also emitted for each underlying credential. |
| `vault.deleted` | Vault deleted. A `vault_credential.deleted` event is also emitted for each underlying credential. |
| `vault_credential.archived` | Credential archived, either directly or as a result of vault archival. |
| `vault_credential.deleted` | Credential deleted, either directly or as a result of vault deletion. |
| `vault_credential.refresh_failed` | An `mcp_oauth` credential cannot be refreshed (invalid refresh token, or irrecoverable error from the OAuth server). |

<Note>
  This is a non-exhaustive list of webhooks; see [Subscribe to webhooks](https://platform.claude.com/docs/en/managed-agents/webhooks) for the complete list.
</Note>

For `mcp_oauth` credentials, re-resolution also refreshes the access token if it has expired. If the refresh fails, a `vault_credential.refresh_failed` event is emitted.
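
A webhook handler might route these events as follows. This is a minimal sketch that takes only the event type string, because the payload shape and signature verification are not covered here; the function name and action labels are hypothetical.

```python
# Event types come from the table; the action labels are hypothetical.
ACTIONS = {
    "vault.archived": "stop_referencing_vault",
    "vault.deleted": "stop_referencing_vault",
    "vault_credential.archived": "mark_credential_unavailable",
    "vault_credential.deleted": "mark_credential_unavailable",
    "vault_credential.refresh_failed": "diagnose_refresh",
}


def route_event(event_type: str) -> str:
    """Hypothetical router: map a webhook event type to an application action."""
    # The table is not exhaustive, so unrecognized types are ignored.
    return ACTIONS.get(event_type, "ignore")


print(route_event("vault_credential.refresh_failed"))  # diagnose_refresh
```

Because vault archival and deletion also emit an event for each credential, the vault-level action does not need to update per-credential state itself.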

### Diagnose an OAuth refresh failure

To diagnose why a refresh failed, call `POST /v1/vaults/{vault_id}/credentials/{credential_id}/mcp_oauth_validate`. In the SDK, use `client.beta.vaults.credentials.mcp_oauth_validate(...)` (typescript: `client.beta.vaults.credentials.mcpOAuthValidate(...)`; csharp: `client.Beta.Vaults.Credentials.McpOAuthValidate(...)`; go: `client.Beta.Vaults.Credentials.MCPOAuthValidate(...)`; java: `client.beta().vaults().credentials().mcpOAuthValidate(...)`; php: `$client->beta->vaults->credentials->mcpOAuthValidate(...)`; rust: `client.beta().vaults().credentials().mcp_oauth_validate(...)`).

The right action depends on the error type. The top-level `status` (csharp, go: `Status`) tells you what to do next:

* `valid`: the token works; no action needed.
* `invalid`: the grant is gone or the OAuth server rejected the refresh with a 4xx other than 429. Prompt the end user to re-authorize.
* `unknown`: a transient error (5xx, 429, or network failure). Wait and retry.

<CodeGroup>
  ```bash cURL
  curl --fail-with-body -sS -X POST \
    "https://api.anthropic.com/v1/vaults/$VAULT_ID/credentials/$CREDENTIAL_ID/mcp_oauth_validate?beta=true" \
    -H "x-api-key: $ANTHROPIC_API_KEY" \
    -H "anthropic-version: 2026-10-21" \
    -H "anthropic-beta: managed-agents-2026-04-01"
  ```

  ```bash CLI
  ant beta:vaults:credentials mcp-oauth-validate \
    --vault-id "$VAULT_ID" \
    --credential-id "$CREDENTIAL_ID"
  ```

  ```python Python
  validation = client.beta.vaults.credentials.mcp_oauth_validate(
      credential.id,
      vault_id=vault.id,
  )
  print(validation.status)  # "valid", "invalid", or "unknown"
  ```

  ```typescript TypeScript
  const validation = await client.beta.vaults.credentials.mcpOAuthValidate(credential.id, {
    vault_id: vault.id
  });
  console.log(validation.status); // "valid", "invalid", or "unknown"
  ```

  ```csharp C#
  var validation = await client.Beta.Vaults.Credentials.McpOAuthValidate(credential.ID, new()
  {
      VaultID = vault.ID,
  });
  Console.WriteLine(validation.Status.Raw()); // "valid", "invalid", or "unknown"
  ```

  ```go Go
  validation, err := client.Beta.Vaults.Credentials.MCPOAuthValidate(ctx, credential.ID, anthropic.BetaVaultCredentialMCPOAuthValidateParams{
  	VaultID: vault.ID,
  })
  if err != nil {
  	panic(err)
  }
  fmt.Println(validation.Status) // "valid", "invalid", or "unknown"
  ```

  ```java Java
  var validation = client.beta().vaults().credentials().mcpOAuthValidate(credential.id(),
      CredentialMcpOAuthValidateParams.builder()
          .vaultId(vault.id())
          .build());
  IO.println(validation.status()); // valid, invalid, or unknown
  ```

  ```php PHP
  $validation = $client->beta->vaults->credentials->mcpOAuthValidate(
      $credential->id,
      vaultID: $vault->id,
  );
  echo $validation->status . "\n"; // "valid", "invalid", or "unknown"
  ```

  ```ruby Ruby
  validation = client.beta.vaults.credentials.mcp_oauth_validate(
    credential.id,
    vault_id: vault.id
  )
  puts validation.status # :valid, :invalid, or :unknown
  ```

  ```rust Rust
  let credentials = client.beta().vaults().credentials();
  let params = CredentialMcpOAuthValidateParams::builder()
      .vault_id(&vault.id)
      .credential_id(&credential.id)
      .build();
  let validation = credentials.mcp_oauth_validate(params).await?;
  println!("{}", validation.status); // "valid", "invalid", or "unknown"
  ```
</CodeGroup>

The response is a `vault_credential_validation` object. `mcp_probe` includes the failed MCP handshake step; `refresh` includes the outcome of the attempted refresh.

```json
{
  "type": "vault_credential_validation",
  "credential_id": "vcrd_01ABC...",
  "vault_id": "vlt_01XYZ...",
  "validated_at": "2026-04-29T17:12:00Z",
  "has_refresh_token": false,
  "status": "invalid",
  "mcp_probe": {
    "method": "initialize",
    "http_response": {
      "status_code": 401,
      "content_type": "application/json",
      "body": "{\"error\":\"invalid_token\"}",
      "body_truncated": false
    }
  },
  "refresh": {
    "status": "no_refresh_token",
    "http_response": null
  }
}
```
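
The three `status` values map to a small decision loop. This is a minimal sketch: `diagnose`, its return labels, the attempt count, and the exponential backoff are assumptions for illustration, not values the API prescribes.

```python
import time
from typing import Callable


def diagnose(validate: Callable[[], str], attempts: int = 3, base_delay: float = 1.0) -> str:
    """Hypothetical helper: call validate() until it returns a definitive status."""
    for attempt in range(attempts):
        status = validate()
        if status == "valid":
            return "no_action"
        if status == "invalid":
            return "reauthorize"
        # "unknown" is transient. Assumed policy: double the wait before each retry.
        if attempt < attempts - 1:
            time.sleep(base_delay * 2**attempt)
    return "retry_later"


# Stubbed statuses: one transient failure, then a definitive answer.
statuses = iter(["unknown", "invalid"])
action = diagnose(lambda: next(statuses), base_delay=0.01)
print(action)  # reauthorize
```

Against the API, pass a callable such as `lambda: client.beta.vaults.credentials.mcp_oauth_validate(credential.id, vault_id=vault.id).status`.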

## Other operations

* **List vaults or credentials:** Paginated, newest first. Archived records are excluded by default (pass `include_archived=true` to include them).
* **Archive a vault:** `POST /v1/vaults/{id}/archive`. Cascades to all credentials. Secrets are purged; records are retained for auditing. Future sessions referencing this vault fail; running sessions continue.
* **Archive a credential:** `POST /v1/vaults/{id}/credentials/{cred_id}/archive`. Purges the secret payload; the credential key (`mcp_server_url` or `secret_name`) remains visible and is freed for a replacement credential.
* **Delete a vault or credential:** Hard delete. The record is not retained. Use archive if you need an audit trail.
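
The two archive endpoints differ only in their path. This minimal sketch builds either request with the standard library, reusing the headers from the cURL examples on this page. The helper name and IDs are hypothetical, and it assumes the archive calls need no request body.

```python
import os
import urllib.request
from typing import Optional

BASE_URL = "https://api.anthropic.com/v1/vaults"


def archive_request(vault_id: str, credential_id: Optional[str] = None) -> urllib.request.Request:
    """Hypothetical helper: build (but do not send) an archive request."""
    path = f"{BASE_URL}/{vault_id}"
    if credential_id is not None:
        path += f"/credentials/{credential_id}"  # Archive one credential, not the vault.
    return urllib.request.Request(
        f"{path}/archive",
        method="POST",  # Assumption: no request body is required.
        headers={
            "x-api-key": os.environ.get("ANTHROPIC_API_KEY", ""),
            "anthropic-version": "2026-10-21",
            "anthropic-beta": "managed-agents-2026-04-01",
        },
    )


request = archive_request("vlt_example", "vcrd_example")  # Hypothetical IDs.
print(request.full_url)
# https://api.anthropic.com/v1/vaults/vlt_example/credentials/vcrd_example/archive
```

Send it with `urllib.request.urlopen(request)`. Omitting `credential_id` targets the whole vault, which cascades to all of its credentials.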

## Availability

Vaults are in beta on every model.

### API support

#### Claude API, [Claude Platform on AWS](https://platform.claude.com/docs/en/build-with-claude/claude-platform-on-aws), [Claude Models on Google Cloud (Anthropic managed)](https://platform.claude.com/docs/en/build-with-claude/claude-models-on-google-cloud/anthropic-managed)

| API | Status | Models |
| ----- | ----- | ----- |
| [Managed Agents](https://platform.claude.com/docs/en/managed-agents/overview) | Beta | [All models](https://platform.claude.com/docs/en/models/overview) |

### Required beta headers

[Beta headers overview](https://platform.claude.com/docs/en/api/beta-headers)

Beta headers allow you to access experimental features and new model capabilities before they become part of the standard API.

* `managed-agents-2026-04-01`

### Data handling

[Data handling overview](https://platform.claude.com/docs/en/manage-claude/api-and-data-retention#feature-eligibility)

| Item | Zero data retention | HIPAA |
| ----- | ----- | ----- |
| Status | Not eligible | Not eligible |
| Details | Not eligible for ZDR, except for self-hosted Managed Agents under Legacy ZDR. Sessions are stateful resources; transcripts persist until you delete them. [Learn more](https://platform.claude.com/docs/en/managed-agents/self-hosted-data-and-access#how-long-data-is-kept) | Not eligible for HIPAA. Applies to all Managed Agents sub-features. |

Applicable endpoints:

* `/v1/agents`
* `/v1/sessions`
* `/v1/environments`