---
title: Define outcomes
url: https://platform.claude.com/docs/en/managed-agents/define-outcomes
description: Tell the agent what 'done' looks like, and let it iterate until it gets there.
featureMetadata:
  topic:
    title: Managed Agents
    url: https://platform.claude.com/docs/en/managed-agents/overview
  status: beta
  betaHeader: managed-agents-2026-04-01
  zdr:
    eligibility: not-eligible
    note: Not eligible for ZDR, except for self-hosted Managed Agents under Legacy ZDR. Sessions are stateful resources; transcripts persist until you delete them.
  supportedModels:
    - claude-fable-5-2
    - claude-mythos-5-2
    - claude-fable-5-1
    - claude-mythos-5-1
    - claude-fable-5
    - claude-mythos-5
    - claude-mythos-preview
    - claude-opus-5-6
    - claude-opus-5-5
    - claude-opus-5
    - claude-sonnet-5-6
    - claude-sonnet-5-5
    - claude-sonnet-5
    - claude-haiku-5-5
    - claude-haiku-4-5-20251001
    - claude-opus-4-8
    - claude-opus-4-7
    - claude-opus-4-6
    - claude-sonnet-4-6
    - claude-opus-4-5-20251101
  supportedPlatforms:
    Claude API: beta
    Claude Platform on AWS: beta
    Claude Models on Google Cloud (Anthropic managed): beta
---

An outcome tells the session what the end result should look like and how to measure its quality. The agent works toward that target, revising its work after each evaluation until the outcome is met or it runs out of iterations.

When you define an outcome, the harness automatically provisions a *grader* to evaluate the artifact against a rubric. The grader uses a separate context window to avoid being influenced by the main agent’s implementation choices.

The grader returns an explanation summarizing which criteria passed or failed, or confirming that the artifact satisfies the rubric. That feedback is handed back to the agent for the next iteration.
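
This loop can be sketched as a small simulation. It is a minimal sketch of the control flow, not the harness implementation: `run_outcome`, `toy_agent`, and `toy_grader` are hypothetical, and it assumes `max_iterations` caps the number of evaluations.

```python
def run_outcome(agent, grader, rubric, max_iterations=3):
    """Hypothetical model of the work, grade, revise loop."""
    feedback = None
    # Assumption: max_iterations is the maximum number of evaluations.
    for iteration in range(max_iterations):
        artifact = agent(feedback)
        # The grader receives only the artifact and the rubric,
        # which stands in for its separate context window.
        passed, feedback = grader(artifact, rubric)
        if passed:
            return "satisfied", iteration
    return "max_iterations_reached", max_iterations - 1


def toy_agent(feedback):
    # Hypothetical agent: adds the second column only after it gets feedback.
    return "price,volume" if feedback else "price"


def toy_grader(artifact, rubric):
    # Hypothetical grader: checks each criterion independently.
    missing = [criterion for criterion in rubric if criterion not in artifact]
    if missing:
        return False, "Missing: " + ", ".join(missing)
    return True, "All criteria met"


print(run_outcome(toy_agent, toy_grader, ["price", "volume"]))  # ('satisfied', 1)
```

In this sketch, the feedback string is the only information that flows from the grader back to the agent.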

## Create a rubric

Every outcome requires a rubric: a markdown document that lists the criteria the grader scores.

<Accordion title="Tips for writing effective rubrics">
  Structure the rubric as explicit, gradeable criteria, such as “The CSV contains a price column with numeric values” rather than “The data looks good.” The grader scores each criterion independently, so vague criteria produce noisy evaluations.

  If you don’t have a rubric, give Claude a known-good artifact, ask it to analyze what makes the artifact good, and turn that analysis into a rubric. This often produces better results than writing criteria with no example to start from.
</Accordion>

Example rubric:

```markdown
# DCF Model Rubric

## Revenue Projections
- Uses historical revenue data from the last 5 fiscal years
- Projects revenue for at least 5 years forward
- Growth rate assumptions are explicitly stated and reasonable

## Cost Structure
- COGS and operating expenses are modeled separately
- Margins are consistent with historical trends or deviations are justified

## Discount Rate
- WACC is calculated with stated assumptions for cost of equity and cost of debt
- Beta, risk-free rate, and equity risk premium are sourced or justified

## Terminal Value
- Uses either perpetuity growth or exit multiple method (stated which)
- Terminal growth rate does not exceed long-term GDP growth

## Output Quality
- All figures are in a single .xlsx file with clearly labeled sheets
- Key assumptions are on a separate "Assumptions" sheet
- Sensitivity analysis on WACC and terminal growth rate is included
```
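
Because each criterion is scored independently, it can help to list them one by one before you use the rubric. The following is a minimal local sketch, assuming the layout of the example rubric (`##` headings followed by `-` bullets). The `list_criteria` helper is hypothetical and does not describe how the grader reads the rubric.

```python
def list_criteria(rubric: str) -> dict:
    """Hypothetical helper: map each section heading to its bullet criteria."""
    sections = {}
    current = None
    for raw_line in rubric.splitlines():
        line = raw_line.strip()
        # Assumption: "## " starts a section and "- " starts a criterion.
        if line.startswith("## "):
            current = line[3:]
            sections[current] = []
        elif line.startswith("- ") and current is not None:
            sections[current].append(line[2:])
    return sections


rubric_text = """# DCF Model Rubric

## Revenue Projections
- Uses historical revenue data from the last 5 fiscal years
- Projects revenue for at least 5 years forward

## Output Quality
- All figures are in a single .xlsx file with clearly labeled sheets
"""

# Print each criterion so you can check that it is gradeable on its own.
for section, criteria in list_criteria(rubric_text).items():
    for criterion in criteria:
        print(f"{section}: {criterion}")
```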

Pass the rubric as inline text on `user.define_outcome` (see [Create a session with an outcome](https://platform.claude.com/docs/en/managed-agents/define-outcomes#create-a-session-with-an-outcome)), or upload it through the Files API for reuse across sessions.

<CodeGroup>
  ```bash cURL
  curl -fsSL https://api.anthropic.com/v1/files \
    -H "x-api-key: $ANTHROPIC_API_KEY" \
    -H "anthropic-version: 2026-10-21" \
    -F file=@/tmp/rubric.md
  ```

  ```bash CLI
  ant files upload --file /tmp/rubric.md
  ```

  ```python Python
  import time
  from pathlib import Path

  from anthropic import Anthropic

  client = Anthropic()

  RUBRIC = """# DCF Model Rubric

  ## Revenue Projections
  - Uses historical revenue data from the last 5 fiscal years
  - Projects revenue for at least 5 years forward

  ## Output Quality
  - All figures are in a single .xlsx file with clearly labeled sheets
  """
  Path("/tmp/rubric.md").write_text(RUBRIC)

  rubric = client.files.upload(file=Path("/tmp/rubric.md"))
  print(f"Uploaded rubric: {rubric.id}")
  ```

  ```typescript TypeScript
  import { writeFile, readFile } from "node:fs/promises";

  import Anthropic from "@anthropic-ai/sdk";
  import { toFile } from "@anthropic-ai/sdk";

  const client = new Anthropic();

  const RUBRIC = `# DCF Model Rubric

  ## Revenue Projections
  - Uses historical revenue data from the last 5 fiscal years
  - Projects revenue for at least 5 years forward

  ## Output Quality
  - All figures are in a single .xlsx file with clearly labeled sheets
  `;
  await writeFile("/tmp/rubric.md", RUBRIC);

  const rubric = await client.files.upload({
    file: await toFile(readFile("/tmp/rubric.md"), "/tmp/rubric.md")
  });
  console.log(`Uploaded rubric: ${rubric.id}`);
  ```

  ```csharp C#
  using Anthropic;
  using Anthropic.Models.Beta.Agents;
  using Anthropic.Models.Beta.Environments;
  using Anthropic.Models.Beta.Sessions;
  using Anthropic.Models.Beta.Sessions.Events;
  using Anthropic.Models.Files;

  var client = new AnthropicClient();

  const string Rubric = """
      # DCF Model Rubric

      ## Revenue Projections
      - Uses historical revenue data from the last 5 fiscal years
      - Projects revenue for at least 5 years forward

      ## Output Quality
      - All figures are in a single .xlsx file with clearly labeled sheets
      """;
  await File.WriteAllTextAsync("/tmp/rubric.md", Rubric);

  var rubric = await client.Files.Upload(new()
  {
      File = File.OpenRead("/tmp/rubric.md"),
  });
  Console.WriteLine($"Uploaded rubric: {rubric.ID}");
  ```

  ```go Go
  package main

  import (
  	"context"
  	"fmt"
  	"io"
  	"os"
  	"time"

  	"github.com/anthropics/anthropic-sdk-go/v2"
  )

  const rubric = `# DCF Model Rubric

  ## Revenue Projections
  - Uses historical revenue data from the last 5 fiscal years
  - Projects revenue for at least 5 years forward

  ## Output Quality
  - All figures are in a single .xlsx file with clearly labeled sheets
  `

  func main() {
  	ctx := context.Background()
  	client := anthropic.NewClient()

  	if err := os.WriteFile("/tmp/rubric.md", []byte(rubric), 0o644); err != nil {
  		panic(err)
  	}

  	f, err := os.Open("/tmp/rubric.md")
  	if err != nil {
  		panic(err)
  	}
  	defer f.Close()

  	uploaded, err := client.Files.Upload(ctx, anthropic.FileUploadParams{
  		File: anthropic.File(f, "rubric.md", "text/markdown"),
  	})
  	if err != nil {
  		panic(err)
  	}
  	fmt.Printf("Uploaded rubric: %s\n", uploaded.ID)
  }
  ```

  ```java Java
  import com.anthropic.client.okhttp.AnthropicOkHttpClient;
  import com.anthropic.core.http.HttpResponse;
  import com.anthropic.models.beta.AnthropicBeta;
  import com.anthropic.models.beta.agents.AgentCreateParams;
  import com.anthropic.models.beta.agents.BetaManagedAgentsAgentToolset20260401Params;
  import com.anthropic.models.beta.agents.BetaManagedAgentsModel;
  import com.anthropic.models.beta.environments.BetaCloudConfigParams;
  import com.anthropic.models.beta.environments.BetaLimitedNetworkParams;
  import com.anthropic.models.beta.environments.EnvironmentCreateParams;
  import com.anthropic.models.beta.files.FileListParams;
  import com.anthropic.models.beta.sessions.SessionCreateParams;
  import com.anthropic.models.beta.sessions.events.BetaManagedAgentsTextRubricParams;
  import com.anthropic.models.beta.sessions.events.BetaManagedAgentsUserDefineOutcomeEventParams;
  import com.anthropic.models.beta.sessions.events.BetaManagedAgentsUserInterruptEventParams;
  import com.anthropic.models.beta.sessions.events.EventSendParams;
  import com.anthropic.models.files.FileUploadParams;

  import java.io.InputStream;
  import java.nio.file.Files;
  import java.nio.file.Path;
  import java.nio.file.StandardCopyOption;

  void main() throws Exception {
      var client = AnthropicOkHttpClient.fromEnv();

      var RUBRIC = """
          # DCF Model Rubric

          ## Revenue Projections
          - Uses historical revenue data from the last 5 fiscal years
          - Projects revenue for at least 5 years forward

          ## Output Quality
          - All figures are in a single .xlsx file with clearly labeled sheets
          """;
      Files.writeString(Path.of("/tmp/rubric.md"), RUBRIC);

      var rubric = client.files().upload(
          FileUploadParams.builder()
              .file(Path.of("/tmp/rubric.md"))
              .build());
      IO.println("Uploaded rubric: " + rubric.id());
  }
  ```

  ```php PHP
  use Anthropic\Client;
  use Anthropic\Core\FileParam;

  $client = new Client();

  $rubricText = <<<'MD'
  # DCF Model Rubric

  ## Revenue Projections
  - Uses historical revenue data from the last 5 fiscal years
  - Projects revenue for at least 5 years forward

  ## Output Quality
  - All figures are in a single .xlsx file with clearly labeled sheets
  MD;
  file_put_contents('/tmp/rubric.md', $rubricText);

  $rubric = $client->files->upload(
      file: FileParam::fromResource(fopen('/tmp/rubric.md', 'r'), contentType: 'text/markdown'),
  );
  echo "Uploaded rubric: {$rubric->id}\n";
  ```

  ```ruby Ruby
  require "anthropic"
  require "pathname"

  client = Anthropic::Client.new

  RUBRIC = <<~MD
    # DCF Model Rubric

    ## Revenue Projections
    - Uses historical revenue data from the last 5 fiscal years
    - Projects revenue for at least 5 years forward

    ## Output Quality
    - All figures are in a single .xlsx file with clearly labeled sheets
  MD
  File.write("/tmp/rubric.md", RUBRIC)

  rubric = client.files.upload(file: Pathname.new("/tmp/rubric.md"))
  puts "Uploaded rubric: #{rubric.id}"
  ```

  ```rust Rust
  use anthropic::Upload;
  use indoc::indoc;

  let client = anthropic::Client::from_env()?;

  let rubric_text = indoc! {"
      # DCF Model Rubric

      ## Revenue Projections
      - Uses historical revenue data from the last 5 fiscal years
      - Projects revenue for at least 5 years forward

      ## Output Quality
      - All figures are in a single .xlsx file with clearly labeled sheets
  "};
  std::fs::write("/tmp/rubric.md", rubric_text)?;

  let upload = Upload::from_path("/tmp/rubric.md").await?;
  let rubric = client.files().upload(upload).await?;
  println!("Uploaded rubric: {}", rubric.id);
  ```
</CodeGroup>

## Create a session with an outcome

The following examples create a [session](https://platform.claude.com/docs/en/managed-agents/sessions) for an existing [agent](https://platform.claude.com/docs/en/managed-agents/agent-setup) and [environment](https://platform.claude.com/docs/en/managed-agents/environments) (both created separately), then send a `user.define_outcome` event. The agent starts work immediately. No additional user message event is required.

<CodeGroup>
  ```bash cURL
  # Create a session
  curl -fsSL https://api.anthropic.com/v1/sessions \
    -H "x-api-key: $ANTHROPIC_API_KEY" \
    -H "anthropic-version: 2026-10-21" \
    -H "anthropic-beta: managed-agents-2026-04-01" \
    --json '{
      "agent": "'"$AGENT_ID"'",
      "environment_id": "'"$ENVIRONMENT_ID"'",
      "title": "Financial analysis on Costco"
    }'

  # Define the outcome: SESSION_ID is the ID from the create response
  # The agent starts working when it receives the event
  # For an uploaded rubric, set type to file in the rubric object, and replace its content
  # field with a file_id field that holds the ID from the upload response.
  # max_iterations is optional. The default is 3 and the maximum is 20.
  curl -fsSL "https://api.anthropic.com/v1/sessions/$SESSION_ID/events" \
    -H "x-api-key: $ANTHROPIC_API_KEY" \
    -H "anthropic-version: 2026-10-21" \
    -H "anthropic-beta: managed-agents-2026-04-01" \
    --json '{
      "events": [
        {
          "type": "user.define_outcome",
          "description": "Build a DCF model for Costco in .xlsx",
          "rubric": {"type": "text", "content": "# DCF Model Rubric\n..."},
          "max_iterations": 5
        }
      ]
    }'
  ```

  ```bash CLI
  # Create a session
  ant beta:sessions create \
    --agent "$AGENT_ID" \
    --environment-id "$ENVIRONMENT_ID" \
    --title "Financial analysis on Costco"

  # Define the outcome: SESSION_ID is the ID from the create response
  # RUBRIC_ID is the ID from the rubric upload response
  # The agent starts working when it receives the event
  ant beta:sessions:events send --session-id "$SESSION_ID" <<YAML
  events:
    - type: user.define_outcome
      description: Build a DCF model for Costco in .xlsx
      rubric: {type: file, file_id: $RUBRIC_ID}
      # or: rubric: {type: text, content: "..."}
      max_iterations: 5  # optional; default 3, max 20
  YAML
  ```

  ```python Python
  # Create a session
  session = client.beta.sessions.create(
      agent=agent.id,
      environment_id=environment.id,
      title="Financial analysis on Costco",
  )

  # Define the outcome. The agent starts working on receipt.
  client.beta.sessions.events.send(
      session_id=session.id,
      events=[
          {
              "type": "user.define_outcome",
              "description": "Build a DCF model for Costco in .xlsx",
              "rubric": {"type": "text", "content": RUBRIC},
              # or: "rubric": {"type": "file", "file_id": rubric.id},
              "max_iterations": 5,  # optional; default 3, max 20
          }
      ],
  )
  ```

  ```typescript TypeScript
  // Create a session
  const session = await client.beta.sessions.create({
    agent: agent.id,
    environment_id: environment.id,
    title: "Financial analysis on Costco"
  });

  // Define the outcome. The agent starts working on receipt.
  await client.beta.sessions.events.send(session.id, {
    events: [
      {
        type: "user.define_outcome",
        description: "Build a DCF model for Costco in .xlsx",
        rubric: { type: "text", content: RUBRIC },
        // or: rubric: { type: "file", file_id: rubric.id },
        max_iterations: 5 // optional; default 3, max 20
      }
    ]
  });
  ```

  ```csharp C#
  // Create a session
  var session = await client.Beta.Sessions.Create(new()
  {
      Agent = agent.ID,
      EnvironmentID = environment.ID,
      Title = "Financial analysis on Costco",
  });

  // Define the outcome. The agent starts working on receipt.
  await client.Beta.Sessions.Events.Send(session.ID, new()
  {
      Events =
      [
          new BetaManagedAgentsUserDefineOutcomeEventParams
          {
              Description = "Build a DCF model for Costco in .xlsx",
              Rubric = new BetaManagedAgentsTextRubricParams { Content = Rubric },
              // or: Rubric = new BetaManagedAgentsFileRubricParams { FileID = rubric.ID },
              MaxIterations = 5, // optional; default 3, max 20
          },
      ],
  });
  ```

  ```go Go
  // Create a session
  session, err := client.Beta.Sessions.New(ctx, anthropic.BetaSessionNewParams{
  	Agent: anthropic.BetaSessionNewParamsAgentUnion{
  		OfString: anthropic.String(agent.ID),
  	},
  	EnvironmentID: environment.ID,
  	Title:         anthropic.String("Financial analysis on Costco"),
  })
  if err != nil {
  	panic(err)
  }

  // Define the outcome. The agent starts working on receipt.
  _, err = client.Beta.Sessions.Events.Send(ctx, session.ID, anthropic.BetaSessionEventSendParams{
  	Events: []anthropic.BetaManagedAgentsEventParamsUnion{{
  		OfUserDefineOutcome: &anthropic.BetaManagedAgentsUserDefineOutcomeEventParams{
  			Description: "Build a DCF model for Costco in .xlsx",
  			Rubric: anthropic.BetaManagedAgentsUserDefineOutcomeEventParamsRubricUnion{
  				OfText: &anthropic.BetaManagedAgentsTextRubricParams{
  					Content: rubric,
  				},
  			},
  			// or: OfFile: &anthropic.BetaManagedAgentsFileRubricParams{FileID: uploaded.ID},
  			MaxIterations: anthropic.Int(5), // optional; default 3, max 20
  		},
  	}},
  })
  if err != nil {
  	panic(err)
  }
  ```

  ```java Java
  // Create a session
  var session = client.beta().sessions().create(
      SessionCreateParams.builder()
          .agent(agent.id())
          .environmentId(environment.id())
          .title("Financial analysis on Costco")
          .build());

  // Define the outcome. The agent starts working on receipt.
  client.beta().sessions().events().send(
      session.id(),
      EventSendParams.builder()
          .addEvent(BetaManagedAgentsUserDefineOutcomeEventParams.builder()
              .description("Build a DCF model for Costco in .xlsx")
              .rubric(BetaManagedAgentsTextRubricParams.builder()
                  .content(RUBRIC)
                  .build())
              // or: .rubric(BetaManagedAgentsFileRubricParams.builder().fileId(rubric.id()).build())
              .maxIterations(5) // optional; default 3, max 20
              .build())
          .build());
  ```

  ```php PHP
  // Create a session
  $session = $client->beta->sessions->create(
      agent: $agent->id,
      environmentID: $environment->id,
      title: 'Financial analysis on Costco',
  );

  // Define the outcome. The agent starts working on receipt.
  $client->beta->sessions->events->send(
      $session->id,
      events: [
          [
              'type' => 'user.define_outcome',
              'description' => 'Build a DCF model for Costco in .xlsx',
              'rubric' => ['type' => 'text', 'content' => $rubricText],
              // or: 'rubric' => ['type' => 'file', 'file_id' => $rubric->id],
              'max_iterations' => 5, // optional; default 3, max 20
          ],
      ],
  );
  ```

  ```ruby Ruby
  # Create a session
  session = client.beta.sessions.create(
    agent: agent.id,
    environment_id: environment.id,
    title: "Financial analysis on Costco"
  )

  # Define the outcome. The agent starts working on receipt.
  client.beta.sessions.events.send_(
    session.id,
    events: [
      {
        type: "user.define_outcome",
        description: "Build a DCF model for Costco in .xlsx",
        rubric: {type: "text", content: RUBRIC},
        # or: rubric: {type: "file", file_id: rubric.id},
        max_iterations: 5 # optional; default 3, max 20
      }
    ]
  )
  ```

  ```rust Rust
  // Create a session
  let params = SessionCreateParams::builder()
      .agent(&agent.id)
      .environment_id(&environment.id)
      .title("Financial analysis on Costco")
      .build();
  let session = client.beta().sessions().create(params).await?;

  // Define the outcome. The agent starts working on receipt.
  let outcome = BetaManagedAgentsUserDefineOutcomeEventParams::builder()
      .description("Build a DCF model for Costco in .xlsx")
      .rubric(BetaManagedAgentsRubricParams::text(rubric_text))
      // or: .rubric(BetaManagedAgentsRubricParams::file(&rubric.id))
      .max_iterations(5) // optional; default 3, max 20
      .build();
  let params = EventSendParams::builder()
      .session_id(&session.id)
      .add_event(outcome)
      .build();
  client.beta().sessions().events().send(params).await?;
  ```
</CodeGroup>

<Note>
  You can also define the outcome in the create request itself: pass a single `user.define_outcome` event in [`initial_events` (java, php: `initialEvents`; csharp, go: `InitialEvents`)](https://platform.claude.com/docs/en/managed-agents/sessions#seed-the-session-with-initial-events) to create the session and start work toward the outcome in one call.
</Note>
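
A single-call create request might be assembled as follows. This is a minimal sketch: the `build_session_body` helper and the placeholder IDs are hypothetical.

```python
import json


def build_session_body(agent_id, environment_id, description, rubric, max_iterations=3):
    """Hypothetical helper: a create request that also defines the outcome."""
    # The maximum is 20.
    if max_iterations > 20:
        raise ValueError("max_iterations must be at most 20")
    return {
        "agent": agent_id,
        "environment_id": environment_id,
        # Exactly one user.define_outcome event.
        "initial_events": [
            {
                "type": "user.define_outcome",
                "description": description,
                "rubric": {"type": "text", "content": rubric},
                "max_iterations": max_iterations,
            }
        ],
    }


# Placeholder IDs: replace them with your own agent and environment IDs.
body = build_session_body(
    "YOUR_AGENT_ID",
    "YOUR_ENVIRONMENT_ID",
    "Build a DCF model for Costco in .xlsx",
    "# DCF Model Rubric\n...",
    max_iterations=5,
)
print(json.dumps(body, indent=2))
```

You could send the printed JSON as the body of `POST /v1/sessions`, or unpack the dictionary into `client.beta.sessions.create(**body)`.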

## Outcome events

Progress on an outcome-oriented session appears on the event [stream](https://platform.claude.com/docs/en/managed-agents/events-and-streaming).

* `agent.*` events (such as messages and tool use) show progress toward the outcome.
* `span.outcome_evaluation_*` events are emitted only for outcome-oriented sessions. They report the current iteration and the progress and result of each grader evaluation.
* You can send `user.message` [events](https://platform.claude.com/docs/en/managed-agents/reference#event-types) to an outcome-oriented session to direct the agent’s work as it progresses. These messages are optional: the agent works toward the outcome on its own, iterating until it succeeds or runs out of iterations.
* A `user.interrupt` event pauses work on the current outcome and marks the `result` (csharp, go: `Result`) of the `span.outcome_evaluation_end` event as `interrupted`, allowing you to start a new outcome.
* After the final outcome evaluation, you can continue the session as a conversation or start a new outcome. The session retains the history of the prior outcome.
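
One way to turn these events into a progress log is to branch on `type`. This minimal sketch assumes each event is already parsed into a dictionary. The `describe_event` helper, the sample list, and the `agent.message` type used as a sample `agent.*` event are assumptions.

```python
from typing import Optional


def describe_event(event: dict) -> Optional[str]:
    """Hypothetical helper: return a log line, or None for events to skip."""
    kind = event["type"]
    if kind == "span.outcome_evaluation_start":
        # iteration is 0-indexed, so add 1 for display.
        return f"Evaluation {event['iteration'] + 1} started"
    if kind == "span.outcome_evaluation_end":
        return f"Evaluation {event['iteration'] + 1} ended: {event['result']}"
    if kind.startswith("agent."):
        return f"Agent progress: {kind}"
    # Heartbeats and all other event types are skipped.
    return None


# Assumed sample events, trimmed to the fields read above.
sample_events = [
    {"type": "agent.message"},
    {"type": "span.outcome_evaluation_start", "iteration": 0},
    {"type": "span.outcome_evaluation_ongoing", "iteration": 0},
    {"type": "span.outcome_evaluation_end", "iteration": 0, "result": "needs_revision"},
]

for sample in sample_events:
    line = describe_event(sample)
    if line is not None:
        print(line)
```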

### Define outcome user event

<Note>
  Only one outcome is supported at a time, but you can chain outcomes in sequence. To do this, send a new `user.define_outcome` event after the terminal `span.outcome_evaluation_end` event of the previous outcome.
</Note>

Send a `user.define_outcome` event to start an outcome. The event is echoed back on receipt with a `processed_at` (java, php: `processedAt`; csharp, go: `ProcessedAt`) timestamp and an `outcome_id` (java: `outcomeId`; php: `outcomeID`; csharp, go: `OutcomeID`).

```json
{
  "type": "user.define_outcome",
  "description": "Build a DCF model for Costco in .xlsx",
  "rubric": { "type": "file", "file_id": "file_01..." },
  "max_iterations": 5
}
```
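
Chaining outcomes might look like the following minimal sketch. The `chain_outcomes` helper is hypothetical. It assumes `send` submits one event to the session, `events` yields parsed stream events from a stream opened before the first send, and every result other than `needs_revision` is terminal.

```python
# Assumption: every end result except needs_revision is terminal.
TERMINAL = {"satisfied", "max_iterations_reached", "failed", "interrupted"}


def chain_outcomes(send, events, outcomes):
    """Hypothetical helper: run outcomes one at a time and collect results."""
    pending = list(outcomes)
    results = []
    if not pending:
        return results
    send(pending.pop(0))
    for event in events:
        if event["type"] != "span.outcome_evaluation_end":
            continue
        if event["result"] not in TERMINAL:
            continue  # The agent is revising the current outcome.
        results.append(event["result"])
        # Start the next outcome only if the previous one was satisfied.
        if event["result"] != "satisfied" or not pending:
            break
        send(pending.pop(0))
    return results


# Canned events stand in for a live stream.
sent = []
stream = [
    {"type": "span.outcome_evaluation_end", "result": "needs_revision"},
    {"type": "span.outcome_evaluation_end", "result": "satisfied"},
    {"type": "span.outcome_evaluation_end", "result": "satisfied"},
]
queue = [
    {"type": "user.define_outcome", "description": "First outcome"},
    {"type": "user.define_outcome", "description": "Second outcome"},
]
print(chain_outcomes(sent.append, stream, queue))  # ['satisfied', 'satisfied']
```

Stopping at the first result other than `satisfied` is a design choice for outcomes that build on each other. The sample events omit `rubric` for brevity, but real events need one.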

### Outcome evaluation start

Emitted when the grader starts evaluating an iteration. The `iteration` field is a 0-indexed revision counter: `0` is the first evaluation, `1` is the re-evaluation after the first revision, and so on.

```json
{
  "type": "span.outcome_evaluation_start",
  "id": "sevt_01def...",
  "outcome_id": "outc_01a...",
  "iteration": 0,
  "processed_at": "2026-03-25T14:01:45Z"
}
```

### Outcome evaluation ongoing

Heartbeat emitted while the grader runs. The grader’s internal reasoning is opaque: the event shows only that the grader is working.

```json
{
  "type": "span.outcome_evaluation_ongoing",
  "id": "sevt_01ghi...",
  "outcome_id": "outc_01a...",
  "iteration": 0,
  "processed_at": "2026-03-25T14:02:10Z"
}
```

### Outcome evaluation end

Emitted when an outcome evaluation cycle ends: after the grader finishes evaluating one iteration, or when the session is interrupted while an outcome is active. The `result` field indicates what happens next.

| Result | What happens next |
| ----- | ----- |
| `satisfied` | Session transitions to `idle`. |
| `needs_revision` | Agent starts a new iteration cycle. |
| `max_iterations_reached` | One final acknowledgment turn follows before the session transitions to `idle`. No further evaluation runs. |
| `failed` | Session transitions to `idle`. Returned when the rubric does not apply to the deliverables, for example if the description and rubric contradict each other. |
| `interrupted` | Emitted when the session is interrupted while an outcome is active, even if evaluation hadn’t started yet. If no `span.outcome_evaluation_start` event fired before the interrupt, `outcome_evaluation_start_id` is an empty string. |

```json
{
  "type": "span.outcome_evaluation_end",
  "id": "sevt_01jkl...",
  "outcome_evaluation_start_id": "sevt_01def...",
  "outcome_id": "outc_01a...",
  "result": "satisfied",
  "explanation": "All 12 criteria met: revenue projections use 5 years of historical data, WACC assumptions are stated, sensitivity table is included...",
  "iteration": 0,
  "usage": {
    "input_tokens": 2400,
    "output_tokens": 350,
    "cache_creation_input_tokens": 0,
    "cache_read_input_tokens": 1800
  },
  "processed_at": "2026-03-25T14:03:00Z"
}
```
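
The `outcome_evaluation_start_id` field lets you pair an end event with its start event, for example to time an evaluation. This minimal sketch assumes events are parsed dictionaries and uses a hypothetical `evaluation_seconds` helper and placeholder event IDs. It also handles the empty ID that an early interrupt produces.

```python
from datetime import datetime
from typing import Optional


def parse_timestamp(value: str) -> datetime:
    # Replace the Z suffix so fromisoformat also works before Python 3.11.
    return datetime.fromisoformat(value.replace("Z", "+00:00"))


def evaluation_seconds(end_event: dict, starts_by_id: dict) -> Optional[float]:
    """Hypothetical helper: seconds from start to end, or None if unpaired."""
    start_id = end_event["outcome_evaluation_start_id"]
    # The ID is empty when an interrupt arrived before evaluation started.
    if not start_id or start_id not in starts_by_id:
        return None
    started = parse_timestamp(starts_by_id[start_id]["processed_at"])
    ended = parse_timestamp(end_event["processed_at"])
    return (ended - started).total_seconds()


# Placeholder IDs with the timestamps from the example events.
starts = {"start-1": {"processed_at": "2026-03-25T14:01:45Z"}}
end = {
    "outcome_evaluation_start_id": "start-1",
    "processed_at": "2026-03-25T14:03:00Z",
}
print(evaluation_seconds(end, starts))  # 75.0
```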

## Check outcome status

You can either listen on the [event stream](https://platform.claude.com/docs/en/managed-agents/events-and-streaming) for `span.outcome_evaluation_end`, or poll `GET /v1/sessions/{session_id}` and read `outcome_evaluations[].result`. Until an evaluation completes, `result` reports `pending`, `running`, or `evaluating`:

<CodeGroup>
  ```bash cURL
  curl -fsSL "https://api.anthropic.com/v1/sessions/$SESSION_ID" \
    -H "x-api-key: $ANTHROPIC_API_KEY" \
    -H "anthropic-version: 2026-10-21" \
    -H "anthropic-beta: managed-agents-2026-04-01"
  ```

  ```bash CLI
  ant beta:sessions retrieve --session-id "$SESSION_ID"
  ```

  ```python Python
  session = client.beta.sessions.retrieve(session.id)

  for outcome in session.outcome_evaluations:
      print(f"{outcome.outcome_id}: {outcome.result}")
      # outc_01a...: satisfied
  ```

  ```typescript TypeScript
  const retrieved = await client.beta.sessions.retrieve(session.id);

  for (const outcome of retrieved.outcome_evaluations) {
    console.log(`${outcome.outcome_id}: ${outcome.result}`);
    // outc_01a...: satisfied
  }
  ```

  ```csharp C#
  session = await client.Beta.Sessions.Retrieve(session.ID);

  foreach (var outcome in session.OutcomeEvaluations)
  {
      Console.WriteLine($"{outcome.OutcomeID}: {outcome.Result}");
      // outc_01a...: satisfied
  }
  ```

  ```go Go
  session, err = client.Beta.Sessions.Get(ctx, session.ID, anthropic.BetaSessionGetParams{})
  if err != nil {
  	panic(err)
  }

  for _, outcome := range session.OutcomeEvaluations {
  	fmt.Printf("%s: %s\n", outcome.OutcomeID, outcome.Result)
  	// outc_01a...: satisfied
  }
  ```

  ```java Java
  var retrieved = client.beta().sessions().retrieve(session.id());

  for (var outcome : retrieved.outcomeEvaluations()) {
      IO.println(outcome.outcomeId() + ": " + outcome.result());
      // outc_01a...: satisfied
  }
  ```

  ```php PHP
  $session = $client->beta->sessions->retrieve($session->id);

  foreach ($session->outcomeEvaluations as $outcome) {
      echo "{$outcome->outcomeID}: {$outcome->result}\n";
      // outc_01a...: satisfied
  }
  ```

  ```ruby Ruby
  session = client.beta.sessions.retrieve(session.id)

  session.outcome_evaluations.each do
    puts "#{it.outcome_id}: #{it.result}"
    # outc_01a...: satisfied
  end
  ```

  ```rust Rust
  let session = client.beta().sessions().retrieve(&session.id).await?;

  for outcome in &session.outcome_evaluations {
      println!("{}: {}", outcome.outcome_id, outcome.result);
      // outc_01a...: satisfied
  }
  ```
</CodeGroup>
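
To wait for a final result, you can wrap the retrieve call in a polling loop. This is a minimal sketch: the `wait_for_outcome` helper and its default interval and timeout are hypothetical, and it assumes every end result other than `needs_revision` is terminal.

```python
import time

# Assumption: pending, running, evaluating, and needs_revision are not final.
TERMINAL = {"satisfied", "max_iterations_reached", "failed", "interrupted"}


def wait_for_outcome(client, session_id, outcome_id, interval=10.0, timeout=1800.0):
    """Hypothetical helper: poll until the outcome reports a terminal result."""
    deadline = time.monotonic() + timeout
    while True:
        session = client.beta.sessions.retrieve(session_id)
        for outcome in session.outcome_evaluations:
            # Match on outcome_id so results from earlier outcomes are ignored.
            if outcome.outcome_id == outcome_id and outcome.result in TERMINAL:
                return outcome.result
        if time.monotonic() >= deadline:
            raise TimeoutError(f"Outcome {outcome_id} did not finish in time")
        time.sleep(interval)
```

Call it as `wait_for_outcome(client, session.id, outcome_id)`, where `outcome_id` comes from the echoed `user.define_outcome` event.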

## Retrieve deliverables

The agent writes output files to `/mnt/session/outputs/` inside the sandbox. To retrieve them, list files through the [Files API](https://platform.claude.com/docs/en/build-with-claude/files) with the session ID as the `scope_id` (java: `scopeId`; php: `scopeID`; csharp, go: `ScopeID`), then download them by ID. This filter requires the `managed-agents-2026-04-01` beta header on the list request, so the SDK and CLI examples make that call through the `beta` namespace and pass the header explicitly.

Files appear in the list shortly after the agent finishes writing them, sometimes a few seconds after the session goes idle. If a file you expect is not listed yet, list again after a short delay. Once a file appears in the list, its upload is complete.

<CodeGroup>
  ```bash cURL
  # List files produced by this session
  # scope_id filtering requires the managed-agents beta
  curl -fsSL "https://api.anthropic.com/v1/files?scope_id=$SESSION_ID" \
    -H "x-api-key: $ANTHROPIC_API_KEY" \
    -H "anthropic-version: 2026-10-21" \
    -H "anthropic-beta: managed-agents-2026-04-01"

  # Download a file by the ID from the list
  curl -fsSL "https://api.anthropic.com/v1/files/$FILE_ID/content" \
    -H "x-api-key: $ANTHROPIC_API_KEY" \
    -H "anthropic-version: 2026-10-21" \
    -o /tmp/output.txt
  ```

  ```bash CLI
  # List files produced by this session
  # scope_id filtering requires the managed-agents beta on the files request
  ant beta:files list --scope-id "$SESSION_ID" --beta managed-agents-2026-04-01

  # Download a file by the ID from the list
  ant files download --file-id "$FILE_ID" --output /tmp/output.txt
  ```

  ```python Python
  # List files produced by this session
  # scope_id filtering requires the managed-agents beta on the files request
  files = client.beta.files.list(scope_id=session.id, betas=["managed-agents-2026-04-01"])
  for file in files:
      print(file.id, file.filename)

  # Download a file
  if files.data:
      content = client.files.download(files.data[0].id)
      content.write_to_file("/tmp/output.txt")
  ```

  ```typescript TypeScript
  // List files produced by this session
  // scope_id filtering requires the managed-agents beta on the files request
  const files = await client.beta.files.list({
    scope_id: session.id,
    betas: ["managed-agents-2026-04-01"]
  });
  for (const file of files.data) {
    console.log(file.id, file.filename);
  }

  // Download a file
  if (files.data.length > 0) {
    const content = await client.files.download(files.data[0].id);
    await writeFile("/tmp/output.txt", new Uint8Array(await content.arrayBuffer()));
  }
  ```

  ```csharp C#
  // List files produced by this session
  // (scope_id filtering requires the managed-agents beta on the files request)
  var files = await client.Beta.Files.List(new()
  {
      ScopeID = session.ID,
      Betas = ["managed-agents-2026-04-01"],
  });
  foreach (var file in files.Items)
  {
      Console.WriteLine($"{file.ID} {file.Filename}");
  }

  // Download a file
  if (files.Items.Count > 0)
  {
      using var download = await client.Files.Download(files.Items[0].ID);
      await using var output = File.Create("/tmp/output.txt");
      await (await download.ReadAsStream()).CopyToAsync(output);
  }
  ```

  ```go Go
  // Requires the "io" and "os" imports
  // List files produced by this session
  // (scope_id filtering requires the managed-agents beta on the files request)
  files, err := client.Beta.Files.List(ctx, anthropic.BetaFileListParams{
  	ScopeID: anthropic.String(session.ID),
  	Betas:   []anthropic.AnthropicBeta{anthropic.AnthropicBetaManagedAgents2026_04_01},
  })
  if err != nil {
  	panic(err)
  }
  for _, file := range files.Data {
  	fmt.Println(file.ID, file.Filename)
  }

  // Download a file
  if len(files.Data) > 0 {
  	resp, err := client.Files.Download(ctx, files.Data[0].ID, anthropic.FileDownloadParams{})
  	if err != nil {
  		panic(err)
  	}
  	defer resp.Body.Close()
  	out, err := os.Create("/tmp/output.txt")
  	if err != nil {
  		panic(err)
  	}
  	defer out.Close()
  	if _, err := io.Copy(out, resp.Body); err != nil {
  		panic(err)
  	}
  }
  ```

  ```java Java
  // List files produced by this session
  // (scope_id filtering requires the managed-agents beta on the files request)
  var files = client.beta().files().list(
      FileListParams.builder()
          .scopeId(session.id())
          .addBeta(AnthropicBeta.MANAGED_AGENTS_2026_04_01)
          .build());
  for (var file : files.data()) {
      IO.println(file.id() + " " + file.filename());
  }

  // Download a file
  if (!files.data().isEmpty()) {
      try (HttpResponse response = client.files().download(files.data().getFirst().id())) {
          try (InputStream body = response.body()) {
              Files.copy(body, Path.of("/tmp/output.txt"), StandardCopyOption.REPLACE_EXISTING);
          }
      }
  }
  ```

  ```php PHP
  // List files produced by this session
  // scope_id filtering requires the managed-agents beta on the files request
  $files = $client->beta->files->list(scopeID: $session->id, betas: ['managed-agents-2026-04-01']);
  foreach ($files->getItems() as $file) {
      echo "{$file->id} {$file->filename}\n";
  }

  // Download a file
  if (count($files->getItems()) > 0) {
      $content = $client->files->download($files->getItems()[0]->id);
      file_put_contents('/tmp/output.txt', $content);
  }
  ```

  ```ruby Ruby
  # List files produced by this session
  # scope_id filtering requires the managed-agents beta on the files request
  files = client.beta.files.list(scope_id: session.id, betas: ["managed-agents-2026-04-01"])
  files.data.each { |file| puts "#{file.id} #{file.filename}" }

  # Download a file
  if (first = files.data.first)
    content = client.files.download(first.id)
    File.binwrite("/tmp/output.txt", content.read)
  end
  ```

  ```rust Rust
  // List files produced by this session
  // scope_id filtering requires the managed-agents beta on the files request
  let params = FileListParams::new()
      .scope_id(&session.id)
      .add_beta(AnthropicBeta::ManagedAgents2026_04_01);
  let files = client.beta().files().list(params).await?;
  for file in &files.data {
      println!("{} {}", file.id, file.filename);
  }

  // Download a file
  if let Some(file) = files.data.first() {
      let content = client.files().download(&file.id).await?;
      content.save_to("/tmp/output.txt").await?;
  }
  ```
</CodeGroup>
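
Because files can appear a few seconds late, you might retry the list call until the deliverable shows up. This minimal sketch reuses the Python list and download calls above. The `download_deliverable` helper, its retry defaults, and matching by filename suffix are assumptions.

```python
import time
from pathlib import Path


def download_deliverable(client, session_id, suffix, dest_dir, attempts=10, delay=3.0):
    """Hypothetical helper: wait for a matching file, then download it."""
    for _ in range(attempts):
        files = client.beta.files.list(
            scope_id=session_id, betas=["managed-agents-2026-04-01"]
        )
        for file in files:
            # Assumption: the first file with this suffix is the deliverable.
            if file.filename.endswith(suffix):
                # Keep only the base name so the file lands inside dest_dir.
                dest = Path(dest_dir) / Path(file.filename).name
                client.files.download(file.id).write_to_file(str(dest))
                return dest
        time.sleep(delay)
    raise TimeoutError(f"No {suffix} file was listed for session {session_id}")
```

For the DCF example, `download_deliverable(client, session.id, ".xlsx", "/tmp")` saves the workbook under its original filename, which keeps the `.xlsx` extension.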

## Next steps

<CardGroup cols={3}>
  <Card title="Authenticate with vaults" icon="fingerprint" href="https://platform.claude.com/docs/en/managed-agents/vaults">
    Register per-user credentials when creating sessions.
  </Card>

  <Card title="Session event stream" icon="lightning" href="https://platform.claude.com/docs/en/managed-agents/events-and-streaming">
    Send events, stream responses, and interrupt or redirect your session while it runs.
  </Card>

  <Card title="Adding files" icon="file" href="https://platform.claude.com/docs/en/managed-agents/files">
    Upload files and mount them in your sandbox for reading and processing.
  </Card>
</CardGroup>

## Availability

Outcomes are in beta on every model.

### API support

#### Claude API, [Claude Platform on AWS](https://platform.claude.com/docs/en/build-with-claude/claude-platform-on-aws), [Claude Models on Google Cloud (Anthropic managed)](https://platform.claude.com/docs/en/build-with-claude/claude-models-on-google-cloud/anthropic-managed)

| API | Status | Models |
| ----- | ----- | ----- |
| [Managed Agents](https://platform.claude.com/docs/en/managed-agents/overview) | Beta | [All models](https://platform.claude.com/docs/en/models/overview) |

### Required beta headers

[Beta headers overview](https://platform.claude.com/docs/en/api/beta-headers)

Beta headers allow you to access experimental features and new model capabilities before they become part of the standard API.

* `managed-agents-2026-04-01`

### Data handling

[Data handling overview](https://platform.claude.com/docs/en/manage-claude/api-and-data-retention#feature-eligibility)

| Item | Zero data retention | HIPAA |
| ----- | ----- | ----- |
| Status | Not eligible | Not eligible |
| Details | Not eligible for ZDR, except for self-hosted Managed Agents under Legacy ZDR. Sessions are stateful resources; transcripts persist until you delete them. [Learn more](https://platform.claude.com/docs/en/managed-agents/self-hosted-data-and-access#how-long-data-is-kept) | Not eligible for HIPAA. Applies to all Managed Agents sub-features. |

Applicable endpoints:

* `/v1/agents`
* `/v1/sessions`
* `/v1/environments`