---
title: Inspect sessions and track usage
url: https://platform.claude.com/docs/en/managed-agents/session-observability
description: Inspect a session in the Claude Console, read its token usage and list cost, and debug unexpected agent behavior.
featureMetadata:
  topic:
    title: Managed Agents
    url: https://platform.claude.com/docs/en/managed-agents/overview
  status: beta
  betaHeader: managed-agents-2026-04-01
  zdr:
    eligibility: not-eligible
    note: Not eligible for ZDR, except for self-hosted Managed Agents under Legacy ZDR. Sessions are stateful resources; transcripts persist until you delete them.
  supportedModels:
    - claude-fable-5-2
    - claude-mythos-5-2
    - claude-fable-5-1
    - claude-mythos-5-1
    - claude-fable-5
    - claude-mythos-5
    - claude-mythos-preview
    - claude-opus-5-6
    - claude-opus-5-5
    - claude-opus-5
    - claude-sonnet-5-6
    - claude-sonnet-5-5
    - claude-sonnet-5
    - claude-haiku-5-5
    - claude-haiku-4-5-20251001
    - claude-opus-4-8
    - claude-opus-4-7
    - claude-opus-4-6
    - claude-sonnet-4-6
    - claude-opus-4-5-20251101
  supportedPlatforms:
    Claude API: beta
    Claude Platform on AWS: beta
---

Use the session viewer in the Claude Console to inspect what an agent did in a session, without writing any code. Use the session’s `usage` (csharp, go: `Usage`) totals to see what that work consumed. To see a session’s turns, model requests, and tool uses in your observability platform, set up [OpenTelemetry tracing](https://platform.claude.com/docs/en/manage-claude/opentelemetry).

## Inspect a session in the Console

The session viewer is accessible only to Developers and Admins. To open it, go to the [Sessions](https://platform.claude.com/sessions) page (`platform.claude.com/sessions`) in the Claude Console. The list shows every session in the workspace with its status, agent, token usage, cost, creator, and creation time. Select a session to open it.

The session viewer shows:

* **Timeline minimap:** A zoomable overview of the session’s activity over time, with one lane for each thread in [multiagent](https://platform.claude.com/docs/en/managed-agents/multiagent-orchestration) sessions. Select a lane to view that thread, or select a mark to jump to its event.
* **Transcript:** The conversation grouped by model request, including thinking, tool calls with their inputs and results, and message text as it streams. You can filter the events and copy or download them as JSON.
* **Inspector:** A resizable side panel with details about the session, in five tabs.

| Inspector tab | What it shows |
| ----- | ----- |
| **Session** | The session’s details and metadata, its cumulative cost over time, and spend against the session’s [budget](https://platform.claude.com/docs/en/managed-agents/budgets) when one is set. |
| **Events** | All raw events on the current thread, in the order the server sent them. Select an event to see its JSON. A message that streamed while the page was open also has a **Deltas** view of its [event deltas](https://platform.claude.com/docs/en/managed-agents/event-deltas). |
| **Tools** | The tools the session’s agents are configured with, along with call counts, failures, and median duration. Select a tool to see its calls and jump to one in the transcript. |
| **Resources** | Mounted [files](https://platform.claude.com/docs/en/managed-agents/files), [repositories](https://platform.claude.com/docs/en/managed-agents/github), and [memory stores](https://platform.claude.com/docs/en/managed-agents/memory) at their container paths, including the memories in each store and the changes this session made to them. Also lists files the agent wrote to `/mnt/session/outputs` and the [skills](https://platform.claude.com/docs/en/managed-agents/skills) attached to the session’s agents. |
| **Threads** | Every thread with its status, context size, and cost. Select a thread to view its details, such as the agent, model, context usage, and cost. |

Append `?event={event_id}` to a session URL to open the session at a specific event.
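
If you generate these links from a script, such as an alert or a bug report, the following is a minimal sketch of one way to build them. The `link_to_event` helper, the session URL, and the event ID are hypothetical; copy real values from the Console.

```python
from urllib.parse import parse_qsl, urlencode, urlsplit, urlunsplit


def link_to_event(session_url: str, event_id: str) -> str:
    """Hypothetical helper: return session_url with `event` set to event_id."""
    parts = urlsplit(session_url)
    # Keep other query parameters, but drop any existing `event` value.
    query = [
        (key, value)
        for key, value in parse_qsl(parts.query, keep_blank_values=True)
        if key != "event"
    ]
    query.append(("event", event_id))
    return urlunsplit(parts._replace(query=urlencode(query)))


# Placeholder values, not a real session URL or event ID.
print(link_to_event("https://example.com/session", "event_example"))
# https://example.com/session?event=event_example
```

Parsing the URL instead of concatenating strings keeps the link valid when it already has a query string.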

With `ant beta:sessions connect`, you can open the same viewer from the `ant` CLI or follow the session in your terminal. See [Connect to a Managed Agents session from your terminal](https://platform.claude.com/docs/en/cli-sdks-libraries/cli/sessions-connect).

## Track usage

The session object includes a `usage` field with the session’s cumulative usage: token counts, server tool use, active time, and the tracked list cost. Fetch the session after it goes idle to read the latest totals.

```json
{
  "id": "sesn_01...",
  "status": "idle",
  "usage": {
    "input_tokens": 5000,
    "output_tokens": 3200,
    "cache_read_input_tokens": 20000,
    "cache_creation": {
      "ephemeral_5m_input_tokens": 2000,
      "ephemeral_1h_input_tokens": 0
    },
    "list_cost": {
      "amount": "187",
      "currency": "USD"
    },
    "active_seconds": 342.5,
    "server_tool_use": {
      "web_search_requests": 3,
      "web_fetch_requests": 0
    }
  }
}
```

| Field | Description |
| ----- | ----- |
| `input_tokens` | Uncached input tokens across all model calls in the session. |
| `output_tokens` | Total output tokens across all model calls in the session. |
| `cache_read_input_tokens` | Tokens read from the prompt cache. |
| `cache_creation` | Cache-creation tokens, broken down by cache lifetime (`ephemeral_5m_input_tokens` and `ephemeral_1h_input_tokens`). |
| `list_cost` | The session’s cumulative consumption priced at public list rates. `amount` is a whole number of cents in a string, and `currency` is the currency code. For example, `"187"` in `USD` is $1.87. |
| `active_seconds` | The cumulative time during which the session had at least one thread running. Overlapping activity from concurrent threads is counted once. The session’s runtime cost is priced on this duration. |
| `server_tool_use` | Counts of server-executed tool requests, for pricing. Web search requests are priced into list cost per request. Web fetch requests carry no per-request charge and aren’t metered, so `web_fetch_requests` reads `0`. |
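
Because `list_cost` holds cents in a string, you need to convert it before you display it. The following is a minimal sketch, assuming you have already parsed the `usage` object into a dictionary. The `list_cost_in_dollars` helper is hypothetical and handles only `USD`.

```python
from decimal import Decimal


def list_cost_in_dollars(usage: dict) -> Decimal:
    """Hypothetical helper: convert `list_cost` from cents to dollars."""
    cost = usage["list_cost"]
    # Assumption: only USD is handled here, at 100 cents per dollar.
    if cost["currency"] != "USD":
        raise ValueError(f"unsupported currency: {cost['currency']}")
    # Shift the decimal point two places to the left.
    return Decimal(cost["amount"]).scaleb(-2)


usage = {"list_cost": {"amount": "187", "currency": "USD"}}
print(list_cost_in_dollars(usage))  # 1.87
```

`Decimal` avoids the rounding drift that binary floats can introduce when you add up many sessions.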

Cache entries use a 5-minute time to live (TTL) by default, so back-to-back turns within that window benefit from cache reads, which cost less per token than uncached input.
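
To estimate how much a session benefits from the cache, you can compute the share of input tokens that were cache reads. This is a minimal sketch, assuming uncached, cache-read, and cache-creation tokens are disjoint counts. The `cache_read_share` helper is hypothetical, and the metric isn’t a field the API returns.

```python
def cache_read_share(usage: dict) -> float:
    """Hypothetical helper: fraction of input tokens served from the cache."""
    read = usage["cache_read_input_tokens"]
    # Add the 5-minute and 1-hour cache-creation counts together.
    created = sum(usage["cache_creation"].values())
    # Assumption: the three input categories don't overlap.
    total = usage["input_tokens"] + read + created
    return read / total if total else 0.0


usage = {
    "input_tokens": 5000,
    "cache_read_input_tokens": 20000,
    "cache_creation": {
        "ephemeral_5m_input_tokens": 2000,
        "ephemeral_1h_input_tokens": 0,
    },
}
print(f"{cache_read_share(usage):.1%}")  # 74.1%
```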

The session’s `stats` object has its own `active_seconds`, which sums each thread’s active time instead of counting overlapping activity once. When threads run concurrently, it can therefore exceed the `active_seconds` value in `usage`.
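
The following sketch contrasts the two ways of counting active time. It models thread activity as `(start, end)` intervals in seconds. The intervals and both function names are hypothetical, and the code illustrates the definitions rather than the platform’s implementation.

```python
def summed_seconds(intervals: list[tuple[float, float]]) -> float:
    """Hypothetical: add every interval's length, like the `stats` value."""
    return sum(end - start for start, end in intervals)


def merged_seconds(intervals: list[tuple[float, float]]) -> float:
    """Hypothetical: count overlapping time once, like the `usage` value."""
    total = 0.0
    covered_until = float("-inf")
    for start, end in sorted(intervals):
        # Skip the part of this interval that is already counted.
        start = max(start, covered_until)
        if end > start:
            total += end - start
            covered_until = end
    return total


# Made-up activity: the first two intervals overlap for 30 seconds.
activity = [(0.0, 60.0), (30.0, 90.0), (120.0, 150.0)]
print(summed_seconds(activity))  # 150.0
print(merged_seconds(activity))  # 120.0
```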

### Per-thread usage

The `usage` (csharp, go: `Usage`) object on each [session thread](https://platform.claude.com/docs/en/managed-agents/session-threads) also carries `list_cost` (java, php: `listCost`; csharp, go: `ListCost`) and `active_seconds` (java, php: `activeSeconds`; csharp, go: `ActiveSeconds`). Per-thread costs are rounded independently and exclude the session’s runtime cost, so they don’t sum exactly to the session’s list cost. The session figure is authoritative.
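
The following sketch shows how the two totals can diverge. All amounts are made up, and each figure is rounded to the nearest cent. The `to_whole_cents` helper is hypothetical.

```python
from decimal import Decimal


def to_whole_cents(cents: Decimal) -> int:
    """Hypothetical helper: round to the nearest whole cent."""
    return int(cents.quantize(Decimal("1")))


# Made-up unrounded costs, in cents.
thread_costs = [Decimal("40.4"), Decimal("40.4"), Decimal("40.4")]
runtime_cost = Decimal("5.0")

# Each thread is rounded separately, and runtime cost is excluded.
thread_sum = sum(to_whole_cents(cost) for cost in thread_costs)
# The session total includes runtime cost and is rounded once here.
session_cost = to_whole_cents(sum(thread_costs) + runtime_cost)

print(thread_sum, session_cost)  # 120 126
```

In this example, 5 cents of the gap come from runtime cost and 1 cent comes from rounding each thread separately.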

### Read usage from the stream

You don’t have to poll the session to observe these totals. The `session.usage` event carries the same cumulative snapshot on the session stream and in the event history. The snapshot holds the `usage` (csharp, go: `Usage`) object, plus the session’s `budget` (csharp, go: `Budget`) if the session has one.

The event is emitted on idle transitions rather than on a timer:

* The session emits one immediately before it goes idle, whatever the stop reason.
* The session emits one when a thread pauses at a [session budget](https://platform.claude.com/docs/en/managed-agents/budgets).
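
Each snapshot is cumulative, so keep the most recent one instead of adding them up. The following is a minimal sketch, assuming each event is a dictionary with a `type` field and top-level `usage` and `budget` fields. The `latest_usage` helper and the sample events are hypothetical.

```python
from collections.abc import Iterable
from typing import Optional


def latest_usage(events: Iterable[dict]) -> Optional[dict]:
    """Hypothetical helper: return the last `session.usage` snapshot seen."""
    snapshot = None
    for event in events:
        # Assumption: events carry their kind in a `type` field.
        if event.get("type") == "session.usage":
            # Overwrite the previous snapshot, because totals are cumulative.
            snapshot = {"usage": event["usage"], "budget": event.get("budget")}
    return snapshot


# Made-up events, trimmed to the fields this sketch reads.
events = [
    {"type": "session.usage", "usage": {"output_tokens": 1000}},
    {"type": "session.error"},
    {"type": "session.usage", "usage": {"output_tokens": 3200}},
]
print(latest_usage(events)["usage"]["output_tokens"])  # 3200
```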

### Enforce a spend limit

To enforce a spend limit, set a [session budget](https://platform.claude.com/docs/en/managed-agents/budgets) rather than polling usage and stopping the session yourself. The platform prices the session’s consumption continuously and pauses each thread before its next model request once the list cost reaches the cap. See [When a session reaches its budget](https://platform.claude.com/docs/en/managed-agents/budgets#when-a-session-reaches-its-budget) for the events this produces on the stream.
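
The following simplified model shows where that check falls. It assumes a single thread, ignores runtime cost, and uses made-up request costs. The `run_until_cap` function is hypothetical and isn’t the platform’s implementation.

```python
def run_until_cap(request_costs: list[int], cap: int) -> tuple[int, int]:
    """Hypothetical model: return (requests completed, cents spent)."""
    completed = 0
    spent = 0
    for cost in request_costs:
        # The check happens before the next model request starts.
        if spent >= cap:
            break
        # Assumption: a request that has started runs to completion.
        spent += cost
        completed += 1
    return completed, spent


# Made-up costs: four 40-cent requests against a 100-cent cap.
print(run_until_cap([40, 40, 40, 40], cap=100))  # (3, 120)
```

In this model, the final total can land above the cap, because the third request starts while spend is still below it.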

### Find session usage across your organization

Session usage counts toward your organization’s totals on the [Usage](https://platform.claude.com/spending/api-usage) page (`platform.claude.com/spending/api-usage`) and the [Cost](https://platform.claude.com/spending/cost) page (`platform.claude.com/spending/cost`) in the Claude Console. To see token usage by agent, set **Group by** to **Agent** on the **Usage** page.

To see session usage by agent or by session, use the [Usage and Cost Analytics API](https://platform.claude.com/docs/en/manage-claude/usage-cost-analytics-api) and group by `agent_id` or `session_id`. Session usage also appears in the [usage report](https://platform.claude.com/docs/en/api/beta/organization/usage_report/retrieve_messages) from the legacy [Usage and Cost API](https://platform.claude.com/docs/en/manage-claude/usage-cost-api). To see which account the usage is reported under, group that report by one of these fields:

* **`account_id`:** The ID of the member who started the session. This covers sessions started in the Console or with a [personal key](https://platform.claude.com/docs/en/manage-claude/api-keys#key-types) scoped to a single workspace.
* **`service_account_id`:** The ID of an Anthropic-managed service account (`svac_...`). This covers sessions started with a workspace key or by a [deployment](https://platform.claude.com/docs/en/managed-agents/scheduled-deployments). For this usage, `api_key_id` and `account_id` are `null`.

Anthropic creates one of these service accounts in each workspace where sessions run. It isn’t listed with the service accounts that you create, and the Admin API’s service account endpoints don’t return it. On the **Usage** page, the **Account** filter lists it by its ID. When you set **Group by** to **API key**, its usage is labeled **Managed Agents**.
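
Because this account isn’t listed with your own, one possible way to spot it is to look for service account IDs that appear in the report but not in your list. This is a heuristic sketch, assuming you have flattened a report grouped by `service_account_id` into one dictionary per row. The `unlisted_service_accounts` helper and all IDs are hypothetical.

```python
def unlisted_service_accounts(rows: list[dict], own_ids: set[str]) -> list[str]:
    """Hypothetical helper: IDs in the report that you didn't create."""
    # Assumption: each row exposes `service_account_id` as a flat field.
    seen = {row.get("service_account_id") for row in rows}
    # Drop rows with no service account, then drop your own accounts.
    return sorted(seen - {None} - own_ids)


# Placeholder IDs, not real accounts.
rows = [
    {"service_account_id": "svac_example_own"},
    {"service_account_id": "svac_example_managed"},
    {"service_account_id": None},
]
print(unlisted_service_accounts(rows, {"svac_example_own"}))
# ['svac_example_managed']
```

Treat the result as a list of candidates, because any account missing from `own_ids` also matches.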

To see who started a session, check the **Created by** column on the [Sessions](https://platform.claude.com/sessions) page.

## Debugging tips

* **Check session events:** The session reports errors through [`session.error`](https://platform.claude.com/docs/en/managed-agents/reference#event-types) events.
* **Review tool results:** Tool failures often explain unexpected agent behavior. The Inspector’s **Tools** tab shows each tool’s failures.
* **Use system prompts:** Add logging instructions to the system prompt so the agent summarizes what it did and what it found.
* **Troubleshoot previews:** If a stream that opts in to event deltas doesn’t behave as you expect, see [Troubleshoot previews](https://platform.claude.com/docs/en/managed-agents/event-deltas#troubleshoot-previews).
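
For long sessions, it can help to scan a session’s events for errors. The following is a minimal sketch that takes a list of event objects that each have a `type` field. The `find_errors` helper, the sample data, and the `example.other` type are hypothetical.

```python
def find_errors(events: list[dict]) -> list[tuple[int, dict]]:
    """Hypothetical helper: return (position, event) for each session.error."""
    return [
        (position, event)
        for position, event in enumerate(events)
        if event.get("type") == "session.error"
    ]


# Made-up events; `example.other` stands in for any other event type.
events = [{"type": "example.other"}, {"type": "session.error"}]
print(find_errors(events))  # [(1, {'type': 'session.error'})]
```

Keeping each error’s position makes it easier to inspect the events that came just before it.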

## Next steps

<CardGroup cols={2}>
  <Card title="Session event stream" icon="lightning" href="https://platform.claude.com/docs/en/managed-agents/events-and-streaming">
    Send events, stream responses, and interrupt or redirect your session while it runs.
  </Card>

  <Card title="Session budgets" icon="coins" href="https://platform.claude.com/docs/en/managed-agents/budgets">
    Cap a session’s spend with a hard dollar budget enforced at public list rates.
  </Card>
</CardGroup>

## Availability

The session viewer is in beta on every model.

### API support

* **[Managed Agents](https://platform.claude.com/docs/en/managed-agents/overview)**: Always on.

#### Claude API, [Claude Platform on AWS](https://platform.claude.com/docs/en/build-with-claude/claude-platform-on-aws)

| API | Status | Models |
| ----- | ----- | ----- |
| [Managed Agents](https://platform.claude.com/docs/en/managed-agents/overview) | Beta | [All models](https://platform.claude.com/docs/en/models/overview) |

### Required beta headers

[Beta headers overview](https://platform.claude.com/docs/en/api/beta-headers)

Beta headers allow you to access experimental features and new model capabilities before they become part of the standard API.

* `managed-agents-2026-04-01`
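
The following is a minimal sketch of sending this header on a raw Claude API request that reads a session’s `usage`. A single session is retrieved with `GET /v1/sessions/{session_id}`. The `session_request` and `fetch_usage` helpers are hypothetical.

```python
import json
from urllib.request import Request, urlopen


def session_request(session_id: str, api_key: str) -> Request:
    """Hypothetical helper: build a GET request for one session."""
    # A session is retrieved at /v1/sessions/{session_id}.
    return Request(
        f"https://api.anthropic.com/v1/sessions/{session_id}",
        headers={
            "x-api-key": api_key,
            "anthropic-version": "2026-10-21",
            "anthropic-beta": "managed-agents-2026-04-01",
        },
    )


def fetch_usage(session_id: str, api_key: str) -> dict:
    """Hypothetical helper: send the request and return the `usage` field."""
    with urlopen(session_request(session_id, api_key), timeout=30) as response:
        return json.load(response)["usage"]
```

Call `fetch_usage` with your own session ID and API key after the session goes idle to read the latest totals.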

### Data handling

[Data handling overview](https://platform.claude.com/docs/en/manage-claude/api-and-data-retention#feature-eligibility)

| Item | Zero data retention | HIPAA |
| ----- | ----- | ----- |
| Status | Not eligible | Not eligible |
| Details | Not eligible for ZDR, except for self-hosted Managed Agents under Legacy ZDR. Sessions are stateful resources; transcripts persist until you delete them. [Learn more](https://platform.claude.com/docs/en/managed-agents/self-hosted-data-and-access#how-long-data-is-kept) | Not eligible for HIPAA. Applies to all Managed Agents sub-features. |

Applicable endpoints:

* `/v1/agents`
* `/v1/sessions`
* `/v1/environments`