---
title: Preview responses with event deltas
url: https://platform.claude.com/docs/en/managed-agents/event-deltas
description: Render the agent's response text as a live preview while the model is still generating it.
featureMetadata:
  topic:
    title: Managed Agents
    url: https://platform.claude.com/docs/en/managed-agents/overview
  status: beta
  betaHeader: managed-agents-2026-04-01
  zdr:
    eligibility: not-eligible
    note: Not eligible for ZDR, except for self-hosted Managed Agents under Legacy ZDR. Sessions are stateful resources; transcripts persist until you delete them.
  supportedModels:
    - claude-fable-5-2
    - claude-mythos-5-2
    - claude-fable-5-1
    - claude-mythos-5-1
    - claude-fable-5
    - claude-mythos-5
    - claude-mythos-preview
    - claude-opus-5-6
    - claude-opus-5-5
    - claude-opus-5
    - claude-sonnet-5-6
    - claude-sonnet-5-5
    - claude-sonnet-5
    - claude-haiku-5-5
    - claude-haiku-4-5-20251001
    - claude-opus-4-8
    - claude-opus-4-7
    - claude-opus-4-6
    - claude-sonnet-4-6
    - claude-opus-4-5-20251101
  supportedPlatforms:
    Claude API: beta
    Amazon Bedrock: beta
    Claude Platform on AWS: beta
    Claude Models on Google Cloud (Anthropic managed): beta
---

By default, the agent’s response text reaches the [session event stream](https://platform.claude.com/docs/en/managed-agents/events-and-streaming) as buffered `agent.message` events. Each one is emitted only after the model request that produced it completes. Event deltas let you render that text incrementally, as a live preview, while the model is still generating it.

Previews are a best-effort display aid, and the buffered `agent.message` is always the authoritative record. A client that ignores previews still receives a complete, correct stream.

## Opt in to previews

Previews are opt-in for each stream connection. Add the `event_deltas[]` query parameter to the stream you’re reading, and repeat it once for each event type you want previewed. The accepted values are `agent.message` and `agent.thinking`. Any other value returns a 400 error, as does a request with more than 100 values.

Both stream endpoints accept the parameter:

* **Session-level stream:** `GET /v1/sessions/{session_id}/events/stream`
* **Session thread stream:** `GET /v1/sessions/{session_id}/threads/{thread_id}/stream`

A subagent’s previews appear on [that subagent’s own thread stream](https://platform.claude.com/docs/en/managed-agents/event-deltas#preview-session-thread-events).

`[]` is a shell glob pattern, so quote the URL whenever you build the request in a shell. You can also percent-encode the brackets as `%5B%5D`, as the cURL example on this page does.
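
If you build the request without an SDK, the opt-in rules can be applied before the request is sent. This minimal sketch repeats `event_deltas[]` once for each value and rejects input that would return a 400 error. The `session_stream_url` helper and the session ID `sesn_example` are hypothetical. The host and the `beta=true` parameter follow the cURL example on this page.

```python
from urllib.parse import quote, urlencode

# Accepted values and limit as stated on this page
ACCEPTED_DELTA_TYPES = {"agent.message", "agent.thinking"}
MAX_DELTA_VALUES = 100


def session_stream_url(session_id: str, event_deltas: list[str]) -> str:
    """Hypothetical helper: build a session-level stream URL that opts in to previews."""
    if len(event_deltas) > MAX_DELTA_VALUES:
        raise ValueError(f"at most {MAX_DELTA_VALUES} event_deltas[] values are allowed")
    unknown = set(event_deltas) - ACCEPTED_DELTA_TYPES
    if unknown:
        raise ValueError(f"unsupported event_deltas[] values: {sorted(unknown)}")

    # A list of pairs repeats the key; urlencode encodes [] as %5B%5D
    params = [("beta", "true")] + [("event_deltas[]", value) for value in event_deltas]
    path = f"/v1/sessions/{quote(session_id, safe='')}/events/stream"
    return f"https://api.anthropic.com{path}?{urlencode(params)}"


# "sesn_example" is a placeholder session ID
print(session_stream_url("sesn_example", ["agent.message", "agent.thinking"]))
```

The client-side check is optional because the API enforces the same rules, but it surfaces a typo before a connection is opened.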

### Preview events

When a previewed event starts, the stream emits an `event_start` carrying the upcoming event’s type and `id`:

```json
{
  "type": "event_start",
  "event": {
    "type": "agent.message",
    "id": "sevt_01abc..."
  }
}
```

For `agent.message`, the start is followed by `event_delta` events carrying incremental text. Each delta names the event it extends in `event_id` and the content block it extends in `delta.index`:

```json
{
  "type": "event_delta",
  "event_id": "sevt_01abc...",
  "delta": {
    "type": "content_delta",
    "index": 0,
    "content": {
      "type": "text",
      "text": "Here is the summary"
    }
  }
}
```

For `agent.thinking`, only the `event_start` is emitted, as a signal that a thinking block has started. No `event_delta` events follow. The buffered `agent.thinking` event that concludes the preview is a progress signal and carries no thinking content.
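
Because a thinking preview has no text to render, one plausible use is a "thinking" indicator. This sketch assumes events are already parsed into dictionaries. The `ThinkingIndicator` class and the ID `sevt_think` are hypothetical.

```python
class ThinkingIndicator:
    """Hypothetical helper: tracks whether a previewed thinking block is open."""

    def __init__(self) -> None:
        self.open_ids: set[str] = set()

    @property
    def active(self) -> bool:
        return bool(self.open_ids)

    def handle(self, event: dict) -> None:
        kind = event["type"]
        if kind == "event_start" and event["event"]["type"] == "agent.thinking":
            # The start is the only preview event; no deltas follow
            self.open_ids.add(event["event"]["id"])
        elif kind == "agent.thinking":
            # The buffered event concludes the preview
            self.open_ids.discard(event["id"])
        elif kind == "span.model_request_end":
            # Clear anything left open by an error or interruption
            self.open_ids.clear()


indicator = ThinkingIndicator()
# "sevt_think" is a placeholder event ID
indicator.handle({"type": "event_start", "event": {"type": "agent.thinking", "id": "sevt_think"}})
print(indicator.active)  # True
indicator.handle({"type": "agent.thinking", "id": "sevt_think"})
print(indicator.active)  # False
```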

Unlike persisted events, `event_start` and `event_delta` have no `id` or `processed_at` of their own. The only identifier they carry is the `id` of the event they preview. Their type strings are also the exception to the `{domain}.{action}` naming convention of persisted events.
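
Code that reads `event["id"]` on every event therefore fails on previews. A minimal sketch of handling the three shapes, assuming events parsed into dictionaries, follows. The helpers `is_preview` and `related_event_id` and the ID `sevt_a` are hypothetical.

```python
PREVIEW_TYPES = {"event_start", "event_delta"}


def is_preview(event: dict) -> bool:
    """Hypothetical helper: true for events that have no id of their own."""
    return event["type"] in PREVIEW_TYPES


def related_event_id(event: dict) -> str:
    """Hypothetical helper: the ID of the persisted event this event is or previews."""
    if event["type"] == "event_start":
        return event["event"]["id"]
    if event["type"] == "event_delta":
        return event["event_id"]
    return event["id"]


# "sevt_a" is a placeholder event ID; payloads are trimmed to the fields used here
events = [
    {"type": "event_start", "event": {"type": "agent.message", "id": "sevt_a"}},
    {"type": "event_delta", "event_id": "sevt_a"},
    {"type": "agent.message", "id": "sevt_a"},
]

# Keep only persisted events, for example when writing a local transcript
persisted = [event for event in events if not is_preview(event)]
print([related_event_id(event) for event in events])  # ['sevt_a', 'sevt_a', 'sevt_a']
print(len(persisted))  # 1
```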

<Note>
  Event deltas use a different wire format from [Streaming messages](https://platform.claude.com/docs/en/build-with-claude/streaming), and the difference is intentional. A previewed `agent.message` gets a single `event_start` followed only by `event_delta` events. There are no per-content-block start or stop events and no stop event for the previewed event itself. The delta type is `content_delta`, not `content_block_delta`. Accumulator code written for the Messages API does not carry over unchanged.
</Note>

## Accumulate and reconcile

Every SDK that supports event deltas includes an [accumulator helper](https://platform.claude.com/docs/en/managed-agents/event-deltas#sdk-accumulator-helpers) that handles the `index` (csharp, go: `Index`) bookkeeping for you. The manual pattern in this section works in every language when you need custom bookkeeping. Apply it to the generated event types.

In the manual pattern, hold preview text in a temporary map keyed by `(event_id, index)`, and treat the buffered event as the record. Reconcile the two for each model request.

A turn opens with a single `session.status_running` event. On a turn that completes normally, each model request then produces these events, in order:

1. `span.model_request_start`
2. `event_start`
3. The `event_delta` events
4. The buffered `agent.message`
5. [`span.model_request_end`](https://platform.claude.com/docs/en/managed-agents/reference#event-types) (in the **Span events** tab)

On the wire, this is the previewed portion of that sequence, interleaved with the connection’s other buffered events:

```text wrap
event_start     {"event": {"type": "agent.message", "id": "sevt_01abc..."}}
event_delta     {"event_id": "sevt_01abc...", "delta": {"type": "content_delta", "index": 0, "content": {"type": "text", "text": "..."}}}
...
agent.message   {"id": "sevt_01abc...", "content": [...]}
```

The `event_delta` line repeats once for each text fragment. Process each event as it arrives:

1. On `event_start`, note the announced `id`. The identifiers always line up: `event_start.event.id`, every `event_delta.event_id`, and the buffered `agent.message`’s `id` are the same value.
2. On each `event_delta`, append `delta.content.text` to the entry at `(event_id, delta.index)` and render the running text. The first delta for an `index` creates that entry.
3. When the buffered `agent.message` arrives, match it by `id`, discard the accumulated preview, and render the message’s content instead.
4. On `span.model_request_end`, close any preview that has not been reconciled by its buffered event. No more deltas are coming for it. If the turn errors or is interrupted, the buffered event might never arrive, but `span.model_request_end` still does.
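
These four steps can be sketched without an SDK as follows, assuming events are already parsed into dictionaries. The `PreviewAccumulator` class, its `(action, event_id, text)` return format, and the ID `sevt_a` are hypothetical. A missing `index` is treated as 0, as in the SDK examples on this page.

```python
class PreviewAccumulator:
    """Hypothetical manual accumulator for agent.message previews."""

    def __init__(self) -> None:
        self.open_ids: set[str] = set()
        self.fragments: dict[tuple[str, int], str] = {}

    def text(self, event_id: str) -> str:
        # Join this event's blocks in index order
        keys = sorted(key for key in self.fragments if key[0] == event_id)
        return "".join(self.fragments[key] for key in keys)

    def discard(self, event_id: str) -> None:
        self.open_ids.discard(event_id)
        self.fragments = {k: v for k, v in self.fragments.items() if k[0] != event_id}

    def handle(self, event: dict) -> list[tuple[str, str, str]]:
        """Return (action, event_id, text) tuples for the display layer."""
        kind = event["type"]
        if kind == "event_start" and event["event"]["type"] == "agent.message":
            # 1. Note the announced ID
            self.open_ids.add(event["event"]["id"])
        elif kind == "event_delta":
            # 2. Append to (event_id, index); the first delta creates the entry
            event_id, delta = event["event_id"], event["delta"]
            key = (event_id, delta.get("index") or 0)
            self.fragments[key] = self.fragments.get(key, "") + delta["content"]["text"]
            return [("preview", event_id, self.text(event_id))]
        elif kind == "agent.message":
            # 3. Drop the preview and render the buffered content
            self.discard(event["id"])
            final = "".join(b["text"] for b in event["content"] if b["type"] == "text")
            return [("final", event["id"], final)]
        elif kind == "span.model_request_end":
            # 4. Close every preview whose buffered event never arrived
            closed = [("closed", i, self.text(i)) for i in sorted(self.open_ids)]
            self.open_ids.clear()
            self.fragments.clear()
            return closed
        return []


def delta(event_id: str, text: str) -> dict:
    """Build a sample event_delta for block 0."""
    content = {"type": "text", "text": text}
    return {
        "type": "event_delta",
        "event_id": event_id,
        "delta": {"type": "content_delta", "index": 0, "content": content},
    }


accumulator = PreviewAccumulator()
actions = []
for event in [
    {"type": "event_start", "event": {"type": "agent.message", "id": "sevt_a"}},
    delta("sevt_a", "Here is"),
    delta("sevt_a", " the summary"),
    {"type": "agent.message", "id": "sevt_a", "content": [{"type": "text", "text": "Here is the summary."}]},
    {"type": "span.model_request_end"},
]:
    actions.extend(accumulator.handle(event))

for action in actions:
    print(action)
# ('preview', 'sevt_a', 'Here is')
# ('preview', 'sevt_a', 'Here is the summary')
# ('final', 'sevt_a', 'Here is the summary.')
```

The `span.model_request_end` event produces no action here because the buffered event already reconciled the preview. On an interrupted turn it would return a `closed` action with the partial text.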

The pattern relies on two guarantees:

* Concatenating a preview’s deltas in arrival order, keyed by `(event_id, index)`, gives a prefix of `content[index].text` in the buffered event. It is not necessarily the whole text, because deltas might be [shed under load](https://platform.claude.com/docs/en/managed-agents/event-deltas#limitations).
* A connection emits at most one `event_start` for each `event_id`, and the buffered event is the last thing that connection delivers for that `id`.
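
The prefix guarantee is useful for append-only output such as a terminal, where printed text cannot be replaced. This sketch computes the part of each text block that the preview did not cover, so only that remainder needs printing. The `remaining_text` helper and its input format (preview text keyed by block index) are hypothetical.

```python
def remaining_text(preview: dict[int, str], message: dict) -> dict[int, str]:
    """Hypothetical helper: the unpreviewed suffix of each text block, by index."""
    remainder = {}
    for index, block in enumerate(message["content"]):
        if block["type"] != "text":
            continue
        shown = preview.get(index, "")
        if not block["text"].startswith(shown):
            # The preview should be a prefix, so a mismatch suggests a client-side bug
            raise ValueError(f"preview for block {index} is not a prefix")
        remainder[index] = block["text"][len(shown):]
    return remainder


# The preview stopped early, as it might when deltas are shed
message = {"content": [{"type": "text", "text": "Here is the summary."}]}
print(remaining_text({0: "Here is"}, message))  # {0: ' the summary.'}
```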

### SDK accumulator helpers

Each helper handles the `index` (`Index` in C# and Go) bookkeeping. The Go, Java, Ruby, and C# helpers also key the accumulating preview by the event’s `id` (`ID` in C# and Go). With the Python, TypeScript, and PHP helpers, keep that map yourself and fold each delta into the entry for its event’s `id`. The Rust SDK has no helper for these events, so use the manual pattern there.

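The following examples opt in to `agent.message` previews and reconcile them with the buffered event. The Python, TypeScript, Go, and PHP examples use the helper, and the C#, Java, Ruby, and Rust examples use the manual pattern: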

<CodeGroup exclude="shell:cURL, shell:CLI">
  <CodeGroupItem language="cURL">
    This workflow needs more logic than a single shell command. Use the [Anthropic SDK](https://platform.claude.com/docs/en/cli-sdks-libraries/overview) to run it.
  </CodeGroupItem>

  <CodeGroupItem language="CLI">
    This workflow needs more logic than a single shell command. Use the [Anthropic SDK](https://platform.claude.com/docs/en/cli-sdks-libraries/overview) to run it.
  </CodeGroupItem>

  ```python Python
  # Preview snapshots, keyed by event ID. accumulate_managed_agents_event folds each
  # event_start / event_delta into an agent.message snapshot; the buffered
  # agent.message replaces it.
  previews: dict[str, BetaManagedAgentsAgentMessageEvent] = {}

  # Opt in to agent.message previews on this connection
  with client.beta.sessions.events.stream(
      session.id, event_deltas=["agent.message"]
  ) as stream:
      client.beta.sessions.events.send(
          session.id,
          events=[
              {
                  "type": "user.message",
                  "content": [
                      {"type": "text", "text": "Describe the repo in one sentence."}
                  ],
              },
          ],
      )

      for event in stream:
          match event.type:
              case "event_start":
                  snapshot = accumulate_managed_agents_event(None, event)
                  if snapshot is not None:
                      previews[event.event.id] = snapshot
                  print(f"event_start             {event.event.type} {event.event.id}")
              case "event_delta":
                  preview = accumulate_managed_agents_event(
                      previews.get(event.event_id), event
                  )
                  if preview is not None:
                      previews[event.event_id] = preview
                      text = "".join(block.text for block in preview.content)
                      print(f"event_delta             preview: {text!r}")
              case "agent.message":
                  # The buffered event is the record: it replaces and closes the preview
                  preview = accumulate_managed_agents_event(
                      previews.pop(event.id, None), event
                  )
                  text = "".join(block.text for block in preview.content)
                  print(f"agent.message           {event.id} {text!r}")
              case "span.model_request_end":
                  # No more deltas are coming. Close any preview whose
                  # buffered event never arrived.
                  for event_id in previews:
                      print(f"span.model_request_end  closing preview for {event_id}")
                  previews.clear()
              case "session.status_idle":
                  break
  ```

  ```typescript TypeScript
  // Preview snapshots, keyed by event ID. `accumulateManagedAgentsEvent`
  // folds event_start / event_delta previews into an agent.message snapshot.
  const previews = new Map<string, BetaManagedAgentsAgentMessageEvent>();

  // Opt in to agent.message previews for this connection only
  const stream = await client.beta.sessions.events.stream(session.id, {
    event_deltas: ["agent.message"]
  });
  await client.beta.sessions.events.send(session.id, {
    events: [
      {
        type: "user.message",
        content: [{ type: "text", text: "Summarize the repo README" }]
      }
    ]
  });

  deltas: for await (const event of stream) {
    switch (event.type) {
      case "event_start": {
        // 1. Note the announced ID and open the snapshot. Deltas and the
        //    buffered event carry the same ID.
        const preview = accumulateManagedAgentsEvent(undefined, event);
        if (preview) {
          previews.set(event.event.id, preview);
        }
        console.log(`event_start             ${event.event.type} ${event.event.id}`);
        break;
      }
      case "event_delta": {
        // 2. Fold the fragment into the snapshot and render it
        const preview = accumulateManagedAgentsEvent(previews.get(event.event_id), event);
        if (preview) {
          previews.set(event.event_id, preview);
          const text = preview.content
            .map((block) => (block.type === "text" ? block.text : ""))
            .join("");
          console.log(`event_delta             preview: ${JSON.stringify(text)}`);
        }
        break;
      }
      case "agent.message": {
        // 3. The buffered event is the record: it replaces and closes the preview
        const message = accumulateManagedAgentsEvent(previews.get(event.id), event);
        previews.delete(event.id);
        const text = message.content
          .map((block) => (block.type === "text" ? block.text : ""))
          .join("");
        console.log(`agent.message           ${event.id} ${JSON.stringify(text)}`);
        break;
      }
      case "span.model_request_end":
        // 4. No more deltas are coming. Close any preview that was never reconciled.
        for (const eventId of previews.keys()) {
          console.log(`span.model_request_end  closing preview for ${eventId}`);
        }
        previews.clear();
        break;
      case "session.status_idle":
        break deltas;
    }
  }
  stream.controller.abort();
  ```

  ```csharp C#
  // Opt in to event deltas: agent.message events are previewed as they are produced.
  using var stream = await client.Beta.Sessions.Events.WithRawResponse.StreamStreaming(
      session.ID,
      new() { EventDeltas = [BetaManagedAgentsDeltaType.AgentMessage] }
  );
  await client.Beta.Sessions.Events.Send(session.ID, new()
  {
      Events =
      [
          new BetaManagedAgentsUserMessageEventParams
          {
              Content =
              [
                  new BetaManagedAgentsTextBlock { Text = "Write a haiku about event streams." },
              ],
          },
      ],
  });

  // Accumulate preview fragments for each (event ID, content index). The buffered
  // agent.message that follows carries the complete content, so it replaces the
  // accumulated preview rather than appending to it.
  Dictionary<string, SortedDictionary<long, string>> previews = [];

  await foreach (var streamEvent in stream.Enumerate())
  {
      if (streamEvent.TryPickStartEvent(out var start))
      {
          // A preview opened for the event with this ID. This stream only opts in
          // to agent.message deltas; TryPick* returns false instead of throwing,
          // so other preview types (including ones added later) are skipped.
          if (start.Event.TryPickAgentMessage(out var preview))
          {
              Console.WriteLine($"event_start             {preview.Type.GetString()} {preview.ID}");
          }
      }
      else if (streamEvent.TryPickDeltaEvent(out var delta))
      {
          // Insert at a new index, append at an existing one
          if (!previews.TryGetValue(delta.EventID, out var fragments))
          {
              previews[delta.EventID] = fragments = [];
          }
          var index = delta.Delta.Index ?? 0;
          fragments[index] = fragments.GetValueOrDefault(index, "") + delta.Delta.Content.Text;
          Console.WriteLine($"event_delta             preview: {fragments[index]}");
      }
      else if (streamEvent.TryPickAgentMessageEvent(out var message))
      {
          // Deltas are best-effort: discard the preview and use the buffered event
          previews.Remove(message.ID);
          var text = string.Concat(message.Content.Select(block =>
              block.TryPickBetaManagedAgentsTextBlock(out var textBlock) ? textBlock.Text : ""));
          Console.WriteLine($"agent.message           {message.ID} {text}");
      }
      else if (streamEvent.TryPickSpanModelRequestEndEvent(out _))
      {
          // No more deltas are coming; close any preview that was never reconciled.
          foreach (var eventId in previews.Keys)
          {
              Console.WriteLine($"span.model_request_end  closing preview for {eventId}");
          }
          previews.Clear();
      }
      else if (streamEvent.TryPickSessionStatusIdleEvent(out _))
      {
          break;
      }
  }
  ```

  ```go Go
  	// Opt in to incremental previews of agent.message events
  	stream := client.Beta.Sessions.Events.StreamEvents(ctx, session.ID, anthropic.BetaSessionEventStreamParams{
  		EventDeltas: []anthropic.BetaManagedAgentsDeltaType{
  			anthropic.BetaManagedAgentsDeltaTypeAgentMessage,
  		},
  	})

  	if _, err := client.Beta.Sessions.Events.Send(ctx, session.ID, anthropic.BetaSessionEventSendParams{
  		Events: []anthropic.BetaManagedAgentsEventParamsUnion{{
  			OfUserMessage: &anthropic.BetaManagedAgentsUserMessageEventParams{
  				Content: []anthropic.BetaManagedAgentsUserMessageEventParamsContentUnion{{
  					OfText: &anthropic.BetaManagedAgentsTextBlockParam{
  						Text: "Write a haiku about the ocean.",
  					},
  				}},
  			},
  		}},
  	}); err != nil {
  		panic(err)
  	}

  	// The accumulator folds event_start / event_delta fragments into
  	// agent.message snapshots, one for each event ID. The zero value is ready to use.
  	var previews anthropic.BetaManagedAgentsEventAccumulator

  deltas:
  	for stream.Next() {
  		event := stream.Current()
  		previews.Accumulate(event)

  		switch event := event.AsAny().(type) {
  		case anthropic.BetaManagedAgentsStartEvent:
  			fmt.Printf("event_start             %s %s\n", event.Event.Type, event.Event.ID)
  		case anthropic.BetaManagedAgentsDeltaEvent:
  			fmt.Printf("event_delta             preview: %q\n", previews.AgentMessageText(event.EventID))
  		case anthropic.BetaManagedAgentsAgentMessageEvent:
  			// The buffered event carries the complete content: the accumulator
  			// replaces the preview with it
  			fmt.Printf("agent.message           %s %q\n", event.ID, previews.AgentMessageText(event.ID))
  		case anthropic.BetaManagedAgentsSpanModelRequestEndEvent:
  			// No more deltas are coming for this request. The accumulator
  			// drops its snapshots here, closing any preview that was never
  			// reconciled by a buffered agent.message.
  			fmt.Println("span.model_request_end  no more deltas for this request")
  		case anthropic.BetaManagedAgentsSessionStatusIdleEvent:
  			break deltas
  		}
  	}
  	if err := stream.Err(); err != nil {
  		panic(err)
  	}
  	stream.Close()
  ```

  ```java Java
  // Preview text, keyed by event ID then content index. The buffered agent.message replaces it.
  Map<String, Map<Long, StringBuilder>> previews = new HashMap<>();

  // Opt in to agent.message previews on this connection
  try (var stream = client.beta().sessions().events().streamStreaming(
          session.id(),
          EventStreamParams.builder()
              .addEventDelta(BetaManagedAgentsDeltaType.AGENT_MESSAGE)
              .build()
  )) {
      client.beta().sessions().events().send(
          session.id(),
          EventSendParams.builder()
              .addEvent(BetaManagedAgentsUserMessageEventParams.builder()
                  .addTextContent("Describe the repo in one sentence.")
                  .build())
              .build()
      );

      deltas:
      for (var event : stream) {
          switch (event.type().value()) {
              case EVENT_START -> {
                  if (event.asEventStart().event().isAgentMessage()) {
                      var preview = event.asEventStart().event().asAgentMessage();
                      IO.println("event_start             " + preview._type() + " " + preview.id());
                  }
              }
              case EVENT_DELTA -> {
                  var eventDelta = event.asEventDelta();
                  var fragment = eventDelta.delta();
                  var buffer = previews
                      .computeIfAbsent(eventDelta.eventId(), _ -> new HashMap<>())
                      .computeIfAbsent(fragment.index().orElse(0L), _ -> new StringBuilder());
                  buffer.append(fragment.content().text());
                  IO.println("event_delta             preview: " + buffer);
              }
              case AGENT_MESSAGE -> {
                  // The buffered event is the record: drop its preview, render its content
                  var message = event.asAgentMessage();
                  previews.remove(message.id());
                  var text = message.content().stream()
                      .flatMap(block -> block.text().stream())
                      .map(textBlock -> textBlock.text())
                      .collect(Collectors.joining());
                  IO.println("agent.message           " + message.id() + " " + text);
              }
              case SPAN_MODEL_REQUEST_END -> {
                  // No more deltas are coming. Close any preview whose buffered event never arrived.
                  previews.keySet().forEach(eventId ->
                      IO.println("span.model_request_end  closing preview for " + eventId));
                  previews.clear();
              }
              case SESSION_STATUS_IDLE -> {
                  break deltas;
              }
          }
      }
  }
  ```

  ```php PHP
  use Anthropic\Beta\Sessions\BetaManagedAgentsDeltaEvent;
  use Anthropic\Beta\Sessions\BetaManagedAgentsDeltaType;
  use Anthropic\Beta\Sessions\BetaManagedAgentsStartEvent;
  use Anthropic\Beta\Sessions\Events\ManagedAgentsAgentMessageEvent;
  use Anthropic\Beta\Sessions\Events\ManagedAgentsSessionStatusIdleEvent;
  use Anthropic\Beta\Sessions\Events\ManagedAgentsSpanModelRequestEndEvent;
  use Anthropic\Beta\Sessions\Events\ManagedAgentsTextBlock;
  use Anthropic\Lib\Sessions\EventAccumulator;

  // Preview snapshots, keyed by event ID. EventAccumulator::accumulate() adds each
  // event_start / event_delta to an agent.message snapshot; the buffered
  // agent.message replaces it.
  $previews = [];

  // The text of an agent.message snapshot or event
  $textOf = fn (ManagedAgentsAgentMessageEvent $message): string => implode(
      '',
      array_map(
          fn ($block) => $block->text,
          array_filter(
              $message->content,
              fn ($block) => $block instanceof ManagedAgentsTextBlock,
          ),
      ),
  );

  // Opt in to agent.message previews on this connection
  $stream = $client->beta->sessions->events->streamStream(
      $session->id,
      eventDeltas: [BetaManagedAgentsDeltaType::AGENT_MESSAGE],
  );

  $client->beta->sessions->events->send(
      $session->id,
      events: [
          [
              'type' => 'user.message',
              'content' => [['type' => 'text', 'text' => 'Describe the repo in one sentence.']],
          ],
      ],
  );

  foreach ($stream as $event) {
      switch (true) {
          case $event instanceof BetaManagedAgentsStartEvent:
              $snapshot = EventAccumulator::accumulate(null, $event);
              if ($snapshot !== null) {
                  $previews[$event->event->id] = $snapshot;
              }
              printf("event_start             %s %s\n", $event->event->type, $event->event->id);
              break;
          case $event instanceof BetaManagedAgentsDeltaEvent:
              // Skip a late delta for a preview that was already replaced or closed
              if (!isset($previews[$event->eventID])) {
                  break; // Break switch statement
              }
              $previews[$event->eventID] = EventAccumulator::accumulate($previews[$event->eventID], $event);
              printf("event_delta             preview: %s\n", json_encode($textOf($previews[$event->eventID])));
              break;
          case $event instanceof ManagedAgentsAgentMessageEvent:
              // The buffered event is the record: it replaces and closes the preview
              unset($previews[$event->id]);
              printf("agent.message           %s %s\n", $event->id, json_encode($textOf($event)));
              break;
          case $event instanceof ManagedAgentsSpanModelRequestEndEvent:
              // No more deltas are coming. Close any preview whose
              // buffered event never arrived.
              foreach (array_keys($previews) as $eventID) {
                  printf("span.model_request_end  closing preview for %s\n", $eventID);
              }
              $previews = [];
              break;
          case $event instanceof ManagedAgentsSessionStatusIdleEvent:
              break 2; // Break foreach loop
      }
  }
  $stream->close();
  ```

  ```ruby Ruby
  # Opt in to event deltas: agent.message previews stream as incremental fragments.
  stream = client.beta.sessions.events.stream_events(
    session.id,
    event_deltas: [Anthropic::Beta::BetaManagedAgentsDeltaType::AGENT_MESSAGE]
  )

  client.beta.sessions.events.send_(
    session.id,
    events: [{
      type: "user.message",
      content: [{type: "text", text: "Give a one-sentence project tagline."}]
    }]
  )

  # Accumulate preview fragments by (event_id, index) into explicitly mutable
  # (`+""`) buffers so `<<` can append in place. The buffered agent.message with
  # the same ID is authoritative and replaces whatever the deltas built up.
  buffers = Hash.new do |by_event, event_id|
    by_event[event_id] = Hash.new { |fragments, index| fragments[index] = +"" }
  end

  stream.each do |event|
    case event
    when Anthropic::Beta::BetaManagedAgentsStartEvent
      puts "event_start             #{event.event.type} #{event.event.id}"
    when Anthropic::Beta::BetaManagedAgentsDeltaEvent
      delta = event.delta
      fragment = delta.content.text
      buffers[event.event_id][delta.index || 0] << fragment
      puts "event_delta             preview: #{buffers[event.event_id][delta.index || 0].inspect}"
    when Anthropic::Beta::Sessions::BetaManagedAgentsAgentMessageEvent
      # Replace: drop the accumulated preview and render the complete event.
      buffers.delete(event.id)
      puts "agent.message           #{event.id} #{event.content.map(&:text).join.inspect}"
    when Anthropic::Beta::Sessions::BetaManagedAgentsSpanModelRequestEndEvent
      # No more deltas are coming. Close any preview that was never reconciled.
      buffers.each_key { |event_id| puts "span.model_request_end  closing preview for #{event_id}" }
      buffers.clear
    when Anthropic::Beta::Sessions::BetaManagedAgentsSessionStatusIdleEvent
      break
    else
      # ignore other event types
    end
  end
  ```

  ```rust Rust
  use std::collections::{BTreeMap, HashMap};

  use anthropic::types::beta::sessions::{
      BetaManagedAgentsEventDelta as Delta,
      events::{
          BetaManagedAgentsAgentMessageContentBlock as Block,
          BetaManagedAgentsStreamSessionEvents as Event,
      },
  };

  // Opt in to agent.message previews on this connection
  let events = client.beta().sessions().events();
  let params = EventStreamParams::new(&session.id)
      .add_event_delta(BetaManagedAgentsDeltaType::AgentMessage);
  let mut stream = events.stream(params).await?;

  let message =
      BetaManagedAgentsEventParams::user_message("Describe the repo in one sentence.");
  let params = EventSendParams::builder()
      .session_id(&session.id)
      .events([message])
      .build();
  events.send(params).await?;

  // The Rust SDK has no accumulator helper for these events, so keep the
  // preview text by event ID, then by content index.
  let mut previews: HashMap<String, BTreeMap<i64, String>> = HashMap::new();

  while let Some(event) = stream.try_next().await? {
      match event {
          Event::EventStart(start) => {
              let id = start.event.id().unwrap_or_default();
              println!("event_start             {} {id}", start.event.kind());
          }
          Event::EventDelta(event) => {
              if let Delta::Content(delta) = event.delta {
                  let preview = previews.entry(event.event_id).or_default();
                  let block = preview.entry(delta.index.unwrap_or(0)).or_default();
                  block.push_str(&delta.content.text);
                  let text: String = preview.values().map(String::as_str).collect();
                  println!("event_delta             preview: {text:?}");
              }
          }
          Event::AgentMessage(event) => {
              // The buffered event is the record: it replaces and closes the preview
              previews.remove(&event.id);
              let mut text = String::new();
              for block in event.content {
                  if let Block::Text(block) = block {
                      text.push_str(&block.text);
                  }
              }
              println!("agent.message           {} {text:?}", event.id);
          }
          Event::SpanModelRequestEnd(_) => {
              // No more deltas are coming. Close any preview whose
              // buffered event never arrived.
              for (event_id, _) in previews.drain() {
                  println!("span.model_request_end  closing preview for {event_id}");
              }
          }
          Event::SessionStatusIdle(_) => break,
          _ => {}
      }
  }
  ```
</CodeGroup>

## Preview session thread events

In a [multiagent](https://platform.claude.com/docs/en/managed-agents/multiagent-orchestration) session, every session thread has its own event stream. Each thread stream takes the same `event_deltas[]` parameter, with the same accepted values, as the session-level stream.

A connection previews only the thread it’s reading. The session-level stream previews the primary thread, and a child thread’s previews are never cross-posted to it. To watch a subagent’s text as the model generates it, open that subagent’s thread stream.

A thread stream’s path ends in `/threads/{thread_id}/stream`. `/events/stream` exists only at the session level, so there is no `/threads/{thread_id}/events/stream` endpoint.

`event_start` and `event_delta` have the same shape on a thread stream as on the session-level stream, and the [accumulate and reconcile](https://platform.claude.com/docs/en/managed-agents/event-deltas#accumulate-and-reconcile) pattern applies as written. Run one accumulator instance for each stream connection.
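
One reason to separate the state: with a shared accumulator, a `span.model_request_end` on one connection would close previews that another connection is still receiving. This sketch keeps one preview map for each connection, assuming events parsed into dictionaries. The `handle` function, the connection names, and the event IDs are hypothetical.

```python
from collections import defaultdict

# One preview map for each connection: {connection: {(event_id, index): text}}
previews: defaultdict[str, dict[tuple[str, int], str]] = defaultdict(dict)


def handle(connection: str, event: dict) -> None:
    """Hypothetical dispatcher: an event only touches its own connection's state."""
    state = previews[connection]
    if event["type"] == "event_delta":
        key = (event["event_id"], event["delta"].get("index") or 0)
        state[key] = state.get(key, "") + event["delta"]["content"]["text"]
    elif event["type"] == "agent.message":
        # The buffered event replaces every block previewed under its ID
        for key in [key for key in state if key[0] == event["id"]]:
            del state[key]
    elif event["type"] == "span.model_request_end":
        state.clear()


def delta(event_id: str, text: str) -> dict:
    """Build a sample event_delta for block 0."""
    content = {"type": "text", "text": text}
    return {
        "type": "event_delta",
        "event_id": event_id,
        "delta": {"type": "content_delta", "index": 0, "content": content},
    }


# Connection names and event IDs are placeholders
handle("primary", delta("sevt_a", "Delegating"))
handle("child", delta("sevt_b", "Reading files"))
handle("primary", {"type": "span.model_request_end"})

print(previews["primary"])  # {}
print(previews["child"])  # {('sevt_b', 0): 'Reading files'}
```

The primary connection closes its own preview, and the child preview stays open until its buffered event or its own `span.model_request_end` arrives.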

<CodeGroup>
  ```bash cURL
  # The thread stream takes the same event_deltas[] parameter as the session stream.
  # Percent-encode the brackets (%5B%5D) and quote the URL.
  curl --fail-with-body -sS -N \
    "https://api.anthropic.com/v1/sessions/$SESSION_ID/threads/$THREAD_ID/stream?beta=true&event_deltas%5B%5D=agent.message" \
    -H "x-api-key: $ANTHROPIC_API_KEY" \
    -H "anthropic-version: 2026-10-21" \
    -H "anthropic-beta: managed-agents-2026-04-01" \
    -H "accept: text/event-stream"
  ```

  ```bash CLI
  # The thread stream takes the same event_deltas parameter as the session stream,
  # one --event-delta flag for each event type to preview.
  ant beta:sessions:threads:events stream \
    --session-id "$SESSION_ID" \
    --thread-id "$THREAD_ID" \
    --event-delta agent.message
  ```

  ```python Python
  # List the session's threads and pick a child: child threads have a non-null
  # parent_thread_id, and the primary thread's parent_thread_id is null.
  child_thread = next(
      thread
      for thread in client.beta.sessions.threads.list(session.id)
      if thread.parent_thread_id is not None
  )

  # The child thread's stream takes the same event_deltas parameter as the
  # session stream.
  with client.beta.sessions.threads.events.stream(
      child_thread.id,
      session_id=session.id,
      event_deltas=["agent.message"],
  ) as stream:
      for event in stream:
          match event.type:
              case "event_delta":
                  print(event.delta.content.text, end="")
              case "agent.message":
                  # The buffered event is the authoritative record; render its content.
                  print()
                  for block in event.content:
                      if block.type == "text":
                          print(block.text, end="")
                  print()
              case "session.thread_status_idle":
                  break
  ```

  ```typescript TypeScript
  // List the session's threads and pick a child: child threads have a non-null
  // parent_thread_id, and the primary thread's parent_thread_id is null.
  let childThreadId: string | undefined;
  for await (const thread of client.beta.sessions.threads.list(session.id)) {
    if (thread.parent_thread_id !== null) {
      childThreadId = thread.id;
      break;
    }
  }
  if (!childThreadId) {
    throw new Error("No child thread found");
  }

  // The child thread's stream takes the same event_deltas parameter as the
  // session stream.
  const stream = await client.beta.sessions.threads.events.stream(childThreadId, {
    session_id: session.id,
    event_deltas: ["agent.message"]
  });

  threadDeltas: for await (const event of stream) {
    switch (event.type) {
      case "event_delta":
        process.stdout.write(event.delta.content.text);
        break;
      case "agent.message": {
        // The buffered event is the authoritative record; render its content.
        process.stdout.write("\n");
        const text = event.content
          .map((block) => (block.type === "text" ? block.text : ""))
          .join("");
        console.log(text);
        break;
      }
      case "session.thread_status_idle":
        break threadDeltas;
    }
  }
  stream.controller.abort();
  ```

  ```csharp C#
  // List the session's threads and pick a child: child threads have a non-null
  // parent_thread_id, and the primary thread's parent_thread_id is null.
  var threads = await client.Beta.Sessions.Threads.List(session.ID);
  var childThread = threads.Items.First(thread => thread.ParentThreadID is not null);

  // The child thread's stream takes the same event_deltas parameter as the
  // session stream.
  using var stream = await client.Beta.Sessions.Threads.Events.WithRawResponse.StreamStreaming(
      childThread.ID,
      new() { SessionID = session.ID, EventDeltas = [BetaManagedAgentsDeltaType.AgentMessage] }
  );

  await foreach (var streamEvent in stream.Enumerate())
  {
      if (streamEvent.TryPickDeltaEvent(out var delta))
      {
          Console.Write(delta.Delta.Content.Text);
      }
      else if (streamEvent.TryPickAgentMessageEvent(out var message))
      {
          // The buffered event is the authoritative record; render its content.
          Console.WriteLine();
          var text = string.Concat(message.Content.Select(block =>
              block.TryPickBetaManagedAgentsTextBlock(out var textBlock) ? textBlock.Text : ""));
          Console.WriteLine(text);
      }
      else if (streamEvent.TryPickSessionThreadStatusIdleEvent(out _))
      {
          break;
      }
  }
  ```

  ```go Go
  	// List the session's threads and pick a child: child threads have a non-null
  	// parent_thread_id, and the primary thread's is null (an empty ParentThreadID here).
  	var childThreadID string
  	threads := client.Beta.Sessions.Threads.ListAutoPaging(ctx, session.ID, anthropic.BetaSessionThreadListParams{})
  	for threads.Next() {
  		if thread := threads.Current(); thread.ParentThreadID != "" {
  			childThreadID = thread.ID
  			break
  		}
  	}
  	if err := threads.Err(); err != nil {
  		panic(err)
  	}
  	if childThreadID == "" {
  		panic("no child thread found")
  	}

  	// The child thread's stream takes the same event_deltas parameter as the
  	// session stream; run one read loop for each stream connection.
  	stream := client.Beta.Sessions.Threads.Events.StreamEvents(ctx, childThreadID, anthropic.BetaSessionThreadEventStreamParams{
  		SessionID: session.ID,
  		EventDeltas: []anthropic.BetaManagedAgentsDeltaType{
  			anthropic.BetaManagedAgentsDeltaTypeAgentMessage,
  		},
  	})

  threadDeltas:
  	for stream.Next() {
  		switch event := stream.Current().AsAny().(type) {
  		case anthropic.BetaManagedAgentsDeltaEvent:
  			fmt.Print(event.Delta.Content.Text)
  		case anthropic.BetaManagedAgentsAgentMessageEvent:
  			// The buffered event is the authoritative record; render its content.
  			fmt.Println()
  			// Content is a typed list of BetaManagedAgentsTextBlock, so no type check is needed.
  			for _, block := range event.Content {
  				fmt.Print(block.Text)
  			}
  			fmt.Println()
  		case anthropic.BetaManagedAgentsSessionThreadStatusIdleEvent:
  			break threadDeltas
  		}
  	}
  	if err := stream.Err(); err != nil {
  		panic(err)
  	}
  	stream.Close()
  ```

  ```java Java
  // List the session's threads and pick a child: child threads have a non-null
  // parent_thread_id, and the primary thread's parent_thread_id is null.
  var childThread = client.beta().sessions().threads().list(session.id()).autoPager().stream()
      .filter(thread -> thread.parentThreadId().isPresent())
      .findFirst()
      .orElseThrow();

  // The child thread's stream takes the same event_deltas parameter as the session
  // stream. Its params class shares the session-level one's simple name, so qualify it.
  try (var stream = client.beta().sessions().threads().events().streamStreaming(
          childThread.id(),
          com.anthropic.models.beta.sessions.threads.events.EventStreamParams.builder()
              .sessionId(session.id())
              .addEventDelta(BetaManagedAgentsDeltaType.AGENT_MESSAGE)
              .build()
  )) {
      threadDeltas:
      for (var event : stream) {
          switch (event.type().value()) {
              case EVENT_DELTA -> IO.print(event.asEventDelta().delta().content().text());
              case AGENT_MESSAGE -> {
                  // The buffered event is the authoritative record; render its content.
                  IO.println();
                  event.asAgentMessage().content().forEach(block -> block.text().ifPresent(textBlock -> IO.print(textBlock.text())));
                  IO.println();
              }
              case SESSION_THREAD_STATUS_IDLE -> {
                  break threadDeltas;
              }
          }
      }
  }
  ```

  ```php PHP
  use Anthropic\Beta\Sessions\BetaManagedAgentsDeltaEvent;
  use Anthropic\Beta\Sessions\BetaManagedAgentsDeltaType;
  use Anthropic\Beta\Sessions\Events\ManagedAgentsAgentMessageEvent;
  use Anthropic\Beta\Sessions\Events\ManagedAgentsSessionThreadStatusIdleEvent;
  use Anthropic\Beta\Sessions\Events\ManagedAgentsTextBlock;

  // List the session's threads and pick a child: child threads have a non-null
  // parentThreadID, and the primary thread's parentThreadID is null.
  $childThread = null;
  foreach ($client->beta->sessions->threads->list($session->id)->pagingEachItem() as $thread) {
      if ($thread->parentThreadID !== null) {
          $childThread = $thread;
          break;
      }
  }
  if ($childThread === null) {
      throw new \RuntimeException('No child thread found');
  }

  // The child thread's stream takes the same eventDeltas parameter as the
  // session stream.
  $stream = $client->beta->sessions->threads->events->streamStream(
      $childThread->id,
      sessionID: $session->id,
      eventDeltas: [BetaManagedAgentsDeltaType::AGENT_MESSAGE],
  );

  foreach ($stream as $event) {
      switch (true) {
          case $event instanceof BetaManagedAgentsDeltaEvent:
              echo $event->delta->content->text;
              break;
          case $event instanceof ManagedAgentsAgentMessageEvent:
              // The buffered event is the authoritative record; render its content.
              echo "\n";
              foreach ($event->content as $block) {
                  if ($block instanceof ManagedAgentsTextBlock) {
                      echo $block->text;
                  }
              }
              echo "\n";
              break;
          case $event instanceof ManagedAgentsSessionThreadStatusIdleEvent:
              break 2; // Exit both the switch and the foreach loop.
      }
  }
  $stream->close();
  ```

  ```ruby Ruby
  # List the session's threads and pick a child: child threads have a non-null
  # parent_thread_id, and the primary thread's parent_thread_id is null.
  child_thread = client.beta.sessions.threads.list(session.id).to_enum.find { it.parent_thread_id }
  raise "No child thread found" unless child_thread

  # The child thread's stream takes the same event_deltas parameter as the
  # session stream.
  stream = client.beta.sessions.threads.events.stream_events(
    child_thread.id,
    session_id: session.id,
    event_deltas: [Anthropic::Beta::BetaManagedAgentsDeltaType::AGENT_MESSAGE]
  )

  stream.each do |event|
    case event
    when Anthropic::Beta::BetaManagedAgentsDeltaEvent
      print event.delta.content.text
    when Anthropic::Beta::Sessions::BetaManagedAgentsAgentMessageEvent
      # The buffered event is the authoritative record; render its content.
      puts
      event.content.each { print it.text }
      puts
    when Anthropic::Beta::Sessions::BetaManagedAgentsSessionThreadStatusIdleEvent
      break
    else
      # ignore other event types
    end
  end
  ```

  ```rust Rust
  use anthropic::types::beta::sessions::{
      BetaManagedAgentsEventDelta as Delta,
      events::BetaManagedAgentsAgentMessageContentBlock as Block,
      threads::BetaManagedAgentsStreamSessionThreadEvents as Event,
  };

  // List the session's threads and pick a child: child threads have a
  // parent_thread_id, and the primary thread's parent_thread_id is None.
  let threads = client.beta().sessions().threads();
  let mut listed = threads.list(&session.id).auto_pager();
  let child_thread = loop {
      match listed.try_next().await? {
          Some(thread) if thread.parent_thread_id.is_some() => break thread,
          Some(_) => {}
          None => anyhow::bail!("The session has no child thread"),
      }
  };

  // The child thread's stream takes the same event_deltas parameter as the
  // session stream.
  let params = EventStreamParams::builder()
      .session_id(&session.id)
      .thread_id(&child_thread.id)
      .add_event_delta(BetaManagedAgentsDeltaType::AgentMessage)
      .build();
  let mut stream = threads.events().stream(params).await?;
  while let Some(event) = stream.try_next().await? {
      match event {
          Event::EventDelta(event) => {
              if let Delta::Content(delta) = event.delta {
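                  print!("{}", delta.content.text);
                  // Stdout is line-buffered; flush so each fragment appears immediately.
                  std::io::Write::flush(&mut std::io::stdout())?;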
              }
          }
          Event::AgentMessage(event) => {
              // The buffered event is the authoritative record; render its content.
              println!();
              for block in event.content {
                  if let Block::Text(block) = block {
                      print!("{}", block.text);
                  }
              }
              println!();
          }
          Event::SessionThreadStatusIdle(_) => break,
          _ => {}
      }
  }
  ```
</CodeGroup>

The read loop exits on [`session.thread_status_idle`](https://platform.claude.com/docs/en/managed-agents/reference#event-types), the event emitted when the session thread’s turn completes and the thread goes idle.
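
If you call the thread stream without an SDK, you build the query string yourself. The following minimal sketch shows one way to repeat `event_deltas[]` once for each event type, percent-encode the brackets, and reject values the API would answer with a 400. The `thread_stream_url` helper and its constants are hypothetical names, and the IDs are placeholders.

```python
from urllib.parse import quote, urlencode

# Limits described on this page; the constant names are hypothetical.
ACCEPTED_DELTA_TYPES = {"agent.message", "agent.thinking"}
MAX_DELTA_VALUES = 100


def thread_stream_url(session_id: str, thread_id: str, event_deltas: list[str]) -> str:
    """Hypothetical helper: build a thread stream URL that opts in to previews."""
    unknown = set(event_deltas) - ACCEPTED_DELTA_TYPES
    if unknown:
        raise ValueError(f"Unsupported event_deltas values: {sorted(unknown)}")
    if len(event_deltas) > MAX_DELTA_VALUES:
        raise ValueError(f"At most {MAX_DELTA_VALUES} event_deltas values are allowed")

    # A list of pairs lets the key repeat; urlencode escapes "[]" as "%5B%5D".
    params = [("beta", "true")] + [("event_deltas[]", value) for value in event_deltas]
    session = quote(session_id, safe="")
    thread = quote(thread_id, safe="")
    return (
        f"https://api.anthropic.com/v1/sessions/{session}/threads/{thread}/stream"
        f"?{urlencode(params)}"
    )


# Placeholder IDs; substitute your own.
url = thread_stream_url("SESSION_ID", "THREAD_ID", ["agent.message"])
print(url)
```

The request still needs an authentication header (`Authorization` or `x-api-key`) and the `anthropic-version` and `anthropic-beta` headers.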

## Limitations

* **Best effort:** Under load, the server might shed deltas for an event. When it does, you receive a contiguous prefix of the text and then no further deltas for that event. The buffered `agent.message` still arrives complete. Never treat an accumulated preview as final.
* **No replay on reconnect:** Deltas are delivered only to the connection that opted in, while it is open. This applies to the session-level stream and to each session thread stream alike. A connection opened after a model request started receives no deltas for that in-flight event. There is no way to re-request missed deltas.
* **One thread, text only:** Previews cover assistant text on [the thread the connection is reading](https://platform.claude.com/docs/en/managed-agents/event-deltas#preview-session-thread-events). Tool use, tool results, and MCP results are never previewed.
* **Never persisted:** `event_start` and `event_delta` exist only on the live stream. They do not appear in the session’s event history (`GET /v1/sessions/{session_id}/events`) or in any session thread’s event history.
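
One way to honor the best-effort limit is to overwrite the preview with the buffered text instead of appending to it. The following minimal sketch simulates shed deltas for a single message. `MessageView` and its methods are hypothetical, are not part of any SDK, and take plain strings in place of real event objects.

```python
from dataclasses import dataclass


@dataclass
class MessageView:
    """Hypothetical display state for one agent message."""

    text: str = ""
    is_final: bool = False

    def on_delta(self, fragment: str) -> None:
        # Extend the preview only until the buffered event has arrived.
        if not self.is_final:
            self.text += fragment

    def on_message(self, full_text: str) -> None:
        # Replace the preview: it might be only a prefix of the full text.
        self.text = full_text
        self.is_final = True


view = MessageView()

# Simulate shedding: two deltas arrive, and the rest never do.
for fragment in ["The build ", "passed"]:
    view.on_delta(fragment)
print(view.text)  # The build passed

# The buffered agent.message still arrives complete.
view.on_message("The build passed with no warnings.")
print(view.text)  # The build passed with no warnings.
```

Gate anything that stores or acts on the text behind `is_final`, because a truncated preview can read like a complete sentence.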

## Troubleshoot previews

| You see | What it means |
| ----- | ----- |
| A stream with buffered events but no `event_start` or `event_delta` | The connection you’re reading didn’t opt in, or the turn never touched the thread you’re streaming. `event_deltas[]` applies per connection, not per session. To find which thread ran, list the session’s threads (`GET /v1/sessions/{session_id}/threads`). |
| A stream that drops during a preview | Deltas are not replayed. Follow the [reconnect procedure](https://platform.claude.com/docs/en/managed-agents/events-and-streaming#reconnect-without-missing-events): reopen the stream and list the event history. The history contains any buffered events emitted while you were disconnected, including the `agent.message` your preview was waiting for. |
| A 404 on the stream URL | The path or an ID is wrong, or the request carries no managed-agents beta header at all. The thread endpoints are beta-gated, so without the header they don’t exist. |
| A 400 naming `event_deltas` | The request passed an unsupported value: only `agent.message` and `agent.thinking` are accepted. A request with more than 100 values also returns a 400. |
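
After a reconnect, the same buffered event can appear in both the history and the reopened stream. The following minimal sketch merges the two by skipping events it has already handled. It assumes each buffered event has a unique `id`. The `resume_events` helper, the dictionary shape, and the sample IDs are hypothetical stand-ins for real event objects.

```python
from collections.abc import Iterable, Iterator

# These event types exist only on the live stream, never in the history.
PREVIEW_TYPES = {"event_start", "event_delta"}


def resume_events(
    history: Iterable[dict], live: Iterable[dict], seen: set[str]
) -> Iterator[dict]:
    """Hypothetical helper: yield missed history, then live events, without repeats."""
    for event in history:
        # Assumption: every buffered event carries a unique "id".
        if event["id"] not in seen:
            seen.add(event["id"])
            yield event
    for event in live:
        if event["type"] in PREVIEW_TYPES:
            yield event  # Previews are display-only, so pass them through.
        elif event["id"] not in seen:
            seen.add(event["id"])
            yield event


seen = {"e1"}  # Handled before the connection dropped.
history = [
    {"id": "e1", "type": "agent.message"},
    {"id": "e2", "type": "agent.message"},  # Emitted while disconnected.
]
live = [
    {"id": "e2", "type": "agent.message"},  # Overlaps with the history.
    {"type": "event_delta"},
    {"id": "e3", "type": "agent.message"},
]

merged = [event.get("id", event["type"]) for event in resume_events(history, live, seen)]
print(merged)  # ['e2', 'event_delta', 'e3']
```

Reopening the stream before listing the history favors an overlap over a gap, and the `seen` set removes the overlap.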

## Next steps

<CardGroup cols={2}>
  <Card title="Session event stream" icon="lightning" href="https://platform.claude.com/docs/en/managed-agents/events-and-streaming">
    Send events, stream responses, and interrupt or redirect your session while it runs.
  </Card>

  <Card title="Multiagent orchestration" icon="stack" href="https://platform.claude.com/docs/en/managed-agents/multiagent-orchestration">
    Coordinate multiple agents within a single session.
  </Card>
</CardGroup>

## Availability

Event deltas are in beta on every model.

### API support

#### Claude API, [Amazon Bedrock](https://platform.claude.com/docs/en/build-with-claude/claude-in-amazon-bedrock), [Claude Platform on AWS](https://platform.claude.com/docs/en/build-with-claude/claude-platform-on-aws), [Claude Models on Google Cloud (Anthropic managed)](https://platform.claude.com/docs/en/build-with-claude/claude-models-on-google-cloud/anthropic-managed)

| API | Status | Models |
| ----- | ----- | ----- |
| [Managed Agents](https://platform.claude.com/docs/en/managed-agents/overview) | Beta | [All models](https://platform.claude.com/docs/en/models/overview) |

### Required beta headers

[Beta headers overview](https://platform.claude.com/docs/en/api/beta-headers)

Beta headers allow you to access experimental features and new model capabilities before they become part of the standard API.

* `managed-agents-2026-04-01`

### Data handling

[Data handling overview](https://platform.claude.com/docs/en/manage-claude/api-and-data-retention#feature-eligibility)

| Item | Zero data retention | HIPAA |
| ----- | ----- | ----- |
| Status | Not eligible | Not eligible |
| Details | Not eligible for ZDR, except for self-hosted Managed Agents under Legacy ZDR. Sessions are stateful resources; transcripts persist until you delete them. [Learn more](https://platform.claude.com/docs/en/managed-agents/self-hosted-data-and-access#how-long-data-is-kept) | Not eligible for HIPAA. Applies to all Managed Agents sub-features. |

Applicable endpoints:

* `/v1/agents`
* `/v1/sessions`
* `/v1/environments`