---
title: Session budgets
url: https://platform.claude.com/docs/en/managed-agents/budgets
description: Cap a session's spend with a hard dollar budget enforced at public list rates.
featureMetadata:
  topic:
    title: Managed Agents
    url: https://platform.claude.com/docs/en/managed-agents/overview
  status: beta
  betaHeader: managed-agents-2026-04-01
  zdr:
    eligibility: not-eligible
    note: Not eligible for ZDR, except for self-hosted Managed Agents under Legacy ZDR. Sessions are stateful resources; transcripts persist until you delete them.
  supportedModels:
    - claude-fable-5-2
    - claude-mythos-5-2
    - claude-fable-5-1
    - claude-mythos-5-1
    - claude-fable-5
    - claude-mythos-5
    - claude-mythos-preview
    - claude-opus-5-6
    - claude-opus-5-5
    - claude-opus-5
    - claude-sonnet-5-6
    - claude-sonnet-5-5
    - claude-sonnet-5
    - claude-haiku-5-5
    - claude-haiku-4-5-20251001
    - claude-opus-4-8
    - claude-opus-4-7
    - claude-opus-4-6
    - claude-sonnet-4-6
    - claude-opus-4-5-20251101
  supportedPlatforms:
    Claude API: beta
    Claude Platform on AWS: beta
    Claude Models on Google Cloud (Anthropic managed): beta
---

A session budget is an optional hard spend ceiling you set when you [create a session](https://platform.claude.com/docs/en/managed-agents/sessions). The platform continuously prices everything the session consumes at public list rates (the session’s **list cost**) and stops issuing new model requests once that cost reaches the budget. The request in flight when the cap is crossed still completes, so the final list cost can land [a fraction past the budget](https://platform.claude.com/docs/en/managed-agents/budgets#when-a-session-reaches-its-budget). A session at its budget pauses and goes [idle](https://platform.claude.com/docs/en/managed-agents/session-operations#session-statuses) rather than terminating; changing or removing the budget resumes the work that the budget paused. Deployments accept the same budget and apply it to each session they start; see [Budgets on deployments](https://platform.claude.com/docs/en/managed-agents/budgets#budgets-on-deployments).

## Set a budget at session creation

Pass the optional `budget` (csharp, go: `Budget`) field when you create the session:

<CodeGroup>
  ```bash cURL
  curl -sS --fail-with-body https://api.anthropic.com/v1/sessions \
    -H "x-api-key: $ANTHROPIC_API_KEY" \
    -H "anthropic-version: 2026-10-21" \
    -H "anthropic-beta: managed-agents-2026-04-01" \
    -H "content-type: application/json" \
    -d '{
      "agent": "'"$AGENT_ID"'",
      "environment_id": "'"$ENVIRONMENT_ID"'",
      "budget": {
        "type": "limit",
        "max_list_cost": {"amount": "125", "currency": "USD"}
      }
    }'
  ```

  ```bash CLI
  # Keep the amount quoted so it is sent as a string, not a number.
  ant beta:sessions create \
    --agent "$AGENT_ID" \
    --environment-id "$ENVIRONMENT_ID" \
    --budget '{type: limit, max_list_cost: {amount: "125", currency: USD}}'
  ```

  ```python Python
  session = client.beta.sessions.create(
      agent=agent.id,
      environment_id=environment.id,
      budget={
          "type": "limit",
          "max_list_cost": {"amount": "125", "currency": "USD"},
      },
  )
  print(session.id, session.budget.max_list_cost.amount)  # sesn_01... 125
  ```

  ```typescript TypeScript
  const session = await client.beta.sessions.create({
    agent: agent.id,
    environment_id: environment.id,
    budget: {
      type: "limit",
      max_list_cost: { amount: "125", currency: "USD" }
    }
  });
  console.log(session.id, session.budget?.max_list_cost.amount); // sesn_01... 125
  ```

  ```csharp C#
  var session = await client.Beta.Sessions.Create(new()
  {
      Agent = agent.ID,
      EnvironmentID = environment.ID,
      Budget = new()
      {
          MaxListCost = new() { Amount = "125", Currency = BetaCurrency.Usd },
      },
  });
  Console.WriteLine($"{session.ID} {session.Budget?.MaxListCost.Amount}");  // sesn_01... 125
  ```

  ```go Go
  session, err := client.Beta.Sessions.New(ctx, anthropic.BetaSessionNewParams{
  	Agent: anthropic.BetaSessionNewParamsAgentUnion{
  		OfString: anthropic.String(agent.ID),
  	},
  	EnvironmentID: environment.ID,
  	Budget: anthropic.BetaManagedAgentsBudgetLimitParam{
  		MaxListCost: anthropic.BetaMonetaryAmountParam{
  			Amount:   "125",
  			Currency: anthropic.BetaCurrencyUsd,
  		},
  	},
  })
  if err != nil {
  	panic(err)
  }
  fmt.Println(session.ID, session.Budget.MaxListCost.Amount) // sesn_01... 125
  ```

  ```java Java
  var session = client.beta().sessions().create(SessionCreateParams.builder()
      .agent(agent.id())
      .environmentId(environment.id())
      .budget(BetaManagedAgentsBudgetLimit.builder()
          .maxListCost(BetaMonetaryAmount.builder()
              .amount("125")
              .currency(BetaCurrency.USD)
              .build())
          .build())
      .build());
  IO.println(session.id() + " " + session.budget().orElseThrow().maxListCost().amount());  // sesn_01... 125
  ```

  ```php PHP
  $session = $client->beta->sessions->create(
      agent: $agent->id,
      environmentID: $environment->id,
      budget: [
          'type' => 'limit',
          'max_list_cost' => ['amount' => '125', 'currency' => 'USD'],
      ],
  );
  echo "{$session->id} {$session->budget->maxListCost->amount}\n"; // sesn_01... 125
  ```

  ```ruby Ruby
  session = client.beta.sessions.create(
    agent: agent.id,
    environment_id: environment.id,
    budget: {
      type: "limit",
      max_list_cost: {amount: "125", currency: "USD"}
    }
  )
  puts "#{session.id} #{session.budget.max_list_cost.amount}" # sesn_01... 125
  ```

  ```rust Rust
  let max_list_cost = BetaMonetaryAmount::builder()
      .amount("125")
      .currency(BetaCurrency::Usd)
      .build();
  let params = SessionCreateParams::builder()
      .agent(&agent.id)
      .environment_id(&environment.id)
      .budget(BetaManagedAgentsBudget::limit(max_list_cost))
      .build();
  let session = client.beta().sessions().create(params).await?;
  if let Some(BetaManagedAgentsBudget::Limit(budget)) = &session.budget {
      println!("{} {}", session.id, budget.max_list_cost.amount); // sesn_01... 125
  }
  ```
</CodeGroup>

The `budget` (csharp, go: `Budget`) object has two fields:

* `type` (csharp, go: `Type`) is always `"limit"`.
* `max_list_cost` (java, php: `maxListCost`; csharp, go: `MaxListCost`) is the cap itself:
  * `amount` (csharp, go: `Amount`) is a whole number of US cents written as a string with no leading zeros (`"125"` is $1.25 USD and `"50"` is 50 cents) and must be greater than zero. Decimal forms such as `"25.00"` are rejected. The amount is a string rather than a number so no float rounding is ever applied to it.
  * `currency` (csharp, go: `Currency`) is an uppercase ISO-4217 currency code; `USD` is the only supported currency.
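
If your application stores limits in dollars, you can convert and check them before sending the request. The following is a minimal client-side sketch of the `amount` rules; `dollars_to_cents` and `make_budget` are hypothetical helpers, not SDK functions, and the server's own validation remains authoritative.

```python
import re
from decimal import Decimal

# A positive whole number of cents: no leading zero, sign, or decimal point.
CENTS_PATTERN = re.compile(r"[1-9][0-9]*")


def dollars_to_cents(dollars: str) -> str:
    """Hypothetical helper: convert a dollar string to a cents string."""
    cents = Decimal(dollars) * 100  # Decimal avoids binary float rounding.
    if cents != cents.to_integral_value():
        raise ValueError(f"not a whole number of cents: {dollars!r}")
    return str(int(cents))


def make_budget(amount: str) -> dict:
    """Hypothetical helper: build a budget object from a cents string."""
    if not CENTS_PATTERN.fullmatch(amount):
        raise ValueError(f"invalid amount: {amount!r}")
    return {"type": "limit", "max_list_cost": {"amount": amount, "currency": "USD"}}


budget = make_budget(dollars_to_cents("1.25"))
print(budget["max_list_cost"]["amount"])  # 125
```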

A budget can only be attached when the session is created. Adding a budget to an existing session that doesn’t have one is rejected with a 400 error. A budgeted session’s cap can be [changed](https://platform.claude.com/docs/en/managed-agents/budgets#change-the-budget) or [removed](https://platform.claude.com/docs/en/managed-agents/budgets#remove-the-budget) at any time.

## How list cost is measured

The platform continuously prices what the session consumes at public list rates:

* **Model tokens**, at each served model’s list price
* **Web searches**, at $10 USD per 1,000 searches
* **Session running time**, at $0.08 USD per hour

This running dollar total is the session’s **list cost**, and it is what the budget compares against. List cost is not your contracted price: if your organization has negotiated discounts, the session reaches its cap when the list-price total does, and your billed spend might be lower than the cap.

Enforcement uses the exact, unrounded list cost. The `list_cost` (java, php: `listCost`; csharp, go: `ListCost`) figures reported on the session and its events are rounded to the nearest whole cent, so a reported figure can be up to half a cent above or below the exact amount that enforcement uses.
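
To see how the three components and the rounding interact, here is a rough sketch of the arithmetic. The search and running-time rates come from this page. The token cost is an illustrative input, and the function names are hypothetical.

```python
from decimal import Decimal

USD_PER_SEARCH = Decimal("10") / 1000  # $10 per 1,000 searches
USD_PER_HOUR = Decimal("0.08")  # session running time


def exact_list_cost_cents(token_usd: Decimal, searches: int, seconds: int) -> Decimal:
    """Hypothetical helper: unrounded list cost, in cents."""
    runtime_usd = USD_PER_HOUR * seconds / 3600
    return (token_usd + USD_PER_SEARCH * searches + runtime_usd) * 100


def reported_cents(exact: Decimal) -> int:
    """Round to the nearest cent."""
    return int(exact.quantize(Decimal(1)))


# Illustrative values: $0.4162 of tokens, 5 searches, 1,350 seconds.
exact = exact_list_cost_cents(Decimal("0.4162"), 5, 1350)
print(reported_cents(exact), exact >= 50)  # 50 False
```

Here the exact cost is 49.62 cents, so the reported figure reads `50` while a 50-cent cap has not yet been reached.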

## When a session reaches its budget

The cap is enforced between model requests, not mid-request. Before each model request, the platform checks the session’s consumed list cost, and once that total reaches the cap every thread pauses before its next request. The request that carried the total past the cap was admitted while the session was still under it and runs to completion.

As a result, a paused session’s recorded `list_cost` (java, php: `listCost`; csharp, go: `ListCost`) reads at or a fraction past `max_list_cost` (java, php: `maxListCost`; csharp, go: `MaxListCost`). For example, a session capped at `"50"` (50 cents) can pause with a `list_cost` (java, php: `listCost`; csharp, go: `ListCost`) of `"53"`. This is expected, not a billing error.

Model spend past the cap is at most the cost of one model request for each thread. The tool calls in that request’s response still run, and their web searches and running time also count toward list cost. Treat the budget as a bound on new work rather than an exact stopping point, and size the cap with that margin in mind.
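
A simplified single-thread model shows why the total can overshoot: the check happens before each request, never during it. This is a sketch of the behavior rather than the platform's implementation; `run_until_cap` is a hypothetical function and the per-request costs are made-up values.

```python
def run_until_cap(request_costs: list, cap: int) -> tuple:
    """Hypothetical model of one thread; all values are in cents."""
    consumed = 0
    for cost in request_costs:
        # The cap is checked before the request is admitted.
        if consumed >= cap:
            return consumed, "budget_reached"
        # An admitted request runs to completion, even if it crosses the cap.
        consumed += cost
    return consumed, "end_turn"


# The third request starts at 38 cents, under the cap, and ends at 53.
print(run_until_cap([20, 18, 15, 9], cap=50))  # (53, 'budget_reached')
```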

A session that reaches its budget goes idle with a `stop_reason` (java, php: `stopReason`; csharp, go: `StopReason`) of `budget_reached`; it is not terminated, and its history and sandbox are preserved like any other idle session’s. On the [event stream](https://platform.claude.com/docs/en/managed-agents/events-and-streaming) you’ll see, in order:

1. A `session.thread_status_idle` event with a `stop_reason` (java, php: `stopReason`; csharp, go: `StopReason`) of `budget_reached` as each thread pauses.
2. A [`session.usage`](https://platform.claude.com/docs/en/managed-agents/budgets#monitor-spend) event with the session’s cumulative usage and list cost.
3. A `session.status_idle` event with a `stop_reason` (java, php: `stopReason`; csharp, go: `StopReason`) of `budget_reached`. The usage event always immediately precedes this idle event.

If [workflow runs](https://platform.claude.com/docs/en/managed-agents/workflow-runs#budgets-and-limits) are open, each one that isn’t already idle also gets a `workflow_run.status_idle` event.

If a thread’s final request both crosses the cap and completes its turn, that thread reports `end_turn` on its own `session.thread_status_idle` event while the session still reports `budget_reached`. Treat the session-level `stop_reason` (java, php: `stopReason`; csharp, go: `StopReason`) as the signal that the session paused at its budget.
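
One way to apply this is to ignore thread-level stop reasons and remember the latest usage snapshot. The sketch below uses events as plain dictionaries, and `usage_at_budget_pause` is a hypothetical helper.

```python
from typing import Optional


def usage_at_budget_pause(events: list) -> Optional[dict]:
    """Hypothetical helper: return the usage event preceding a budget pause."""
    last_usage = None
    for event in events:
        if event["type"] == "session.usage":
            last_usage = event
        # Only the session-level idle event signals the budget pause.
        elif (
            event["type"] == "session.status_idle"
            and event["stop_reason"]["type"] == "budget_reached"
        ):
            return last_usage
    return None


# Sample events, showing only the relevant fields.
events = [
    {"type": "session.thread_status_idle", "stop_reason": {"type": "end_turn"}},
    {
        "type": "session.usage",
        "usage": {"list_cost": {"amount": "53", "currency": "USD"}},
    },
    {"type": "session.status_idle", "stop_reason": {"type": "budget_reached"}},
]
print(usage_at_budget_pause(events)["usage"]["list_cost"]["amount"])  # 53
```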

In a session with [async tools](https://platform.claude.com/docs/en/managed-agents/async-tools), the platform also checks the cap before each tool call. New calls don’t run once the session reaches the cap. Open work, including a call that you allow at the cap, can add to list cost until it ends. An idle event with `requires_action` can come before `budget_reached`. After your confirmation or tool result, the session can go `running` again with no model request before it goes idle with `budget_reached`. See the [budget rules for async tools](https://platform.claude.com/docs/en/managed-agents/async-tools-features#session-budgets).

### Events accepted at the cap

While the session is at or over its budget, it accepts only events that settle work already in progress:

* `user.tool_confirmation`
* `user.tool_result`
* `user.custom_tool_result`
* `user.interrupt`

Any event that would start new work, such as `user.message`, is rejected with a 400 error naming this list. Settled results are recorded without triggering a new model request; the session stays paused at its budget.
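
A client that queues outgoing events could avoid the 400 error by holding back anything that isn't on this list until the budget is changed or removed. A minimal sketch, assuming each queued event is a dictionary with a `type` key; `split_at_cap` is a hypothetical helper.

```python
SETTLE_EVENT_TYPES = frozenset(
    {
        "user.tool_confirmation",
        "user.tool_result",
        "user.custom_tool_result",
        "user.interrupt",
    }
)


def split_at_cap(queued: list) -> tuple:
    """Hypothetical helper: return (events to send now, events to hold)."""
    send_now = [e for e in queued if e["type"] in SETTLE_EVENT_TYPES]
    hold = [e for e in queued if e["type"] not in SETTLE_EVENT_TYPES]
    return send_now, hold


# Assumption: payload fields other than "type" are omitted for brevity.
send_now, hold = split_at_cap([{"type": "user.message"}, {"type": "user.tool_result"}])
print([e["type"] for e in send_now])  # ['user.tool_result']
print([e["type"] for e in hold])  # ['user.message']
```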

A `user.interrupt` sent while the session is paused at its budget (all threads paused at the cap) is accepted but does not appear in the event list. It stops no thread, because every thread is already paused. Change or remove the budget to continue.

If the session has open workflow runs, the interrupt can pause them, as an interrupt at any other time can. A run that an interrupt paused doesn’t resume when you change or remove the budget. To continue it, change or remove the budget, then send a `user.message` asking the agent to continue its runs. See [Interrupt a session with runs open](https://platform.claude.com/docs/en/managed-agents/workflow-runs#interrupt-a-session-with-runs-open).

## Resume a session at its budget

Change or remove the budget with a session update. An accepted update automatically resumes the work that the budget paused; no further client action is needed.

Each [workflow run](https://platform.claude.com/docs/en/managed-agents/workflow-runs#budgets-and-limits) that the budget paused also gets a `workflow_run.status_running` event. A run that an interrupt paused, even an interrupt sent while the session was at its budget, stays paused and gets no `workflow_run.status_running` event from the update. To continue it, send a `user.message` asking the agent to continue its runs. See [Interrupt a session with runs open](https://platform.claude.com/docs/en/managed-agents/workflow-runs#interrupt-a-session-with-runs-open).
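
To spot runs that didn't resume after the update, you could track the idle and running events for each run. This sketch identifies each run by the events' `workflow_run_id` field; `runs_still_idle` is a hypothetical helper.

```python
def runs_still_idle(events: list) -> set:
    """Hypothetical helper: runs whose latest status event is idle."""
    idle = set()
    for event in events:
        if event["type"] == "workflow_run.status_idle":
            idle.add(event["workflow_run_id"])
        elif event["type"] == "workflow_run.status_running":
            idle.discard(event["workflow_run_id"])
    return idle


events = [
    {"type": "workflow_run.status_idle", "workflow_run_id": "wrun_a"},
    {"type": "workflow_run.status_idle", "workflow_run_id": "wrun_b"},
    # After the budget update, only wrun_a gets a running event.
    {"type": "workflow_run.status_running", "workflow_run_id": "wrun_a"},
]
print(runs_still_idle(events))  # {'wrun_b'}
```

A non-empty result is only a hint, because a run could be idle for a reason other than an interrupt.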

### Change the budget

Update the session with a new `max_list_cost` (java, php: `maxListCost`; csharp, go: `MaxListCost`). The new value can be higher or lower than the current cap, but it must be strictly greater than the session’s consumed list cost; otherwise the update is rejected with a 400 error: `budget.max_list_cost must be greater than the session's consumed list cost`. Because the consumed cost usually sits [a fraction past the old cap](https://platform.claude.com/docs/en/managed-agents/budgets#when-a-session-reaches-its-budget) when the session pauses, base the new value on the session’s reported `usage.list_cost` (java, php: `usage.listCost`; csharp, go: `Usage.ListCost`), not on the old `max_list_cost` (java, php: `maxListCost`; csharp, go: `MaxListCost`). Set it a cent or more above that figure: the reported value is rounded and can sit a fraction below the exact consumed cost the check uses.

<CodeGroup>
  ```bash cURL
  curl -sS --fail-with-body "https://api.anthropic.com/v1/sessions/$SESSION_ID" \
    -H "x-api-key: $ANTHROPIC_API_KEY" \
    -H "anthropic-version: 2026-10-21" \
    -H "anthropic-beta: managed-agents-2026-04-01" \
    -H "content-type: application/json" \
    -d '{
      "budget": {
        "type": "limit",
        "max_list_cost": {"amount": "500", "currency": "USD"}
      }
    }'
  ```

  ```bash CLI
  ant beta:sessions update \
    --session-id "$SESSION_ID" \
    --budget '{type: limit, max_list_cost: {amount: "500", currency: USD}}'
  ```

  ```python Python
  updated_session = client.beta.sessions.update(
      session.id,
      budget={
          "type": "limit",
          "max_list_cost": {"amount": "500", "currency": "USD"},
      },
  )
  print(updated_session.budget.max_list_cost.amount)  # 500
  ```

  ```typescript TypeScript
  const updatedSession = await client.beta.sessions.update(session.id, {
    budget: {
      type: "limit",
      max_list_cost: { amount: "500", currency: "USD" }
    }
  });
  console.log(updatedSession.budget?.max_list_cost.amount); // 500
  ```

  ```csharp C#
  var updatedSession = await client.Beta.Sessions.Update(session.ID, new()
  {
      Budget = new()
      {
          MaxListCost = new() { Amount = "500", Currency = BetaCurrency.Usd },
      },
  });
  Console.WriteLine(updatedSession.Budget?.MaxListCost.Amount);  // 500
  ```

  ```go Go
  updatedSession, err := client.Beta.Sessions.Update(ctx, session.ID, anthropic.BetaSessionUpdateParams{
  	Budget: anthropic.BetaManagedAgentsBudgetLimitParam{
  		MaxListCost: anthropic.BetaMonetaryAmountParam{
  			Amount:   "500",
  			Currency: anthropic.BetaCurrencyUsd,
  		},
  	},
  })
  if err != nil {
  	panic(err)
  }
  fmt.Println(updatedSession.Budget.MaxListCost.Amount) // 500
  ```

  ```java Java
  var updatedSession = client.beta().sessions().update(session.id(), SessionUpdateParams.builder()
      .budget(BetaManagedAgentsBudgetLimit.builder()
          .maxListCost(BetaMonetaryAmount.builder()
              .amount("500")
              .currency(BetaCurrency.USD)
              .build())
          .build())
      .build());
  IO.println(updatedSession.budget().orElseThrow().maxListCost().amount());  // 500
  ```

  ```php PHP
  $updatedSession = $client->beta->sessions->update(
      $session->id,
      budget: [
          'type' => 'limit',
          'max_list_cost' => ['amount' => '500', 'currency' => 'USD'],
      ],
  );
  echo "{$updatedSession->budget->maxListCost->amount}\n"; // 500
  ```

  ```ruby Ruby
  updated_session = client.beta.sessions.update(
    session.id,
    budget: {
      type: "limit",
      max_list_cost: {amount: "500", currency: "USD"}
    }
  )
  puts updated_session.budget.max_list_cost.amount # 500
  ```

  ```rust Rust
  let max_list_cost = BetaMonetaryAmount::builder()
      .amount("500")
      .currency(BetaCurrency::Usd)
      .build();
  let params = SessionUpdateParams::new(&session.id)
      .budget(BetaManagedAgentsBudget::limit(max_list_cost));
  let updated_session = client.beta().sessions().update(params).await?;
  if let Some(BetaManagedAgentsBudget::Limit(budget)) = &updated_session.budget {
      println!("{}", budget.max_list_cost.amount); // 500
  }
  ```
</CodeGroup>
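
These examples hard-code the new amount. To derive it from the session's spend instead, add headroom to the reported list cost. A minimal sketch, assuming you have already read the reported figure as a string of cents; `raised_budget` is a hypothetical helper.

```python
def raised_budget(reported_cents: str, headroom_cents: int) -> dict:
    """Hypothetical helper: a budget above the reported list cost."""
    # The exact cost can be up to half a cent above the reported figure,
    # so at least one cent of headroom is needed to clear the check.
    if headroom_cents < 1:
        raise ValueError("headroom must be at least one cent")
    amount = int(reported_cents) + headroom_cents
    return {
        "type": "limit",
        "max_list_cost": {"amount": str(amount), "currency": "USD"},
    }


# A session capped at "50" that paused at "53", given one more dollar.
print(raised_budget("53", 100)["max_list_cost"]["amount"])  # 153
```

One cent of headroom only clears the validation, so the session would likely pause again soon; size the headroom to the work that remains.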

### Remove the budget

Pass `"budget": null` (python: `budget=None`; typescript: `budget: null`; ruby: `budget: nil`; go: `Budget: param.NullStruct[anthropic.BetaManagedAgentsBudgetLimitParam]()`; java: `.budget(Optional.empty())`; csharp: `Budget = null`; php: `requestOptions: ['extraBodyParams' => ['budget' => null]]`; cli: `--budget null`; rust: `.budget(Nullable::Null)`) to remove the cap entirely. The work that the budget paused resumes, and the resulting `session.updated` event carries `budget` (csharp, go: `Budget`) set to `null`.

<CodeGroup>
  ```bash cURL
  curl -sS --fail-with-body "https://api.anthropic.com/v1/sessions/$SESSION_ID" \
    -H "x-api-key: $ANTHROPIC_API_KEY" \
    -H "anthropic-version: 2026-10-21" \
    -H "anthropic-beta: managed-agents-2026-04-01" \
    -H "content-type: application/json" \
    -d '{"budget": null}'
  ```

  ```bash CLI
  ant beta:sessions update --session-id "$SESSION_ID" --budget null
  ```

  ```python Python
  unbudgeted_session = client.beta.sessions.update(session.id, budget=None)
  print(unbudgeted_session.budget)  # None
  ```

  ```typescript TypeScript
  const unbudgetedSession = await client.beta.sessions.update(session.id, { budget: null });
  console.log(unbudgetedSession.budget); // null
  ```

  ```csharp C#
  // Assigning null sends an explicit null; leaving Budget unset would omit the field.
  var unbudgetedSession = await client.Beta.Sessions.Update(session.ID, new() { Budget = null });
  Console.WriteLine(unbudgetedSession.Budget is null);  // True: the session no longer has a budget
  ```

  ```go Go
  // A zero-value Budget is omitted from the request; param.NullStruct (from
  // github.com/anthropics/anthropic-sdk-go/v2/packages/param) sends an explicit null.
  unbudgetedSession, err := client.Beta.Sessions.Update(ctx, session.ID, anthropic.BetaSessionUpdateParams{
  	Budget: param.NullStruct[anthropic.BetaManagedAgentsBudgetLimitParam](),
  })
  if err != nil {
  	panic(err)
  }
  fmt.Println(unbudgetedSession.JSON.Budget.Valid()) // false: the session no longer has a budget
  ```

  ```java Java
  // An empty Optional sends an explicit null; leaving budget unset would omit the field.
  var unbudgetedSession = client.beta().sessions().update(session.id(), SessionUpdateParams.builder()
      .budget(Optional.empty())
      .build());
  IO.println(unbudgetedSession.budget().isPresent());  // false: the session no longer has a budget
  ```

  ```php PHP
  // update(budget: null) omits the field, so send the explicit null as an extra body parameter.
  $unbudgetedSession = $client->beta->sessions->update(
      $session->id,
      requestOptions: ['extraBodyParams' => ['budget' => null]],
  );
  echo json_encode($unbudgetedSession->budget), "\n"; // null
  ```

  ```ruby Ruby
  unbudgeted_session = client.beta.sessions.update(session.id, budget: nil)
  p unbudgeted_session.budget # nil
  ```

  ```rust Rust
  let params = SessionUpdateParams::new(&session.id).budget(Nullable::Null);
  let unbudgeted_session = client.beta().sessions().update(params).await?;
  println!("{:?}", unbudgeted_session.budget); // None
  ```
</CodeGroup>

<Warning>
  Removing a session’s budget is one-way: a session whose budget has been removed cannot be given a new one. To keep a cap on the session, change the budget instead.
</Warning>
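
Omitting the field, sending `null`, and sending a new cap are three different updates. The sketch below models those rules locally and is not the platform's implementation. `apply_budget_update` and `OMITTED` are hypothetical names, and omitting the budget preserves the current cap.

```python
from typing import Optional

OMITTED = object()  # Hypothetical sentinel: the request has no budget field.


def apply_budget_update(
    current_cap: Optional[int], consumed: float, new_cap=OMITTED
) -> Optional[int]:
    """Hypothetical model of a session update; values are in cents."""
    if new_cap is OMITTED:
        return current_cap  # The cap is left unchanged.
    if new_cap is None:
        return None  # An explicit null removes the cap.
    if current_cap is None:
        raise ValueError("a budget can't be added or re-added")
    if new_cap <= consumed:
        raise ValueError("the new cap must exceed the consumed list cost")
    return new_cap


cap = apply_budget_update(50, consumed=53, new_cap=500)
print(cap)  # 500
cap = apply_budget_update(cap, consumed=53, new_cap=None)
print(cap)  # None
```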

## Monitor spend

The session object carries its `budget` (csharp, go: `Budget`) and a `usage` (csharp, go: `Usage`) object with the tracked spend:

* `usage.list_cost` (java, php: `usage.listCost`; csharp, go: `Usage.ListCost`) is the session’s consumed list cost.
* `usage.active_seconds` (java, php: `usage.activeSeconds`; csharp, go: `Usage.ActiveSeconds`) is the running time its runtime cost is priced on.

On a session paused at `budget_reached`, expect `usage.list_cost` (java, php: `usage.listCost`; csharp, go: `Usage.ListCost`) to read at or a fraction past `max_list_cost` (java, php: `maxListCost`; csharp, go: `MaxListCost`): the [request that crossed the cap](https://platform.claude.com/docs/en/managed-agents/budgets#when-a-session-reaches-its-budget) completed before the pause.

Session-level `active_seconds` (java, php: `activeSeconds`; csharp, go: `ActiveSeconds`) counts overlapping activity from concurrent threads once. Thread retrieval responses carry the same two fields on the thread’s own `usage` (csharp, go: `Usage`), priced for each thread. Per-thread figures are rounded independently and exclude the session’s running-time cost, so they don’t sum exactly to the session’s `list_cost` (java, php: `listCost`; csharp, go: `ListCost`); the session figure is the one the budget is enforced against.
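
Counting overlap once amounts to taking the length of the union of the threads' active periods. The following sketch illustrates that with a standard interval merge; the intervals are made-up values, `union_seconds` is a hypothetical helper, and the platform may compute the figure differently.

```python
def union_seconds(intervals: list) -> int:
    """Hypothetical helper: total time covered by (start, stop) intervals."""
    total = 0
    covered_until = float("-inf")
    for start, stop in sorted(intervals):
        # Skip the part already counted for an earlier interval.
        start = max(start, covered_until)
        if stop > start:
            total += stop - start
            covered_until = stop
    return total


# Illustrative thread activity, in seconds; the first two overlap by 30.
activity = [(0, 60), (30, 90), (120, 150)]
print(sum(stop - start for start, stop in activity))  # 150
print(union_seconds(activity))  # 120
```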

The `session.usage` event is a snapshot of the session’s cumulative usage and tracked list cost. It carries:

* The session’s token totals
* `list_cost` (java, php: `listCost`; csharp, go: `ListCost`)
* `active_seconds` (java, php: `activeSeconds`; csharp, go: `ActiveSeconds`)
* `server_tool_use` (java, php: `serverToolUse`; csharp, go: `ServerToolUse`) request counts:
  * `web_search_requests` (java, php: `webSearchRequests`; csharp, go: `WebSearchRequests`), priced into list cost per request
  * `web_fetch_requests` (java, php: `webFetchRequests`; csharp, go: `WebFetchRequests`), which reads `0` because web fetch requests carry no per-request charge and aren’t metered
* The session’s `budget` (csharp, go: `Budget`), if the session has one

The event appears in the events list and the session stream. The session emits one immediately before it goes idle, whatever the stop reason, so a session that reaches its budget always emits one immediately before the budget-reached idle event.
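
Because the event carries both the list cost and the budget, you can estimate the remaining headroom from it. A minimal sketch, assuming you extract the reported list cost as a string of cents and that the event's budget has the same shape as the one you send; `remaining_cents` is a hypothetical helper.

```python
from typing import Optional


def remaining_cents(list_cost_cents: str, budget: Optional[dict]) -> Optional[int]:
    """Hypothetical helper: approximate cents left, or None with no budget."""
    if budget is None:
        return None
    # Assumption: the budget mirrors the request shape.
    cap = int(budget["max_list_cost"]["amount"])
    # Negative when the final request carried the total past the cap.
    return cap - int(list_cost_cents)


budget = {"type": "limit", "max_list_cost": {"amount": "50", "currency": "USD"}}
print(remaining_cents("38", budget))  # 12
print(remaining_cents("53", budget))  # -3
```

The result is approximate because the reported cost is rounded, so rely on the session's stop reason to tell whether it paused at the cap.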

To read usage from the stream and the session object, see [Track usage](https://platform.claude.com/docs/en/managed-agents/session-observability#track-usage).

## Budgets in multiagent sessions

A [multiagent](https://platform.claude.com/docs/en/managed-agents/multiagent-orchestration) session has a single budget shared across all of its threads; there are no per-thread caps. Each thread’s consumption is priced at the list rates of the model that served it, and threads pause independently once the shared cap is reached: one thread can pause at `budget_reached` while another completes its in-flight request. [Advisor](https://platform.claude.com/docs/en/managed-agents/multiagent-orchestration#give-the-session-an-advisor) consultations count against the same budget, priced at the advisor model’s rates.

A pending request for action takes precedence over the cap: a session with one thread waiting on `requires_action` and another paused at `budget_reached` reports `requires_action` at the session level. The pending request still needs an answer, and answering it is a [settle event](https://platform.claude.com/docs/en/managed-agents/budgets#events-accepted-at-the-cap) that the budget doesn’t block.
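
The precedence between the two stop reasons can be sketched as follows. This covers only the cases described on this page; `expected_session_reason` is a hypothetical helper, and returning `None` for everything else is a placeholder rather than platform behavior.

```python
from typing import Optional


def expected_session_reason(thread_reasons: list, at_cap: bool) -> Optional[str]:
    """Hypothetical model of the session-level stop reason."""
    if "requires_action" in thread_reasons:
        return "requires_action"  # Takes precedence over the cap.
    if at_cap:
        # Applies even if a thread reported end_turn on its final request.
        return "budget_reached"
    return None  # Placeholder: other cases aren't modeled here.


print(expected_session_reason(["budget_reached", "requires_action"], True))  # requires_action
print(expected_session_reason(["budget_reached", "end_turn"], True))  # budget_reached
```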

## Budgets on deployments

A [deployment](https://platform.claude.com/docs/en/managed-agents/scheduled-deployments) accepts the same `budget` object when you create or update it:

```json
{
  "budget": {
    "type": "limit",
    "max_list_cost": { "amount": "2000", "currency": "USD" }
  }
}
```

The cap is copied onto each session the deployment starts, so it bounds each run separately rather than the deployment’s cumulative spend. A change to the deployment’s budget applies to sessions the deployment starts afterward, not to sessions already running. Unlike a session’s budget, a deployment’s budget can be cleared with `"budget": null` (python: `budget=None`; typescript: `budget: null`; ruby: `budget: nil`; go: `Budget: param.NullStruct[anthropic.BetaManagedAgentsBudgetLimitParam]()`; java: `.budget(Optional.empty())`; csharp: `Budget = null`; php: `requestOptions: ['extraBodyParams' => ['budget' => null]]`; cli: `--budget null`; rust: `.budget(Nullable::Null)`) and set again later. See [Set a budget on each run](https://platform.claude.com/docs/en/managed-agents/scheduled-deployments#set-a-budget-on-each-run).
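
The copy-at-start behavior can be modeled in a few lines. This is an illustrative sketch: `start_session` is a hypothetical stand-in for a deployment run, and the dictionaries keep only the `budget` field.

```python
import copy


def limit(cents: str) -> dict:
    """Build a budget object from a string of cents."""
    return {"type": "limit", "max_list_cost": {"amount": cents, "currency": "USD"}}


def start_session(deployment: dict) -> dict:
    """Hypothetical stand-in: a new session gets its own copy of the cap."""
    return {"budget": copy.deepcopy(deployment["budget"])}


deployment = {"budget": limit("2000")}
first = start_session(deployment)

deployment["budget"] = limit("500")  # Affects only sessions started later.
second = start_session(deployment)

caps = [int(s["budget"]["max_list_cost"]["amount"]) for s in (first, second)]
print(caps, sum(caps))  # [2000, 500] 2500
```

The caps add up across runs, so 30 runs at `"2000"` could together reach about $600 USD in list cost, plus any margin past each cap.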

## Models without a list price

A budget can only track consumption the platform can price. Creating a budgeted session is rejected with a 400 error if any of the following uses a model with no public list price:

* The session’s agent
* Any agent listed in the `predefined_agents` (java, php: `predefinedAgents`; csharp, go: `PredefinedAgents`) list of `subagents` (csharp, go: `Subagents`) or `workflows` (csharp, go: `Workflows`)
* The advisor set in the agent’s [multiagent configuration](https://platform.claude.com/docs/en/managed-agents/multiagent-orchestration)

The error states that no list price is available for the model.
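
If you keep your own list of models known to have a public list price, you could run a similar check before creating the session. A minimal sketch: `unpriced_models`, the role labels, and the model names are all hypothetical, and maintaining the priced set is left to your application.

```python
def unpriced_models(models_by_role: dict, priced: set) -> dict:
    """Hypothetical helper: roles whose model has no known list price."""
    return {
        role: model for role, model in models_by_role.items() if model not in priced
    }


# Assumption: placeholder model names, collected from the session's agent,
# its predefined agents, and its advisor.
priced = {"model-a", "model-b"}
models_by_role = {
    "agent": "model-a",
    "predefined_agent": "model-b",
    "advisor": "model-c",
}
print(unpriced_models(models_by_role, priced))  # {'advisor': 'model-c'}
```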

If a budgeted session’s usage later includes a model with no list price, the budget can no longer measure the session’s spend: the session can pause with a `stop_reason` (java, php: `stopReason`; csharp, go: `StopReason`) of `budget_reached`, and requests to change the budget are rejected. Remove the budget to resume the session.

## Error reference

Budget-related requests are rejected in the following cases:

| Condition | Status |
| ----- | ----- |
| A work-starting event (for example, `user.message`) is sent while the session is at or over its budget; the error names the [accepted settle events](https://platform.claude.com/docs/en/managed-agents/budgets#events-accepted-at-the-cap) | 400 |
| The budget is set to a value at or below the session’s consumed list cost | 400 |
| A budget is added to a session created without one, or re-added after removal | 400 |
| `amount` (csharp, go: `Amount`) is not a whole number of cents (for example, `"25.00"`), is zero or negative, or `currency` (csharp, go: `Currency`) is not `USD` | 400 |
| A request to create a budgeted session references a model with [no public list price](https://platform.claude.com/docs/en/managed-agents/budgets#models-without-a-list-price) | 400 |

<Note>
  Session budgets are hard caps in US dollars (written in cents) on a single session, enforced by the platform. They are distinct from the Messages API’s [task budgets](https://platform.claude.com/docs/en/build-with-claude/task-budgets), which are advisory, token-denominated budgets the model uses to self-regulate within one agentic loop.
</Note>

## Availability

Session budgets are in beta on every model.

### API support

* **[Messages API](https://platform.claude.com/docs/en/build-with-claude/working-with-messages)**: Not available. Use [Task budgets](https://platform.claude.com/docs/en/build-with-claude/task-budgets) instead.

#### Claude API, [Claude Platform on AWS](https://platform.claude.com/docs/en/build-with-claude/claude-platform-on-aws), [Claude Models on Google Cloud (Anthropic managed)](https://platform.claude.com/docs/en/build-with-claude/claude-models-on-google-cloud/anthropic-managed)

| API | Status | Models |
| ----- | ----- | ----- |
| [Managed Agents](https://platform.claude.com/docs/en/managed-agents/overview) | Beta | [All models](https://platform.claude.com/docs/en/models/overview) |

### Required beta headers

[Beta headers overview](https://platform.claude.com/docs/en/api/beta-headers)

Beta headers allow you to access experimental features and new model capabilities before they become part of the standard API.

* `managed-agents-2026-04-01`

### Data handling

[Data handling overview](https://platform.claude.com/docs/en/manage-claude/api-and-data-retention#feature-eligibility)

| Item | Zero data retention | HIPAA |
| ----- | ----- | ----- |
| Status | Not eligible | Not eligible |
| Details | Not eligible for ZDR, except for self-hosted Managed Agents under Legacy ZDR. Sessions are stateful resources; transcripts persist until you delete them. [Learn more](https://platform.claude.com/docs/en/managed-agents/self-hosted-data-and-access#how-long-data-is-kept) | Not eligible for HIPAA. Applies to all Managed Agents sub-features. |

Applicable endpoints:

* `/v1/agents`
* `/v1/sessions`
* `/v1/environments`