---
title: Session operations
url: https://platform.claude.com/docs/en/managed-agents/session-operations
description: Retrieve, list, update, archive, and delete Claude Managed Agents sessions.
featureMetadata:
  topic:
    title: Managed Agents
    url: https://platform.claude.com/docs/en/managed-agents/overview
  status: beta
  betaHeader: managed-agents-2026-04-01
  zdr:
    eligibility: not-eligible
    note: Not eligible for ZDR, except for self-hosted Managed Agents under Legacy ZDR. Sessions are stateful resources; transcripts persist until you delete them.
  supportedModels:
    - claude-fable-5-2
    - claude-mythos-5-2
    - claude-fable-5-1
    - claude-mythos-5-1
    - claude-fable-5
    - claude-mythos-5
    - claude-mythos-preview
    - claude-opus-5-6
    - claude-opus-5-5
    - claude-opus-5
    - claude-sonnet-5-6
    - claude-sonnet-5-5
    - claude-sonnet-5
    - claude-haiku-5-5
    - claude-haiku-4-5-20251001
    - claude-opus-4-8
    - claude-opus-4-7
    - claude-opus-4-6
    - claude-sonnet-4-6
    - claude-opus-4-5-20251101
  supportedPlatforms:
    Claude API: beta
    Amazon Bedrock: beta
    Claude Platform on AWS: beta
    Claude Models on Google Cloud (Anthropic managed): beta
---

Use these operations to retrieve, list, update, archive, or delete existing sessions. To create a session and send it work, see [Start a session](https://platform.claude.com/docs/en/managed-agents/sessions).

## Session statuses

Sessions progress through these statuses. See [Start a session](https://platform.claude.com/docs/en/managed-agents/sessions) for the session lifecycle.

| Status | Description |
| ----- | ----- |
| `idle` | Agent is waiting for input, including user messages or tool confirmations. Sessions created without `initial_events` (java, php: `initialEvents`; csharp, go: `InitialEvents`) start in `idle`. A session can be `idle` while a [workflow run](https://platform.claude.com/docs/en/managed-agents/workflow-runs#while-a-run-is-open) is still open, so `idle` alone doesn’t mean that the work is done. See [Know when the work is done](https://platform.claude.com/docs/en/managed-agents/workflow-runs#know-when-the-work-is-done). |
| `running` | Agent is actively executing. |
| `rescheduling` | Session hit a transient error and is retrying automatically. |
| `terminated` | Session has ended, either because of an unrecoverable error or because it was archived. A session that completes its work goes `idle`, not `terminated`. |
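
One way to act on these statuses is to map each one to a next step. This is a minimal sketch, not part of the SDK: the `next_step` helper and its return values are hypothetical, and it assumes that you track the number of open workflow runs yourself and pass it as `open_runs`.

```python
def next_step(status: str, open_runs: int = 0) -> str:
    """Suggest what a client should do next (hypothetical helper).

    Assumption: `open_runs` is a count of open workflow runs that you track.
    """
    if status in ("running", "rescheduling"):
        # The agent is executing, or the session is retrying on its own.
        return "wait"
    if status == "terminated":
        # The session hit an unrecoverable error or was archived.
        return "stop"
    if status == "idle":
        # `idle` alone doesn't mean the work is done while a run is open.
        return "check_runs" if open_runs > 0 else "send_input"
    raise ValueError(f"Unknown session status: {status}")


print(next_step("idle", open_runs=1))  # check_runs
```

Here, `send_input` covers an `idle` session with no open runs, for example when the agent finished its work, or when it’s waiting for a message or tool confirmation.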

## Updating the agent configuration

You can update a session’s `agent.tools` (csharp, go: `Agent.Tools`) and `agent.mcp_servers` (java, php: `agent.mcpServers`; csharp: `Agent.McpServers`; go: `Agent.MCPServers`) mid-session without creating a new agent version. This includes permission policies and per-tool web settings such as [domain filters](https://platform.claude.com/docs/en/managed-agents/tools-web-restrictions#change-the-lists-mid-session). Updates are session-local and do not apply to the underlying agent. Updated `allowed_domains` (java, php: `allowedDomains`; csharp, go: `AllowedDomains`) and `blocked_domains` (java, php: `blockedDomains`; csharp, go: `BlockedDomains`) apply for the rest of the session.

Only the agent’s `tools` (csharp, go: `Tools`) and `mcp_servers` (java, php: `mcpServers`; csharp: `McpServers`; go: `MCPServers`) can change after a session is created. To run a session with `model` (csharp, go: `Model`), `system` (csharp, go: `System`; ruby: `system_`), or `skills` (csharp, go: `Skills`) values other than the agent’s, use [agent configuration overrides](https://platform.claude.com/docs/en/managed-agents/sessions#override-agent-configuration-for-a-session) when you create the session.

The agent’s model configuration, including its [`inference_geo`](https://platform.claude.com/docs/en/manage-claude/data-residency) pin, can’t change mid-session. Set the pin when you save the agent, or set or clear it for a single session with a `model` (csharp, go: `Model`) override when you create that session.

The agent’s configured `system` (csharp, go: `System`; ruby: `system_`) field is fixed for the session’s lifetime. On models that support it, you can still append system-level guidance mid-session by sending a [`system.message` event](https://platform.claude.com/docs/en/managed-agents/events-and-streaming#send-system-messages).
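
If you build update payloads dynamically, a client-side check can catch fields that are fixed for the session before you send the request. This is a minimal sketch with a hypothetical `check_agent_update` helper; it assumes that the payload is a plain dictionary that uses the API’s snake_case field names.

```python
# The only agent fields that can change after a session is created.
MUTABLE_AGENT_FIELDS = {"tools", "mcp_servers"}


def check_agent_update(agent: dict) -> dict:
    """Reject fields that can't change mid-session (hypothetical helper)."""
    fixed = sorted(set(agent) - MUTABLE_AGENT_FIELDS)
    if fixed:
        raise ValueError(f"Can't change mid-session: {', '.join(fixed)}")
    return agent


# Passes: only `tools` is present.
check_agent_update({"tools": [{"type": "agent_toolset_20260401"}]})
```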

A `tools` (csharp, go: `Tools`) or `mcp_servers` (java, php: `mcpServers`; csharp: `McpServers`; go: `MCPServers`) update is a full replacement: the array you provide becomes the new value, so any entry you leave out of it is removed. To preserve existing entries, `GET` the session, modify the array, and `POST` it back.
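
The modify step can be sketched as a function that adds one MCP server while keeping every existing entry. The `add_mcp_server` helper is hypothetical, and the sketch assumes that `agent` is the session’s `agent` object, parsed from the `GET` response as a plain dictionary.

```python
import json


def add_mcp_server(agent: dict, name: str, url: str) -> dict:
    """Build an update body that keeps existing entries (hypothetical helper).

    Assumption: `agent` is the `agent` object from the GET response.
    """
    # Keep other servers, and replace any existing server with the same name.
    servers = [s for s in agent.get("mcp_servers") or [] if s.get("name") != name]
    servers.append({"type": "url", "name": name, "url": url})

    # Copy the existing tools, and add a toolset for the server if it's missing.
    tools = list(agent.get("tools") or [])
    has_toolset = any(
        t.get("type") == "mcp_toolset" and t.get("mcp_server_name") == name
        for t in tools
    )
    if not has_toolset:
        tools.append({"type": "mcp_toolset", "mcp_server_name": name})

    # Both arrays are sent in full because each one replaces the old value.
    return {"agent": {"tools": tools, "mcp_servers": servers}}


current = {"tools": [{"type": "agent_toolset_20260401"}], "mcp_servers": []}
body = add_mcp_server(current, "linear", "https://mcp.linear.app/sse")
print(json.dumps(body, indent=2))
```

Because the helper matches entries by name, calling it twice with the same arguments doesn’t add duplicate entries.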

The session must be `idle` to update the agent. To update the agent while the session is running, send a [`user.interrupt` event](https://platform.claude.com/docs/en/managed-agents/events-and-streaming#interrupt-the-agent) by itself and wait for the session to become `idle`.

A session with async tools can stay `running` while the agent is only waiting. If you interrupt it to update the agent, you end the work that the agent is waiting for. See [how an interrupt works with async tools](https://platform.claude.com/docs/en/managed-agents/async-tools-manage#interrupt-the-agent).

If a [workflow run](https://platform.claude.com/docs/en/managed-agents/workflow-runs#while-a-run-is-open) is open, whether it’s running or paused, the update returns a 400 error, even when the session is `idle`. An interrupt doesn’t end a run, so the update still fails after you interrupt the session. Send a `user.message` that [asks the agent to stop its runs](https://platform.claude.com/docs/en/managed-agents/workflow-runs#interrupt-a-session-with-runs-open), or wait until every run has ended.

<CodeGroup>
  ```bash cURL
  curl -sS --fail-with-body "https://api.anthropic.com/v1/sessions/$SESSION_ID" \
    -H "x-api-key: $ANTHROPIC_API_KEY" \
    -H "anthropic-version: 2026-10-21" \
    -H "anthropic-beta: managed-agents-2026-04-01" \
    -H "content-type: application/json" \
    -d '{
      "agent": {
        "tools": [
          {"type": "agent_toolset_20260401"},
          {"type": "mcp_toolset", "mcp_server_name": "linear"}
        ],
        "mcp_servers": [
          {"type": "url", "name": "linear", "url": "https://mcp.linear.app/sse"}
        ]
      }
    }'
  ```

  ```bash CLI
  ant beta:sessions update --session-id "$SESSION_ID" <<'YAML'
  agent:
    tools:
      - type: agent_toolset_20260401
      - type: mcp_toolset
        mcp_server_name: linear
    mcp_servers:
      - type: url
        name: linear
        url: https://mcp.linear.app/sse
  YAML
  ```

  ```python Python
  client.beta.sessions.update(
      session.id,
      agent={
          "tools": [
              {"type": "agent_toolset_20260401"},
              {"type": "mcp_toolset", "mcp_server_name": "linear"},
          ],
          "mcp_servers": [
              {"type": "url", "name": "linear", "url": "https://mcp.linear.app/sse"}
          ],
      },
  )
  ```

  ```typescript TypeScript
  await client.beta.sessions.update(session.id, {
    agent: {
      tools: [
        { type: "agent_toolset_20260401" },
        { type: "mcp_toolset", mcp_server_name: "linear" }
      ],
      mcp_servers: [{ type: "url", name: "linear", url: "https://mcp.linear.app/sse" }]
    }
  });
  ```

  ```csharp C#
  await client.Beta.Sessions.Update(session.ID, new()
  {
      Agent = new()
      {
          Tools =
          [
              new BetaManagedAgentsAgentToolset20260401Params(),
              new BetaManagedAgentsMcpToolsetParams { McpServerName = "linear" },
          ],
          McpServers =
          [
              new()
              {
                  Name = "linear",
                  Url = "https://mcp.linear.app/sse",
              },
          ],
      },
  });
  ```

  ```go Go
  _, err = client.Beta.Sessions.Update(ctx, session.ID, anthropic.BetaSessionUpdateParams{
  	Agent: anthropic.BetaManagedAgentsSessionAgentUpdateParam{
  		Tools: []anthropic.BetaManagedAgentsSessionAgentUpdateToolUnionParam{
  			{
  				OfAgentToolset20260401: &anthropic.BetaManagedAgentsAgentToolset20260401Params{},
  			},
  			{
  				OfMCPToolset: &anthropic.BetaManagedAgentsMCPToolsetParams{
  					MCPServerName: "linear",
  				},
  			},
  		},
  		MCPServers: []anthropic.BetaManagedAgentsURLMCPServerParams{
  			{
  				Name: "linear",
  				URL:  "https://mcp.linear.app/sse",
  			},
  		},
  	},
  })
  if err != nil {
  	panic(err)
  }
  ```

  ```java Java
  client.beta().sessions().update(
      session.id(),
      SessionUpdateParams.builder()
          .agent(BetaManagedAgentsSessionAgentUpdate.builder()
              .addTool(BetaManagedAgentsAgentToolset20260401Params.builder().build())
              .addTool(BetaManagedAgentsMcpToolsetParams.builder()
                  .mcpServerName("linear")
                  .build())
              .addMcpServer(BetaManagedAgentsUrlMcpServerParams.builder()
                  .name("linear")
                  .url("https://mcp.linear.app/sse")
                  .build())
              .build())
          .build()
  );
  ```

  ```php PHP
  $client->beta->sessions->update(
      $session->id,
      agent: BetaManagedAgentsSessionAgentUpdate::with(
          tools: [
              BetaManagedAgentsAgentToolset20260401Params::with(),
              BetaManagedAgentsMCPToolsetParams::with(mcpServerName: 'linear'),
          ],
          mcpServers: [
              BetaManagedAgentsURLMCPServerParams::with(
                  name: 'linear',
                  url: 'https://mcp.linear.app/sse',
              ),
          ],
      ),
  );
  ```

  ```ruby Ruby
  client.beta.sessions.update(
    session.id,
    agent: {
      tools: [
        {type: :agent_toolset_20260401},
        {type: :mcp_toolset, mcp_server_name: "linear"}
      ],
      mcp_servers: [
        {type: :url, name: "linear", url: "https://mcp.linear.app/sse"}
      ]
    }
  )
  ```

  ```rust Rust
  let linear = BetaManagedAgentsUrlMcpServerParams::builder()
      .name("linear")
      .url("https://mcp.linear.app/sse")
      .build();
  let update = BetaManagedAgentsSessionAgentUpdate::new()
      .add_tool(BetaManagedAgentsAgentToolParams::agent_toolset_20260401())
      .add_tool(BetaManagedAgentsAgentToolParams::mcp_toolset("linear"))
      .add_mcp_server(linear);
  let params = SessionUpdateParams::new(&session.id).agent(update);
  client.beta().sessions().update(params).await?;
  ```
</CodeGroup>
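
The interrupt, wait, and update sequence might look like the following sketch. The `update_when_idle` helper, its timing defaults, and the `send_interrupt` callable are hypothetical: you supply `send_interrupt`, which is assumed to send a `user.interrupt` event by itself. The sketch also assumes that no workflow run is open.

```python
import time


def update_when_idle(client, session_id, agent, send_interrupt,
                     timeout_s=60.0, poll_s=1.0):
    """Interrupt if needed, wait for `idle`, then update (hypothetical helper).

    Assumptions: `send_interrupt(session_id)` sends a lone `user.interrupt`
    event, and no workflow run is open.
    """
    status = client.beta.sessions.retrieve(session_id).status
    if status == "running":
        # This also ends any async tool work that the agent is waiting for.
        send_interrupt(session_id)

    deadline = time.monotonic() + timeout_s
    while status != "idle":
        if status == "terminated":
            raise RuntimeError(f"Session {session_id} has ended")
        if time.monotonic() >= deadline:
            raise TimeoutError(f"Session {session_id} is still {status}")
        time.sleep(poll_s)
        status = client.beta.sessions.retrieve(session_id).status

    return client.beta.sessions.update(session_id, agent=agent)
```

The deadline keeps the loop from polling forever if the session never returns to `idle`.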

## Updating the session budget

A session [created with a budget](https://platform.claude.com/docs/en/managed-agents/sessions#set-a-session-budget) accepts two kinds of budget update: replacing the cap with a new `max_list_cost` (java, php: `maxListCost`; csharp, go: `MaxListCost`), and removing it by passing `"budget": null` (python: `budget=None`; typescript: `budget: null`; ruby: `budget: nil`; go: `Budget: param.NullStruct[anthropic.BetaManagedAgentsBudgetLimitParam]()`; java: `.budget(Optional.empty())`; csharp: `Budget = null`; php: `requestOptions: ['extraBodyParams' => ['budget' => null]]`; cli: `--budget null`; rust: `.budget(Nullable::Null)`). Both automatically resume work that paused when the session reached its cap.

A replacement cap can be higher or lower than the current one, but it must be strictly greater than the session’s consumed list cost. Removal is one-way: a non-null `budget` (csharp, go: `Budget`) is accepted only on a session that currently has one. You therefore can’t re-add a removed budget or add one to a session created without it.

See [Session budgets](https://platform.claude.com/docs/en/managed-agents/budgets#resume-a-session-at-its-budget) for request examples, the error behaviors, and what counts toward list cost.
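
These rules can be sketched as a client-side check that runs before you send the update. The `classify_budget_update` helper and its parameters are hypothetical, and the sketch assumes that you already know the session’s consumed list cost and express it in the same unit as the cap.

```python
from decimal import Decimal
from typing import Optional


def classify_budget_update(has_budget: bool, consumed: Decimal,
                           new_cap: Optional[Decimal]) -> str:
    """Check a budget update against the rules (hypothetical helper).

    Assumption: `consumed` and `new_cap` use the same unit.
    """
    if new_cap is None:
        # A null budget removes the cap, and it can't be added back later.
        return "remove"
    if not has_budget:
        raise ValueError("Only a session that has a budget accepts a new cap")
    if new_cap <= consumed:
        raise ValueError("The new cap must be greater than the consumed list cost")
    # The current cap isn't checked: a replacement can be higher or lower.
    return "replace"


print(classify_budget_update(True, Decimal("4.20"), Decimal("5.00")))  # replace
```

A running session keeps consuming list cost, so a cap that passes this check can still be rejected by the time the request arrives.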

## Retrieving a session

<CodeGroup>
  ```bash cURL
  curl -fsSL "https://api.anthropic.com/v1/sessions/$SESSION_ID" \
    -H "x-api-key: $ANTHROPIC_API_KEY" \
    -H "anthropic-version: 2026-10-21" \
    -H "anthropic-beta: managed-agents-2026-04-01"
  ```

  ```bash CLI
  ant beta:sessions retrieve --session-id "$SESSION_ID"
  ```

  ```python Python
  retrieved = client.beta.sessions.retrieve(session.id)
  print(f"Status: {retrieved.status}")
  ```

  ```typescript TypeScript
  const retrieved = await client.beta.sessions.retrieve(session.id);
  console.log(`Status: ${retrieved.status}`);
  ```

  ```csharp C#
  var retrieved = await client.Beta.Sessions.Retrieve(session.ID);
  Console.WriteLine($"Status: {retrieved.Status.Raw()}");
  ```

  ```go Go
  retrieved, err := client.Beta.Sessions.Get(ctx, session.ID, anthropic.BetaSessionGetParams{})
  if err != nil {
  	panic(err)
  }
  fmt.Printf("Status: %s\n", retrieved.Status)
  ```

  ```java Java
  var retrieved = client.beta().sessions().retrieve(session.id());
  IO.println("Status: " + retrieved.status());
  ```

  ```php PHP
  $retrieved = $client->beta->sessions->retrieve($session->id);
  echo "Status: {$retrieved->status}\n";
  ```

  ```ruby Ruby
  retrieved = client.beta.sessions.retrieve(session.id)
  puts "Status: #{retrieved.status}"
  ```

  ```rust Rust
  let retrieved = client.beta().sessions().retrieve(&session.id).await?;
  println!("Status: {}", retrieved.status);
  ```
</CodeGroup>

## Listing sessions

Results from `GET /v1/sessions` are paginated. Use the `limit` query parameter to control the page size. Each response includes a `next_page` cursor; pass it as the `page` parameter on the next request to fetch the following page. `next_page` is `null` when there are no more results.

To go back a page, pass `prev_page` as the `page` parameter. `prev_page` is `null` when you’re on the first page.

The `order` query parameter sets the sort direction of the results, `asc` or `desc` by creation time; the default is `desc` (newest first). A `page` cursor is opaque and encodes the `order` of the request that produced it. Reusing a cursor with a different `order` returns a 400 error, as does changing a `created_at` filter so that it excludes the cursor’s position. Other query parameters, including the remaining filters and `limit`, can change between paginated requests. For the pagination fields shared across list endpoints, see [Pagination](https://platform.claude.com/docs/en/api/overview#pagination).

The following examples set `limit` to 1 and assume that the agent has at least two sessions; with fewer, `next_page` is already `null` on the first page.

<CodeGroup>
  ```bash cURL
  curl -sS --fail-with-body \
    "https://api.anthropic.com/v1/sessions?agent_id=$AGENT_ID&limit=1" \
    -H "x-api-key: $ANTHROPIC_API_KEY" \
    -H "anthropic-version: 2026-10-21" \
    -H "anthropic-beta: managed-agents-2026-04-01"
  # Pass next_page back as the page query parameter to fetch the next page,
  # or prev_page to go back.
  ```

  ```bash CLI
  # --format raw returns one page envelope with its prev_page and next_page
  # cursors. The default output auto-paginates and emits only the sessions.
  ant beta:sessions list --agent-id "$AGENT_ID" --limit 1 --format raw
  # Pass next_page back as --page to fetch the next page, or prev_page to go back.
  ```

  ```python Python
  # Set `limit` low so the results span more than one page.
  first_page = client.beta.sessions.list(limit=1, agent_id=agent.id)
  # `prev_page` is None on the first page; `next_page` is None on the last.
  print(f"prev_page: {first_page.prev_page}")
  print(f"next_page: {first_page.next_page}")

  # Pass `next_page` back as `page` to fetch the next page.
  second_page = client.beta.sessions.list(
      limit=1, agent_id=agent.id, page=first_page.next_page
  )
  for listed_session in second_page.data:
      print(f"{listed_session.id}: {listed_session.status}")

  # Pass `prev_page` back as `page` to return to the previous page.
  previous_page = client.beta.sessions.list(
      limit=1, agent_id=agent.id, page=second_page.prev_page
  )
  for listed_session in previous_page.data:
      print(f"{listed_session.id}: {listed_session.status}")
  # For forward-only iteration, the page object is also directly iterable.
  ```

  ```typescript TypeScript
  const firstPage = await client.beta.sessions.list({ limit: 1, agent_id: agent.id });
  // prev_page is null on the first page; next_page is set when more sessions exist.
  console.log(`prev_page: ${firstPage.prev_page}`);
  console.log(`next_page: ${firstPage.next_page}`);

  // Pass next_page as the `page` cursor to fetch the second page.
  const secondPage = await client.beta.sessions.list({
    limit: 1,
    agent_id: agent.id,
    page: firstPage.next_page
  });
  for (const listedSession of secondPage.data) {
    console.log(`Page 2 has ${listedSession.id}: ${listedSession.status}`);
  }

  // Pass the second page's prev_page cursor to step back to the first page.
  const previousPage = await client.beta.sessions.list({
    limit: 1,
    agent_id: agent.id,
    page: secondPage.prev_page
  });
  for (const listedSession of previousPage.data) {
    console.log(`Back on page 1: ${listedSession.id} is ${listedSession.status}`);
  }
  // For forward-only iteration, the page object is also directly iterable.
  ```

  ```csharp C#
  // The SessionListPage that `List` returns exposes the items but not the
  // pagination cursors. To read `prev_page` / `next_page`, deserialize the raw
  // response into SessionListPageResponse instead.
  using var page1Response = await client.Beta.Sessions.WithRawResponse.List(
      new SessionListParams { Limit = 1, AgentID = agent.ID }
  );
  var page1 = await page1Response.Deserialize<SessionListPageResponse>();
  Console.WriteLine($"prev_page: {page1.PrevPage ?? "null"}");
  Console.WriteLine($"next_page: {page1.NextPage ?? "null"}");

  // Advance: pass `next_page` from page 1 as the `page` cursor.
  using var page2Response = await client.Beta.Sessions.WithRawResponse.List(
      new SessionListParams { Limit = 1, AgentID = agent.ID, Page = page1.NextPage }
  );
  var page2 = await page2Response.Deserialize<SessionListPageResponse>();
  foreach (var listedSession in page2.Data ?? [])
  {
      Console.WriteLine($"Page 2: {listedSession.ID}: {listedSession.Status.Raw()}");
  }

  // Go back: pass `prev_page` from page 2 as the same `page` cursor.
  using var previousPageResponse = await client.Beta.Sessions.WithRawResponse.List(
      new SessionListParams { Limit = 1, AgentID = agent.ID, Page = page2.PrevPage }
  );
  var previousPage = await previousPageResponse.Deserialize<SessionListPageResponse>();
  foreach (var listedSession in previousPage.Data ?? [])
  {
      Console.WriteLine($"Back to page 1: {listedSession.ID}: {listedSession.Status.Raw()}");
  }
  // For forward-only iteration, (await client.Beta.Sessions.List(...)).Paginate() returns an IAsyncEnumerable that auto-follows next_page.
  ```

  ```go Go
  // Page 1: prev_page is empty because nothing precedes the first page.
  firstPage, err := client.Beta.Sessions.List(ctx, anthropic.BetaSessionListParams{
  	AgentID: anthropic.String(agent.ID),
  	Limit:   anthropic.Int(1),
  })
  if err != nil {
  	panic(err)
  }
  fmt.Printf("Page 1 prev_page: %q\n", firstPage.PrevPage)
  fmt.Printf("Page 1 next_page: %q\n", firstPage.NextPage)

  // Advance: pass next_page as the Page cursor to fetch page 2.
  secondPage, err := client.Beta.Sessions.List(ctx, anthropic.BetaSessionListParams{
  	AgentID: anthropic.String(agent.ID),
  	Limit:   anthropic.Int(1),
  	Page:    anthropic.String(firstPage.NextPage),
  })
  if err != nil {
  	panic(err)
  }
  for _, listedSession := range secondPage.Data {
  	fmt.Printf("Page 2: %s: %s\n", listedSession.ID, listedSession.Status)
  }

  // Go back: page 2's prev_page is the cursor for the page before it.
  previousPage, err := client.Beta.Sessions.List(ctx, anthropic.BetaSessionListParams{
  	AgentID: anthropic.String(agent.ID),
  	Limit:   anthropic.Int(1),
  	Page:    anthropic.String(secondPage.PrevPage),
  })
  if err != nil {
  	panic(err)
  }
  for _, listedSession := range previousPage.Data {
  	fmt.Printf("Back to page 1: %s: %s\n", listedSession.ID, listedSession.Status)
  }
  // For forward-only iteration, use ListAutoPaging to auto-follow next_page.
  ```

  ```java Java
  var params = SessionListParams.builder()
      .agentId(agent.id())
      .limit(1)
      .build();
  var firstPage = client.beta().sessions().list(params);
  for (var listedSession : firstPage.data()) {
      IO.println(listedSession.id() + ": " + listedSession.status());
  }
  // prev_page is an empty Optional on the first page; next_page points to page 2.
  IO.println("prev_page: " + firstPage.response().prevPage());
  IO.println("next_page: " + firstPage.response().nextPage());

  // Advance by passing next_page as the page cursor.
  var nextCursor = firstPage.response().nextPage().orElseThrow();
  var secondPage = client.beta().sessions().list(params.toBuilder()
      .page(nextCursor)
      .build());

  // Go back by passing prev_page as the same page cursor.
  var prevCursor = secondPage.response().prevPage().orElseThrow();
  var previousPage = client.beta().sessions().list(params.toBuilder()
      .page(prevCursor)
      .build());
  // Back on the first page, so prev_page is empty again.
  IO.println("prev_page: " + previousPage.response().prevPage());
  // For forward-only iteration, page.autoPager() returns an Iterable that auto-follows next_page.
  ```

  ```php PHP
  // Page 1: prevPage is null because nothing precedes the first page.
  $firstPage = $client->beta->sessions->list(agentID: $agent->id, limit: 1);
  echo 'Page 1 prev_page: ' . ($firstPage->prevPage ?? 'null') . "\n";
  echo 'Page 1 next_page: ' . ($firstPage->nextPage ?? 'null') . "\n";

  // Advance: pass nextPage back as the `page` cursor to fetch page 2.
  $secondPage = $client->beta->sessions->list(
      agentID: $agent->id,
      limit: 1,
      page: $firstPage->nextPage,
  );
  foreach ($secondPage->getItems() as $listedSession) {
      echo "Page 2: {$listedSession->id}: {$listedSession->status}\n";
  }

  // Go back: page 2's prevPage is the cursor for the page before it.
  $previousPage = $client->beta->sessions->list(
      agentID: $agent->id,
      limit: 1,
      page: $secondPage->prevPage,
  );
  foreach ($previousPage->getItems() as $listedSession) {
      echo "Back to page 1: {$listedSession->id}: {$listedSession->status}\n";
  }
  // For forward-only iteration, $page->pagingEachItem() yields every session across pages.
  ```

  ```ruby Ruby
  first_page = client.beta.sessions.list(agent_id: agent.id, limit: 1)
  first_page.data.each do |listed_session|
    puts "#{listed_session.id}: #{listed_session.status}"
  end

  # `prev_page` is nil on the first page. The next-page cursor is exposed as
  # `next_page_` (trailing underscore) because plain `next_page` is the helper
  # method that fetches the next page object for you.
  puts "prev_page: #{first_page.prev_page.inspect}"
  puts "next_page: #{first_page.next_page_.inspect}"

  # Pass either cursor back as `page` to move through the list in both directions.
  second_page = client.beta.sessions.list(
    agent_id: agent.id,
    limit: 1,
    page: first_page.next_page_
  )
  back_to_first = client.beta.sessions.list(
    agent_id: agent.id,
    limit: 1,
    page: second_page.prev_page
  )
  back_to_first.data.each do |listed_session|
    puts "#{listed_session.id}: #{listed_session.status}"
  end
  # For forward-only iteration, page.auto_paging_each auto-follows next_page.
  ```

  ```rust Rust
  let sessions = client.beta().sessions();

  // Set `limit` low so the results span more than one page.
  let params = SessionListParams::new().limit(1).agent_id(&agent.id);
  let first_page = sessions.list(&params).await?;
  // `prev_cursor()` is None on the first page; `next_cursor()` is None on the last.
  println!("prev_page: {:?}", first_page.prev_cursor());
  println!("next_page: {:?}", first_page.next_cursor());

  // Pass `next_cursor()` back as `page` to fetch the next page.
  if let Some(cursor) = first_page.next_cursor() {
      let second_page = sessions.list(params.clone().page(cursor)).await?;
      for listed_session in &second_page.data {
          println!("{}: {}", listed_session.id, listed_session.status);
      }

      // Pass `prev_cursor()` back as `page` to return to the previous page.
      if let Some(cursor) = second_page.prev_cursor() {
          let previous_page = sessions.list(params.page(cursor)).await?;
          for listed_session in &previous_page.data {
              println!("{}: {}", listed_session.id, listed_session.status);
          }
      }
  }
  ```
</CodeGroup>
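
If you call the endpoint without an SDK pager, forward iteration could look like this sketch. The `iter_sessions` helper and its default `limit` are hypothetical, and you supply `fetch_page`, which is assumed to send `GET /v1/sessions` with the given query parameters and return the parsed JSON envelope with `data` and `next_page` fields.

```python
from typing import Callable, Iterator


def iter_sessions(fetch_page: Callable[[dict], dict], order: str = "desc",
                  limit: int = 20, **filters: str) -> Iterator[dict]:
    """Yield every session by following `next_page` (hypothetical helper).

    Assumption: `fetch_page(params)` returns the parsed response envelope.
    """
    # `order` stays the same on every request because the cursor encodes it.
    params = {**filters, "order": order, "limit": limit}
    while True:
        page = fetch_page(params)
        yield from page["data"]
        cursor = page["next_page"]
        if cursor is None:
            # No more results.
            return
        # Treat the cursor as opaque and pass it back unchanged.
        params = {**params, "page": cursor}
```

Pass filters as keyword arguments, for example `iter_sessions(fetch_page, agent_id=agent_id)`.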

## Archiving a session

Archive a session to prevent new events from being sent while preserving its history. A `running` session cannot be archived; to archive one, send a [`user.interrupt` event](https://platform.claude.com/docs/en/managed-agents/events-and-streaming#interrupt-the-agent) by itself and wait for the session to become `idle`.

If a [workflow run](https://platform.claude.com/docs/en/managed-agents/workflow-runs#while-a-run-is-open) is open, archiving might return a 400 error, even when the session is `idle`, or it might succeed and end the run. Before you archive, send a `user.message` that [asks the agent to stop its runs](https://platform.claude.com/docs/en/managed-agents/workflow-runs#interrupt-a-session-with-runs-open), or wait until each run has ended. Then archive the session once it’s `idle`.

<CodeGroup>
  ```bash cURL
  curl -fsSL -X POST "https://api.anthropic.com/v1/sessions/$SESSION_ID/archive" \
    -H "x-api-key: $ANTHROPIC_API_KEY" \
    -H "anthropic-version: 2026-10-21" \
    -H "anthropic-beta: managed-agents-2026-04-01"
  ```

  ```bash CLI
  ant beta:sessions archive --session-id "$SESSION_ID"
  ```

  ```python Python
  client.beta.sessions.archive(session.id)
  ```

  ```typescript TypeScript
  await client.beta.sessions.archive(session.id);
  ```

  ```csharp C#
  await client.Beta.Sessions.Archive(session.ID);
  ```

  ```go Go
  _, err = client.Beta.Sessions.Archive(ctx, session.ID, anthropic.BetaSessionArchiveParams{})
  if err != nil {
  	panic(err)
  }
  ```

  ```java Java
  client.beta().sessions().archive(session.id());
  ```

  ```php PHP
  $client->beta->sessions->archive($session->id);
  ```

  ```ruby Ruby
  client.beta.sessions.archive(session.id)
  ```

  ```rust Rust
  client.beta().sessions().archive(&session.id).await?;
  ```
</CodeGroup>
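
To avoid archiving while a workflow run is open, you could wait for both conditions first, as in this sketch. The `archive_when_settled` helper and its timing defaults are hypothetical, and so are the three callables you supply: `open_runs` is assumed to return the number of open runs, `ask_to_stop_runs` to send the `user.message` that asks the agent to stop them, and `send_interrupt` to send a `user.interrupt` event by itself.

```python
import time


def archive_when_settled(client, session_id, open_runs, ask_to_stop_runs,
                         send_interrupt, timeout_s=120.0, poll_s=2.0):
    """Archive once the session is idle with no open runs (hypothetical helper).

    Assumption: the three callables each take the session ID.
    """
    sessions = client.beta.sessions
    if open_runs(session_id) > 0:
        # An interrupt doesn't end a run, so ask the agent to stop its runs.
        ask_to_stop_runs(session_id)
    elif sessions.retrieve(session_id).status == "running":
        send_interrupt(session_id)

    deadline = time.monotonic() + timeout_s
    while True:
        status = sessions.retrieve(session_id).status
        if status == "terminated":
            raise RuntimeError(f"Session {session_id} has already ended")
        # Both conditions must hold: `idle` alone allows an open run.
        if status == "idle" and open_runs(session_id) == 0:
            return sessions.archive(session_id)
        if time.monotonic() >= deadline:
            raise TimeoutError(f"Session {session_id} didn't settle in time")
        time.sleep(poll_s)
```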

## Deleting a session

Deleting a session permanently removes the session’s record, events, and associated sandbox. A `running` session cannot be deleted; to delete one, send a [`user.interrupt` event](https://platform.claude.com/docs/en/managed-agents/events-and-streaming#interrupt-the-agent) by itself and wait for the session to become `idle`.

If a [workflow run](https://platform.claude.com/docs/en/managed-agents/workflow-runs#while-a-run-is-open) is open, deleting might return a 400 error, even when the session is `idle`, or it might succeed. If the delete succeeds, no `workflow_run` event reports the end of the session’s runs. Before you delete, send a `user.message` that [asks the agent to stop its runs](https://platform.claude.com/docs/en/managed-agents/workflow-runs#interrupt-a-session-with-runs-open), or wait until each run has ended. Then delete the session once it’s `idle`.

Memory stores, vaults, skills, environments, and agents are independent resources and are not affected by session deletion. Files you uploaded through the Files API are also unaffected, but files the session itself produced are scoped to it and are permanently deleted along with its filesystem. Download anything you need to keep before deleting the session. After the session goes `idle`, an output file written at the end of the last turn can take a few seconds to appear in the [session’s file list](https://platform.claude.com/docs/en/managed-agents/files#listing-and-downloading-session-files), so first check that the files you expect are listed.

<CodeGroup>
  ```bash cURL
  curl -fsSL -X DELETE "https://api.anthropic.com/v1/sessions/$SESSION_ID" \
    -H "x-api-key: $ANTHROPIC_API_KEY" \
    -H "anthropic-version: 2026-10-21" \
    -H "anthropic-beta: managed-agents-2026-04-01"
  ```

  ```bash CLI
  ant beta:sessions delete --session-id "$SESSION_ID"
  ```

  ```python Python
  client.beta.sessions.delete(session.id)
  ```

  ```typescript TypeScript
  await client.beta.sessions.delete(session.id);
  ```

  ```csharp C#
  await client.Beta.Sessions.Delete(session.ID);
  ```

  ```go Go
  _, err = client.Beta.Sessions.Delete(ctx, session.ID, anthropic.BetaSessionDeleteParams{})
  if err != nil {
  	panic(err)
  }
  ```

  ```java Java
  client.beta().sessions().delete(session.id());
  ```

  ```php PHP
  $client->beta->sessions->delete($session->id);
  ```

  ```ruby Ruby
  client.beta.sessions.delete(session.id)
  ```

  ```rust Rust
  client.beta().sessions().delete(&session.id).await?;
  ```
</CodeGroup>
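
Because output files can appear late and are deleted with the session, a cleanup routine might wait for them, download them, and only then delete. In this sketch, the `download_then_delete` helper, its timing defaults, and the two callables you supply are hypothetical: `list_files` is assumed to return the names of the session’s files, and `download` to save one of them. It also assumes that the session is `idle` with no open workflow runs.

```python
import time


def download_then_delete(client, session_id, expected, list_files, download,
                         timeout_s=30.0, poll_s=1.0):
    """Save expected output files, then delete (hypothetical helper).

    Assumptions: `list_files(session_id)` returns file names,
    `download(session_id, name)` saves one file, and the session is idle.
    """
    deadline = time.monotonic() + timeout_s
    while True:
        missing = set(expected) - set(list_files(session_id))
        if not missing:
            break
        if time.monotonic() >= deadline:
            # Keep the session so that late files aren't lost.
            raise TimeoutError(f"Files not listed yet: {sorted(missing)}")
        time.sleep(poll_s)

    for name in sorted(expected):
        # If a download raises an error, the delete below never runs.
        download(session_id, name)

    return client.beta.sessions.delete(session_id)
```

The delete call comes last so that any failure leaves the session and its files intact.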