---
title: Start a session
url: https://platform.claude.com/docs/en/managed-agents/sessions
description: Create a session to run your agent and start work on tasks.
featureMetadata:
  topic:
    title: Managed Agents
    url: https://platform.claude.com/docs/en/managed-agents/overview
  status: beta
  betaHeader: managed-agents-2026-04-01
  zdr:
    eligibility: not-eligible
    note: Not eligible for ZDR, except for self-hosted Managed Agents under Legacy ZDR. Sessions are stateful resources; transcripts persist until you delete them.
  supportedModels:
    - claude-fable-5-2
    - claude-mythos-5-2
    - claude-fable-5-1
    - claude-mythos-5-1
    - claude-fable-5
    - claude-mythos-5
    - claude-mythos-preview
    - claude-opus-5-6
    - claude-opus-5-5
    - claude-opus-5
    - claude-sonnet-5-6
    - claude-sonnet-5-5
    - claude-sonnet-5
    - claude-haiku-5-5
    - claude-haiku-4-5-20251001
    - claude-opus-4-8
    - claude-opus-4-7
    - claude-opus-4-6
    - claude-sonnet-4-6
    - claude-opus-4-5-20251101
  supportedPlatforms:
    Claude API: beta
    Amazon Bedrock: beta
    Claude Platform on AWS: beta
    Claude Models on Google Cloud (Anthropic managed): beta
---

A session is an agent instance within an environment. Each session references an [agent](https://platform.claude.com/docs/en/managed-agents/agent-setup) and an [environment](https://platform.claude.com/docs/en/managed-agents/environments) (both created separately), and maintains conversation history across multiple interactions. Sessions follow a two-step lifecycle: first [create the session](https://platform.claude.com/docs/en/managed-agents/sessions#creating-a-session), then [send a user event](https://platform.claude.com/docs/en/managed-agents/sessions#starting-the-session) to start work. You can also collapse both steps into one call with [`initial_events` (java, php: `initialEvents`; csharp, go: `InitialEvents`)](https://platform.claude.com/docs/en/managed-agents/sessions#seed-the-session-with-initial-events).

On Amazon Bedrock, most of this page’s samples need changes and some sections don’t apply, so read [Claude Managed Agents for Amazon Bedrock](https://platform.claude.com/docs/en/managed-agents/amazon-bedrock#what-differs-from-the-other-guides) first.

## Creating a session

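A session requires an agent ID, passed as `agent` (csharp, go: `Agent`), and an environment ID, passed as `environment_id` (java: `environmentId`; php: `environmentID`; csharp, go: `EnvironmentID`). Agents are versioned resources; passing the agent ID as a string creates the session with the latest agent version.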

<CodeGroup>
  ```bash cURL
  curl -fsSL https://api.anthropic.com/v1/sessions \
    -H "x-api-key: $ANTHROPIC_API_KEY" \
    -H "anthropic-version: 2026-10-21" \
    -H "anthropic-beta: managed-agents-2026-04-01" \
    -H "content-type: application/json" \
    -d '{
      "agent": "'"$AGENT_ID"'",
      "environment_id": "'"$ENVIRONMENT_ID"'"
    }'
  ```

  ```bash CLI
  ant beta:sessions create --agent "$AGENT_ID" --environment-id "$ENVIRONMENT_ID"
  ```

  ```python Python
  session = client.beta.sessions.create(
      agent=agent.id,
      environment_id=environment.id,
  )
  ```

  ```typescript TypeScript
  const session = await client.beta.sessions.create({
    agent: agent.id,
    environment_id: environment.id
  });
  ```

  ```csharp C#
  var session = await client.Beta.Sessions.Create(new()
  {
      Agent = agent.ID,
      EnvironmentID = environment.ID,
  });
  ```

  ```go Go
  session, err := client.Beta.Sessions.New(ctx, anthropic.BetaSessionNewParams{
  	Agent: anthropic.BetaSessionNewParamsAgentUnion{
  		OfString: anthropic.String(agent.ID),
  	},
  	EnvironmentID: environment.ID,
  })
  if err != nil {
  	panic(err)
  }
  ```

  ```java Java
  var session = client.beta().sessions().create(SessionCreateParams.builder()
      .agent(agent.id())
      .environmentId(environment.id())
      .build());
  ```

  ```php PHP
  $session = $client->beta->sessions->create(
      agent: $agent->id,
      environmentID: $environment->id,
  );
  ```

  ```ruby Ruby
  session = client.beta.sessions.create(
    agent: agent.id,
    environment_id: environment.id
  )
  ```

  ```rust Rust
  let params = SessionCreateParams::builder()
      .agent(&agent.id)
      .environment_id(&environment.id)
      .build();
  let session = client.beta().sessions().create(params).await?;
  ```
</CodeGroup>

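To pin a session to a specific agent version, pass `agent` (csharp, go: `Agent`) as an object with `type: "agent"`, the agent’s `id` (csharp, go: `ID`), and a `version` (csharp, go: `Version`). Pinning lets you control exactly which version runs and roll out new versions in stages.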

<CodeGroup>
  ```bash cURL
  curl -fsSL https://api.anthropic.com/v1/sessions \
    -H "x-api-key: $ANTHROPIC_API_KEY" \
    -H "anthropic-version: 2026-10-21" \
    -H "anthropic-beta: managed-agents-2026-04-01" \
    -H "content-type: application/json" \
    -d '{
      "agent": {"type": "agent", "id": "'"$AGENT_ID"'", "version": 1},
      "environment_id": "'"$ENVIRONMENT_ID"'"
    }'
  ```

  ```bash CLI
  ant beta:sessions create <<YAML
  agent:
    type: agent
    id: $AGENT_ID
    version: 1
  environment_id: $ENVIRONMENT_ID
  YAML
  ```

  ```python Python
  pinned_session = client.beta.sessions.create(
      agent={"type": "agent", "id": agent.id, "version": 1},
      environment_id=environment.id,
  )
  ```

  ```typescript TypeScript
  const pinnedSession = await client.beta.sessions.create({
    agent: { type: "agent", id: agent.id, version: 1 },
    environment_id: environment.id
  });
  ```

  ```csharp C#
  var pinnedSession = await client.Beta.Sessions.Create(new()
  {
      Agent = new BetaManagedAgentsAgentParams
      {
          ID = agent.ID,
          Version = 1,
      },
      EnvironmentID = environment.ID,
  });
  ```

  ```go Go
  pinnedSession, err := client.Beta.Sessions.New(ctx, anthropic.BetaSessionNewParams{
  	Agent: anthropic.BetaSessionNewParamsAgentUnion{
  		OfBetaManagedAgentsAgent: &anthropic.BetaManagedAgentsAgentParams{
  			ID:      agent.ID,
  			Version: anthropic.Int(1),
  		},
  	},
  	EnvironmentID: environment.ID,
  })
  if err != nil {
  	panic(err)
  }
  ```

  ```java Java
  var pinnedSession = client.beta().sessions().create(SessionCreateParams.builder()
      .agent(BetaManagedAgentsAgentParams.builder()
          .id(agent.id())
          .version(1)
          .build())
      .environmentId(environment.id())
      .build());
  ```

  ```php PHP
  $pinnedSession = $client->beta->sessions->create(
      agent: ['type' => 'agent', 'id' => $agent->id, 'version' => 1],
      environmentID: $environment->id,
  );
  ```

  ```ruby Ruby
  pinned_session = client.beta.sessions.create(
    agent: {type: :agent, id: agent.id, version: 1},
    environment_id: environment.id
  )
  ```

  ```rust Rust
  let params = SessionCreateParams::builder()
      .agent(BetaManagedAgentsAgentParams::new(&agent.id).version(1))
      .environment_id(&environment.id)
      .build();
  let pinned_session = client.beta().sessions().create(params).await?;
  ```
</CodeGroup>
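
One way to stage a rollout with pinned versions is to choose the version per caller before creating the session. The following is a minimal sketch, assuming you have a stable key for each caller (such as a user ID). The `pinned_agent` helper, its parameters, the hash-bucket scheme, and the sample IDs are hypothetical and not part of the API; only the shape of the returned object comes from this page.

```python
import hashlib


def pinned_agent(agent_id, rollout_key, stable, candidate, percent):
    """Hypothetical helper: build a pinned-version `agent` object for one caller."""
    # Hash the key into a bucket from 0 to 99, so a caller always lands in the same bucket.
    digest = hashlib.sha256(rollout_key.encode("utf-8")).digest()
    bucket = int.from_bytes(digest[:4], "big") % 100
    # Roughly `percent` percent of callers get the candidate version.
    version = candidate if bucket < percent else stable
    return {"type": "agent", "id": agent_id, "version": version}


# Placeholder IDs; pass the result as `agent=` when you create the session.
agent_param = pinned_agent("AGENT_ID", "user-42", stable=1, candidate=2, percent=10)
```

Because the bucket depends only on the key, raising `percent` moves more callers to the candidate version without moving any back.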

### Seed the session with initial events

You can create a session and start its work in one call. `initial_events` (java, php: `initialEvents`; csharp, go: `InitialEvents`) is an optional array of up to 50 [events](https://platform.claude.com/docs/en/managed-agents/reference#event-types) that are sent to the session at creation and processed in order. It supports `user.message` and [`user.define_outcome`](https://platform.claude.com/docs/en/managed-agents/define-outcomes) events. A non-empty list starts the agent loop in the same call: the session is created directly in the `running` status, with no further request.

The following example creates a session with a single `user.message` in `initial_events` (java, php: `initialEvents`; csharp, go: `InitialEvents`):

<CodeGroup>
  ```bash cURL
  curl -fsSL https://api.anthropic.com/v1/sessions \
    -H "x-api-key: $ANTHROPIC_API_KEY" \
    -H "anthropic-version: 2026-10-21" \
    -H "anthropic-beta: managed-agents-2026-04-01" \
    -H "content-type: application/json" \
    -d '{
      "agent": "'"$AGENT_ID"'",
      "environment_id": "'"$ENVIRONMENT_ID"'",
      "initial_events": [
        {
          "type": "user.message",
          "content": [{"type": "text", "text": "List the files in the working directory."}]
        }
      ]
    }'
  ```

  ```bash CLI
  ant beta:sessions create <<YAML
  agent: $AGENT_ID
  environment_id: $ENVIRONMENT_ID
  initial_events:
    - type: user.message
      content:
        - type: text
          text: List the files in the working directory.
  YAML
  ```

  ```python Python
  seeded_session = client.beta.sessions.create(
      agent=agent.id,
      environment_id=environment.id,
      initial_events=[
          {
              "type": "user.message",
              "content": [
                  {"type": "text", "text": "List the files in the working directory."}
              ],
          },
      ],
  )
  # initial_events are not echoed on the create response; read them back
  # from the session's event list.
  for event in client.beta.sessions.events.list(seeded_session.id):
      if event.type == "user.message":
          for block in event.content:
              if block.type == "text":
                  print(f"Seeded event: {block.text}")
  ```

  ```typescript TypeScript
  const seededSession = await client.beta.sessions.create({
    agent: agent.id,
    environment_id: environment.id,
    initial_events: [
      {
        type: "user.message",
        content: [{ type: "text", text: "List the files in the working directory." }]
      }
    ]
  });

  // initial_events are not echoed on the create response; list the session's
  // events to read the seeded message back.
  for await (const event of client.beta.sessions.events.list(seededSession.id)) {
    if (event.type === "user.message") {
      for (const block of event.content) {
        if (block.type === "text") {
          console.log(`Seeded event: ${block.text}`);
        }
      }
    }
  }
  ```

  ```csharp C#
  var seededSession = await client.Beta.Sessions.Create(new()
  {
      Agent = agent.ID,
      EnvironmentID = environment.ID,
      InitialEvents =
      [
          new BetaManagedAgentsUserMessageEventParams
          {
              Content =
              [
                  new BetaManagedAgentsTextBlock
                  {
                      Text = "List the files in the working directory.",
                  },
              ],
          },
      ],
  });
  // initial_events are not echoed on the create response; read them back
  // from the session's event list.
  var seededEvents = await client.Beta.Sessions.Events.List(seededSession.ID);
  await foreach (var sessionEvent in seededEvents.Paginate())
  {
      if (sessionEvent.TryPickUserMessage(out var userMessage))
      {
          foreach (var contentBlock in userMessage.Content)
          {
              if (contentBlock.TryPickBetaManagedAgentsTextBlock(out var textBlock))
              {
                  Console.WriteLine($"Seeded event: {textBlock.Text}");
              }
          }
      }
  }
  ```

  ```go Go
  seededSession, err := client.Beta.Sessions.New(ctx, anthropic.BetaSessionNewParams{
  	Agent: anthropic.BetaSessionNewParamsAgentUnion{
  		OfString: anthropic.String(agent.ID),
  	},
  	EnvironmentID: environment.ID,
  	InitialEvents: []anthropic.BetaSessionNewParamsInitialEventUnion{{
  		OfUserMessage: &anthropic.BetaManagedAgentsUserMessageEventParams{
  			Content: []anthropic.BetaManagedAgentsUserMessageEventParamsContentUnion{{
  				OfText: &anthropic.BetaManagedAgentsTextBlockParam{
  					Text: "List the files in the working directory.",
  				},
  			}},
  		},
  	}},
  })
  if err != nil {
  	panic(err)
  }
  // initial_events are not echoed on the create response, so list the
  // session's events to read the seeded user.message back.
  seededEvents, err := client.Beta.Sessions.Events.List(ctx, seededSession.ID, anthropic.BetaSessionEventListParams{})
  if err != nil {
  	panic(err)
  }
  for _, event := range seededEvents.Data {
  	if event.Type != "user.message" {
  		continue
  	}
  	for _, contentBlock := range event.AsUserMessage().Content {
  		if contentBlock.Type == "text" {
  			fmt.Printf("Seeded event: %s\n", contentBlock.AsText().Text)
  		}
  	}
  }
  ```

  ```java Java
  var seededSession = client.beta().sessions().create(SessionCreateParams.builder()
      .agent(agent.id())
      .environmentId(environment.id())
      .addInitialEvent(BetaManagedAgentsUserMessageEventParams.builder()
          .addTextContent("List the files in the working directory.")
          .build())
      .build());
  // initial_events are not echoed on the create response; list the
  // session's events to read the seeded user.message back.
  for (var event : client.beta().sessions().events().list(seededSession.id()).autoPager()) {
      if (event.isUserMessage()) {
          for (var contentBlock : event.asUserMessage().content()) {
              if (contentBlock.isText()) {
                  IO.println("Seeded event: " + contentBlock.asText().text());
              }
          }
      }
  }
  ```

  ```php PHP
  $seededSession = $client->beta->sessions->create(
      agent: $agent->id,
      environmentID: $environment->id,
      initialEvents: [
          [
              'type' => 'user.message',
              'content' => [['type' => 'text', 'text' => 'List the files in the working directory.']],
          ],
      ],
  );

  // initial_events are not echoed on the create response; read them back
  // from the session's event list.
  $seededEvents = $client->beta->sessions->events->list($seededSession->id);
  foreach ($seededEvents->getItems() as $event) {
      if ($event->type === 'user.message') {
          echo "Seeded event: {$event->content[0]->text}\n";
      }
  }
  ```

  ```ruby Ruby
  seeded_session = client.beta.sessions.create(
    agent: agent.id,
    environment_id: environment.id,
    initial_events: [
      {
        type: :"user.message",
        content: [{type: :text, text: "List the files in the working directory."}]
      }
    ]
  )

  # initial_events are not echoed on the create response; read them back from
  # the session's event list.
  client.beta.sessions.events.list(seeded_session.id).auto_paging_each do |event|
    next unless event.type == :"user.message"
    event.content.each do |block|
      puts "Seeded event: #{block.text}" if block.type == :text
    end
  end
  ```

  ```rust Rust
  use anthropic::types::beta::sessions::events::{
      BetaManagedAgentsSessionEvent as Event, BetaManagedAgentsUserContentBlock as Block,
  };

  let task = "List the files in the working directory.";
  let params = SessionCreateParams::builder()
      .agent(&agent.id)
      .environment_id(&environment.id)
      .add_initial_event(BetaManagedAgentsUserMessageEventParams::new(task))
      .build();
  let seeded_session = client.beta().sessions().create(params).await?;

  // initial_events are not echoed on the create response; read them back
  // from the session's event list.
  let events = client.beta().sessions().events();
  let mut history = events.list(&seeded_session.id).auto_pager();
  while let Some(event) = history.try_next().await? {
      if let Event::UserMessage(event) = event {
          for block in event.content {
              if let Block::Text(block) = block {
                  println!("Seeded event: {}", block.text);
              }
          }
      }
  }
  ```
</CodeGroup>

`initial_events` (java, php: `initialEvents`; csharp, go: `InitialEvents`) are not echoed on the create response. To see the seeded message, list the session’s events.

Event types other than `user.message` and `user.define_outcome` are rejected. Events that respond to an agent turn (`user.tool_confirmation`, `user.tool_result`, and `user.custom_tool_result`) aren’t accepted because no agent turn exists yet, and `user.interrupt` isn’t accepted because there is no turn to stop. `system.message` isn’t accepted either, even though `initial_events` (java, php: `initialEvents`; csharp, go: `InitialEvents`) on a scheduled deployment accepts it.

Each event in `initial_events` (java, php: `initialEvents`; csharp, go: `InitialEvents`) is validated and persisted before the create response returns, in list order, with a server-assigned ID, exactly as if you had posted it to the [send events](https://platform.claude.com/docs/en/managed-agents/events-and-streaming#send-events) endpoint immediately after creation. Per-event content rules are also the same as on that endpoint. An empty list is equivalent to omitting the field. Validation is all-or-nothing: if any event fails validation, the whole request is rejected and no session is created.

The create request is rejected in the following cases:

| Condition | Status |
| ----- | ----- |
| More than one `user.define_outcome` event | 400 |
| A `user.define_outcome` event without a `rubric` | 400 |
| More than 100 file-sourced [`document` content blocks](https://platform.claude.com/docs/en/build-with-claude/files#document-blocks) across the whole list | 400 |
| A request body over 32 MB | 413 |

A `user.define_outcome` event in `initial_events` (java, php: `initialEvents`; csharp, go: `InitialEvents`) is accepted under the same conditions as sending one to an existing session; see [Define outcomes](https://platform.claude.com/docs/en/managed-agents/define-outcomes).
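
Because validation is all-or-nothing, it can help to check the list-level limits before you send the request. The following is a minimal sketch of such a check, not a copy of the server’s validation: it ignores per-event content rules. The `preflight` helper is hypothetical. It assumes that a file-sourced `document` block has `source.type` set to `"file"`, and it reads 32 MB as 32,000,000 bytes, the stricter interpretation.

```python
import json

ALLOWED_TYPES = {"user.message", "user.define_outcome"}
MAX_EVENTS = 50
MAX_FILE_DOCUMENTS = 100
MAX_BODY_BYTES = 32_000_000  # assumption: decimal megabytes


def is_file_document(block):
    # Assumption: file-sourced documents carry {"source": {"type": "file", ...}}.
    return block.get("type") == "document" and block.get("source", {}).get("type") == "file"


def preflight(body):
    """Hypothetical helper: list the limits this create request body would break."""
    events = body.get("initial_events") or []  # empty is equivalent to omitted
    problems = []
    if len(events) > MAX_EVENTS:
        problems.append("more than 50 events")
    for event in events:
        if event.get("type") not in ALLOWED_TYPES:
            problems.append(f"unsupported event type: {event.get('type')}")
    outcomes = [e for e in events if e.get("type") == "user.define_outcome"]
    if len(outcomes) > 1:
        problems.append("more than one user.define_outcome")
    if any("rubric" not in e for e in outcomes):
        problems.append("user.define_outcome without a rubric")
    # The document limit applies across the whole list, not per event.
    blocks = [b for e in events for b in e.get("content", [])]
    if sum(is_file_document(b) for b in blocks) > MAX_FILE_DOCUMENTS:
        problems.append("more than 100 file-sourced documents")
    if len(json.dumps(body).encode("utf-8")) > MAX_BODY_BYTES:
        problems.append("request body over 32 MB")
    return problems


print(preflight({"initial_events": [{"type": "user.interrupt"}]}))
# ['unsupported event type: user.interrupt']
```

An empty result only means these limits pass; the API can still reject the request for other reasons.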

### Override agent configuration for a session

You can pass `agent` (csharp, go: `Agent`) in three forms: an agent ID string, a pinned-version object (`type: "agent"`), or an overrides object (`type: "agent_with_overrides"`). The overrides form changes parts of the agent’s configuration for a single session. Use it to try a different model or grant an extra tool in one session without creating a new agent version.

For the overrides form, pass the agent’s `id` (csharp, go: `ID`) and, optionally, a `version` (csharp, go: `Version`); omit the version to use the agent’s latest one. Then include any of `model` (csharp, go: `Model`), `system` (csharp, go: `System`; ruby: `system_`), `tools` (csharp, go: `Tools`), `mcp_servers` (java, php: `mcpServers`; csharp: `McpServers`; go: `MCPServers`), or `skills` (csharp, go: `Skills`) with the values the session should use.
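
The three forms can be compared side by side in a small sketch. The `agent_field` helper and the `AGENT_ID` value are hypothetical; the object shapes come from the samples on this page.

```python
def agent_field(agent_id, version=None, **overrides):
    """Hypothetical helper: build the value to pass as `agent`."""
    if overrides:
        # Overrides form. Keyword arguments keep "omitted" distinct from "set to None".
        field = {"type": "agent_with_overrides", "id": agent_id, **overrides}
        if version is not None:
            field["version"] = version
        return field
    if version is not None:
        # Pinned-version form.
        return {"type": "agent", "id": agent_id, "version": version}
    # ID string form: the latest agent version.
    return agent_id


latest = agent_field("AGENT_ID")
pinned = agent_field("AGENT_ID", version=1)
overridden = agent_field("AGENT_ID", model={"id": "claude-sonnet-5-6"}, system=None)
```

Here `overridden` contains an explicit `system` key set to `None` and no `tools` key, so the request sends `null` for one field and omits the other.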

Each overridable field follows the same three rules:

* **Omit the field:** The session inherits the value from the agent version it references.

* **Set the field to `null`, or to an empty array for list fields:** The session runs with that field cleared. This rule applies without exception to `system` (csharp, go: `System`; ruby: `system_`) and `skills` (csharp, go: `Skills`). Each of the other three fields has an exception:

  * `model` (csharp, go: `Model`) is never clearable. A session always needs a model, so setting `model` (csharp, go: `Model`) to `null` returns a 400 `agent_model_required` error.
  * Clearing `tools` (csharp, go: `Tools`) returns a 400 error when the session’s effective `skills` (csharp, go: `Skills`) is non-empty, because skills require the `read` tool. Otherwise, setting `tools` (csharp, go: `Tools`) to `null` or to an empty array clears the field.
  * Clearing `mcp_servers` (java, php: `mcpServers`; csharp: `McpServers`; go: `MCPServers`) returns a 400 error when the session’s effective `tools` (csharp, go: `Tools`) still contains an `mcp_toolset` that references one of the agent’s servers. To clear the field, also override `tools` (csharp, go: `Tools`) in the same request with a list that leaves out those `mcp_toolset` entries.

* **Set the field to a value:** The value replaces the agent’s value in full. Overrides never merge with the agent’s configuration, so a `tools` (csharp, go: `Tools`) override must list every tool the session should have. Likewise, a `model` (csharp, go: `Model`) override replaces the agent’s `model` (csharp, go: `Model`) object in full, so the agent’s own `effort` (csharp, go: `Effort`) isn’t carried over. To run the session at a specific effort level, set `effort` (csharp, go: `Effort`) inside the override’s `model` (csharp, go: `Model`) object. A level the model doesn’t support returns a 400 error, and a `model` (csharp, go: `Model`) override without `effort` (csharp, go: `Effort`) runs at that model’s default effort level.
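
The three rules and their exceptions can be modeled as a small function. This is an illustrative sketch, not the service’s implementation. The `resolve` helper, the sample configuration, and the `"high"` effort value are hypothetical. A tool entry names its kind in a `type` key, and an `mcp_toolset` names the server it references in `mcp_server_name`.

```python
FIELDS = ("model", "system", "tools", "mcp_servers", "skills")
LIST_FIELDS = {"tools", "mcp_servers", "skills"}


def resolve(agent, overrides):
    """Hypothetical model of the override rules; ValueError stands in for a 400."""
    effective = {}
    for field in FIELDS:
        if field not in overrides:
            effective[field] = agent.get(field)  # omitted: inherit
        elif overrides[field] is None and field in LIST_FIELDS:
            effective[field] = []  # null clears a list field
        else:
            effective[field] = overrides[field]  # replace in full, never merge

    def cleared(field):
        return field in overrides and not effective[field]

    if effective["model"] is None:
        raise ValueError("agent_model_required")
    if cleared("tools") and effective["skills"]:
        raise ValueError("skills require the read tool")
    # An mcp_toolset references a server by name through mcp_server_name.
    tools = effective["tools"] or []
    server_names = {server["name"] for server in agent.get("mcp_servers") or []}
    if cleared("mcp_servers") and any(
        t.get("type") == "mcp_toolset" and t.get("mcp_server_name") in server_names
        for t in tools
    ):
        raise ValueError("mcp_toolset still references a server")
    return effective


# Hypothetical agent configuration.
base = {"model": {"id": "claude-opus-5-6", "effort": "high"}, "system": "Be brief."}
result = resolve(base, {"model": {"id": "claude-sonnet-5-6"}})
print(result["model"], result["system"])
# {'id': 'claude-sonnet-5-6'} Be brief.
```

The agent’s `effort` is gone because the `model` object was replaced, while the omitted `system` field is inherited.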

Overrides apply only to the session you create. They do not modify the agent resource or create a new agent version, so other sessions that reference the same agent are unaffected.

In the response, the `agent` (csharp, go: `Agent`) object reflects the configuration the session runs with after the overrides are applied. Its `id` (csharp, go: `ID`) and `version` (csharp, go: `Version`) still identify the agent and version the overrides are applied to. This lets you trace a session back to its base agent.

The following example starts a session that overrides the model and clears the system prompt:

<CodeGroup>
  ```bash cURL
  curl -fsSL https://api.anthropic.com/v1/sessions \
    -H "x-api-key: $ANTHROPIC_API_KEY" \
    -H "anthropic-version: 2026-10-21" \
    -H "anthropic-beta: managed-agents-2026-04-01" \
    -H "content-type: application/json" \
    -d '{
      "agent": {
        "type": "agent_with_overrides",
        "id": "'"$AGENT_ID"'",
        "model": {"id": "claude-sonnet-5-6"},
        "system": null
      },
      "environment_id": "'"$ENVIRONMENT_ID"'"
    }'
  ```

  ```bash CLI
  ant beta:sessions create <<YAML
  agent:
    type: agent_with_overrides
    id: $AGENT_ID
    model:
      id: claude-sonnet-5-6
    system: null
  environment_id: $ENVIRONMENT_ID
  YAML
  ```

  ```python Python
  override_session = client.beta.sessions.create(
      agent={
          "type": "agent_with_overrides",
          "id": agent.id,
          "model": {"id": "claude-sonnet-5-6"},
          "system": None,  # clear the agent's system prompt for this session
      },
      environment_id=environment.id,
  )
  # The response's agent is the resolved snapshot with the overrides applied.
  print(f"Model: {override_session.agent.model.id}")
  print(f"System: {override_session.agent.system}")
  ```

  ```typescript TypeScript
  const overrideSession = await client.beta.sessions.create({
    agent: {
      type: "agent_with_overrides",
      id: agent.id,
      model: { id: "claude-sonnet-5-6" },
      system: null // clear the agent's system prompt for this session
    },
    environment_id: environment.id
  });
  // The response's agent is the resolved snapshot with the overrides applied.
  console.log(`Model: ${overrideSession.agent.model.id}`);
  console.log(`System: ${overrideSession.agent.system}`);
  ```

  ```csharp C#
  var overrideSession = await client.Beta.Sessions.Create(new()
  {
      Agent = new BetaManagedAgentsAgentWithOverridesParams
      {
          ID = agent.ID,
          Model = new BetaManagedAgentsModelConfigParams
          {
              ID = BetaManagedAgentsModel.ClaudeSonnet5_6,
          },
          System = null, // clear the agent's system prompt for this session
      },
      EnvironmentID = environment.ID,
  });
  // The response's agent is the resolved snapshot with the overrides applied.
  Console.WriteLine($"Model: {overrideSession.Agent.Model.ID.Raw()}");
  Console.WriteLine($"System: {overrideSession.Agent.System ?? "null"}");
  ```

  ```go Go
  overrideSession, err := client.Beta.Sessions.New(ctx, anthropic.BetaSessionNewParams{
  	Agent: anthropic.BetaSessionNewParamsAgentUnion{
  		OfBetaManagedAgentsAgentWithOverrides: &anthropic.BetaManagedAgentsAgentWithOverridesParams{
  			ID: agent.ID,
  			Model: anthropic.BetaManagedAgentsModelConfigParams{
  				ID: anthropic.BetaManagedAgentsModelClaudeSonnet5_6,
  			},
  			// Clear the agent's system prompt for this session.
  			System: param.Null[string](),
  		},
  	},
  	EnvironmentID: environment.ID,
  })
  if err != nil {
  	panic(err)
  }
  // The response's agent is the resolved snapshot with the overrides applied.
  fmt.Printf("Model: %s\n", overrideSession.Agent.Model.ID)
  fmt.Printf("System: %q\n", overrideSession.Agent.System)
  ```

  ```java Java
  var overrideSession = client.beta().sessions().create(SessionCreateParams.builder()
      .agent(BetaManagedAgentsAgentWithOverridesParams.builder()
          .id(agent.id())
          .model(BetaManagedAgentsModelConfigParams.builder()
              .id(BetaManagedAgentsModel.CLAUDE_SONNET_5_6)
              .build())
          .system((String) null) // clear the agent's system prompt for this session
          .build())
      .environmentId(environment.id())
      .build());
  // The response's agent is the resolved snapshot with the overrides applied.
  IO.println("Model: " + overrideSession.agent().model().id());
  IO.println("System: " + overrideSession.agent().system().orElse("null"));
  ```

  ```php PHP
  $overrides = BetaManagedAgentsAgentWithOverridesParams::with(
      id: $agent->id,
      model: ['id' => BetaManagedAgentsModel::CLAUDE_SONNET_5_6],
  );
  // Clear the system prompt for this session. Array access is required here:
  // create() strips nulls from raw arrays and ::with() treats null args as omitted.
  $overrides['system'] = null;

  $overrideSession = $client->beta->sessions->create(
      agent: $overrides,
      environmentID: $environment->id,
  );
  // The response's agent is the resolved snapshot with the overrides applied.
  echo "Model: {$overrideSession->agent->model->id}\n";
  echo 'System: ' . ($overrideSession->agent->system ?? 'null') . "\n";
  ```

  ```ruby Ruby
  # The system prompt override is `system_` (trailing underscore) because plain
  # `system` is Ruby's Kernel#system. Setting it to nil clears the prompt.
  override_session = client.beta.sessions.create(
    agent: Anthropic::Beta::BetaManagedAgentsAgentWithOverridesParams.new(
      type: :agent_with_overrides,
      id: agent.id,
      model: {id: Anthropic::Beta::BetaManagedAgentsModel::CLAUDE_SONNET_5_6},
      system_: nil
    ),
    environment_id: environment.id
  )
  # The response's agent is the resolved snapshot with the overrides applied.
  puts "Model: #{override_session.agent.model.id}"
  puts "System: #{override_session.agent.system_.inspect}"
  ```

  ```rust Rust
  let model =
      BetaManagedAgentsModelConfigParams::new(BetaManagedAgentsModel::ClaudeSonnet5_6);
  let overrides = BetaManagedAgentsAgentWithOverridesParams::new(&agent.id)
      .model(model)
      .system(Nullable::Null); // clear the agent's system prompt for this session
  let params = SessionCreateParams::builder()
      .agent(overrides)
      .environment_id(&environment.id)
      .build();
  let override_session = client.beta().sessions().create(params).await?;

  // The response's agent is the resolved snapshot with the overrides applied.
  println!("Model: {}", override_session.agent.model.id);
  println!("System: {:?}", override_session.agent.system);
  ```
</CodeGroup>

#### Pin the inference geo for a session

Because a `model` (csharp, go: `Model`) override replaces the agent’s `model` (csharp, go: `Model`) object in full, it also sets or clears the model’s [inference geo](https://platform.claude.com/docs/en/manage-claude/data-residency) pin for the session. An override that includes `inference_geo` (java, php: `inferenceGeo`; csharp, go: `InferenceGeo`) pins the geography that serves the session’s model requests. An override that omits it clears the agent’s pin, so the session follows the workspace’s `default_inference_geo`. The overridden value is validated against the workspace’s `allowed_inference_geos` when the session is created.
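
A short sketch makes the easy-to-miss case visible: a `model` override that omits the geo drops the agent’s pin. The `effective_geo` helper is hypothetical, the `"global"` default is a sample value, and the workspace’s allowed geos are a list of geos or the literal `"unrestricted"`.

```python
def effective_geo(agent_model, override_model, default_geo, allowed_geos):
    """Hypothetical helper: the geo that would serve the session's model requests."""
    if override_model is None:
        # No model override: the agent's pin, if any, is inherited.
        return agent_model.get("inference_geo") or default_geo
    geo = override_model.get("inference_geo")
    if geo is None:
        # The override replaces the whole model object, so the agent's pin is cleared.
        return default_geo
    # Allowed geos are a list of geos or the literal "unrestricted".
    if allowed_geos != "unrestricted" and geo not in allowed_geos:
        raise ValueError(f"inference geo not allowed: {geo}")
    return geo


pinned_model = {"id": "claude-opus-5-6", "inference_geo": "us"}
allowed = ["us", "global"]  # sample workspace setting
print(effective_geo(pinned_model, None, "global", allowed))  # us
print(effective_geo(pinned_model, {"id": "claude-sonnet-5-6"}, "global", allowed))  # global
```

To switch models and keep the agent’s pin, restate `inference_geo` in the override.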

The following example starts a session from an agent whose model has no geo pin, and pins the session’s model requests to US inference by including `inference_geo` (java, php: `inferenceGeo`; csharp, go: `InferenceGeo`) in the `model` (csharp, go: `Model`) override. The response echoes the value in `agent.model` (csharp, go: `Agent.Model`):

<CodeGroup>
  ```bash cURL
  # Replaces the whole model object of the agent: restate id, add inference_geo to pin.
  curl -fsSL https://api.anthropic.com/v1/sessions \
    -H "x-api-key: $ANTHROPIC_API_KEY" \
    -H "anthropic-version: 2026-10-21" \
    -H "anthropic-beta: managed-agents-2026-04-01" \
    -H "content-type: application/json" \
    -d '{
      "agent": {
        "type": "agent_with_overrides",
        "id": "'"$AGENT_ID"'",
        "model": {"id": "claude-opus-5-6", "inference_geo": "us"}
      },
      "environment_id": "'"$ENVIRONMENT_ID"'"
    }'
  ```

  ```bash CLI
  # Replaces the whole model object of the agent: restate id, add inference_geo to pin.
  ant beta:sessions create <<YAML
  agent:
    type: agent_with_overrides
    id: $AGENT_ID
    model:
      id: claude-opus-5-6
      inference_geo: us
  environment_id: $ENVIRONMENT_ID
  YAML
  ```

  ```python Python
  session = client.beta.sessions.create(
      agent={
          "type": "agent_with_overrides",
          "id": agent.id,
          # Replaces the agent's `model` in full: restate `id`, add `inference_geo` to pin.
          "model": {"id": "claude-opus-5-6", "inference_geo": "us"},
      },
      environment_id=environment.id,
  )
  print(f"Inference geo: {session.agent.model.inference_geo}")
  ```

  ```typescript TypeScript
  const session = await client.beta.sessions.create({
    agent: {
      type: "agent_with_overrides",
      id: agent.id,
      // Replaces the agent's `model` in full: restate `id`, add `inference_geo` to pin.
      model: { id: "claude-opus-5-6", inference_geo: "us" }
    },
    environment_id: environment.id
  });
  console.log(`Inference geo: ${session.agent.model.inference_geo}`);
  ```

  ```csharp C#
  var session = await client.Beta.Sessions.Create(new()
  {
      Agent = new BetaManagedAgentsAgentWithOverridesParams
      {
          ID = agent.ID,
          // Replaces the agent's `model` in full: restate `id`, add `inference_geo` to pin.
          Model = new BetaManagedAgentsModelConfigParams
          {
              ID = BetaManagedAgentsModel.ClaudeOpus5_6,
              InferenceGeo = "us",
          },
      },
      EnvironmentID = environment.ID,
  });
  Console.WriteLine($"Inference geo: {session.Agent.Model.InferenceGeo}");
  ```

  ```go Go
  session, err := client.Beta.Sessions.New(ctx, anthropic.BetaSessionNewParams{
  	Agent: anthropic.BetaSessionNewParamsAgentUnion{
  		OfBetaManagedAgentsAgentWithOverrides: &anthropic.BetaManagedAgentsAgentWithOverridesParams{
  			ID: agent.ID,
  			// Replaces the agent's `model` in full: restate `id`, add `inference_geo` to pin.
  			Model: anthropic.BetaManagedAgentsModelConfigParams{
  				ID:           anthropic.BetaManagedAgentsModelClaudeOpus5_6,
  				InferenceGeo: anthropic.String("us"),
  			},
  		},
  	},
  	EnvironmentID: environment.ID,
  })
  if err != nil {
  	panic(err)
  }
  fmt.Printf("Inference geo: %s\n", session.Agent.Model.InferenceGeo)
  ```

  ```java Java
  var session = client.beta().sessions().create(SessionCreateParams.builder()
      .agent(BetaManagedAgentsAgentWithOverridesParams.builder()
          .id(agent.id())
          // Replaces the agent's `model` in full: restate `id`, add `inference_geo` to pin.
          .model(BetaManagedAgentsModelConfigParams.builder()
              .id(BetaManagedAgentsModel.CLAUDE_OPUS_5_6)
              .inferenceGeo("us")
              .build())
          .build())
      .environmentId(environment.id())
      .build());
  IO.println("Inference geo: " + session.agent().model().inferenceGeo().orElseThrow());
  ```

  ```php PHP
  $session = $client->beta->sessions->create(
      agent: BetaManagedAgentsAgentWithOverridesParams::with(
          id: $agent->id,
          // Replaces the agent's `model` in full: restate `id`, add `inference_geo` to pin.
          model: BetaManagedAgentsModelConfigParams::with(
              id: 'claude-opus-5-6',
              inferenceGeo: 'us',
          ),
      ),
      environmentID: $environment->id,
  );
  echo "Inference geo: {$session->agent->model->inferenceGeo}\n";
  ```

  ```ruby Ruby
  session = client.beta.sessions.create(
    agent: {
      type: :agent_with_overrides,
      id: agent.id,
      # Replaces the agent's `model` in full: restate `id`, add `inference_geo` to pin.
      model: {id: "claude-opus-5-6", inference_geo: "us"}
    },
    environment_id: environment.id
  )
  puts "Inference geo: #{session.agent.model.inference_geo}"
  ```

  ```rust Rust
  // Replaces the agent's `model` in full: restate `id`, add `inference_geo` to pin.
  let model = BetaManagedAgentsModelConfigParams::new(BetaManagedAgentsModel::ClaudeOpus5_6)
      .inference_geo("us");
  let params = SessionCreateParams::builder()
      .agent(BetaManagedAgentsAgentWithOverridesParams::new(&agent.id).model(model))
      .environment_id(&environment.id)
      .build();
  let session = client.beta().sessions().create(params).await?;
  if let Some(geo) = &session.agent.model.inference_geo {
      println!("Inference geo: {geo}");
  }
  ```
</CodeGroup>
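
Because the override replaces `model` in full, any model field you leave out is not carried over from the agent. The following minimal sketch copies the existing fields before adding the pin. The helper `pin_inference_geo` is hypothetical, the agent ID is a placeholder, and the sketch assumes you still have the agent’s model configuration as a plain dictionary.

```python
def pin_inference_geo(agent_id: str, agent_model: dict, geo: str) -> dict:
    """Hypothetical helper: build an `agent` override that pins `inference_geo`.

    Assumes `agent_model` is the dict the agent's model was defined with.
    """
    if "id" not in agent_model:
        # The override replaces `model` in full, so `id` has to be restated.
        raise ValueError("agent_model must include `id`")
    return {
        "type": "agent_with_overrides",
        "id": agent_id,
        # Copy every existing field first, then set the geo on the copy.
        "model": {**agent_model, "inference_geo": geo},
    }


# "agent_placeholder" stands in for a real agent ID.
override = pin_inference_geo("agent_placeholder", {"id": "claude-opus-5-6"}, "us")
print(override["model"])  # {'id': 'claude-opus-5-6', 'inference_geo': 'us'}
```

The returned dictionary would be passed as the `agent` argument when creating the session.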

<Tip>
  The agent defines how Claude behaves within the session, including the model, system prompt, tools, and MCP servers. See [Define your agent](https://platform.claude.com/docs/en/managed-agents/agent-setup) for details.
</Tip>

### Set a session budget

To cap what a session can spend, pass the optional `budget` (csharp, go: `Budget`) object when you create it. A budget is a hard ceiling on the session’s list cost: the platform prices everything the session consumes at public list rates, and the session stops issuing new model requests once that running total reaches `max_list_cost` (java, php: `maxListCost`; csharp, go: `MaxListCost`).

The budget’s `type` (csharp, go: `Type`) is always `limit`. `max_list_cost` takes an `amount` (csharp, go: `Amount`) and a `currency` (csharp, go: `Currency`). The amount is a whole number of US cents written as a string, such as `"125"` for $1.25 USD; the API takes a string rather than a number so that no floating-point rounding is ever applied. `USD` is currently the only supported currency.

When the session reaches the cap, it pauses and goes idle with the stop reason `budget_reached`. The cap is enforced between model requests, so the request that crosses it completes first and the session’s final list cost can land [a fraction past the cap](https://platform.claude.com/docs/en/managed-agents/budgets#when-a-session-reaches-its-budget).

A budget can only be attached at creation: you can [change or remove the budget](https://platform.claude.com/docs/en/managed-agents/session-operations#updating-the-session-budget) later, but you can’t add one to a session created without it.

The following example creates a session with a $1.25 USD budget:

<CodeGroup>
  ```bash cURL
  curl -sS --fail-with-body https://api.anthropic.com/v1/sessions \
    -H "x-api-key: $ANTHROPIC_API_KEY" \
    -H "anthropic-version: 2026-10-21" \
    -H "anthropic-beta: managed-agents-2026-04-01" \
    -H "content-type: application/json" \
    -d '{
      "agent": "'"$AGENT_ID"'",
      "environment_id": "'"$ENVIRONMENT_ID"'",
      "budget": {
        "type": "limit",
        "max_list_cost": {"amount": "125", "currency": "USD"}
      }
    }'
  ```

  ```bash CLI
  # Keep the amount quoted so it is sent as a string, not a number.
  ant beta:sessions create \
    --agent "$AGENT_ID" \
    --environment-id "$ENVIRONMENT_ID" \
    --budget '{type: limit, max_list_cost: {amount: "125", currency: USD}}'
  ```

  ```python Python
  session = client.beta.sessions.create(
      agent=agent.id,
      environment_id=environment.id,
      budget={
          "type": "limit",
          "max_list_cost": {"amount": "125", "currency": "USD"},
      },
  )
  print(session.id, session.budget.max_list_cost.amount)  # sesn_01... 125
  ```

  ```typescript TypeScript
  const session = await client.beta.sessions.create({
    agent: agent.id,
    environment_id: environment.id,
    budget: {
      type: "limit",
      max_list_cost: { amount: "125", currency: "USD" }
    }
  });
  console.log(session.id, session.budget?.max_list_cost.amount); // sesn_01... 125
  ```

  ```csharp C#
  var session = await client.Beta.Sessions.Create(new()
  {
      Agent = agent.ID,
      EnvironmentID = environment.ID,
      Budget = new()
      {
          MaxListCost = new() { Amount = "125", Currency = BetaCurrency.Usd },
      },
  });
  Console.WriteLine($"{session.ID} {session.Budget?.MaxListCost.Amount}");  // sesn_01... 125
  ```

  ```go Go
  session, err := client.Beta.Sessions.New(ctx, anthropic.BetaSessionNewParams{
  	Agent: anthropic.BetaSessionNewParamsAgentUnion{
  		OfString: anthropic.String(agent.ID),
  	},
  	EnvironmentID: environment.ID,
  	Budget: anthropic.BetaManagedAgentsBudgetLimitParam{
  		MaxListCost: anthropic.BetaMonetaryAmountParam{
  			Amount:   "125",
  			Currency: anthropic.BetaCurrencyUsd,
  		},
  	},
  })
  if err != nil {
  	panic(err)
  }
  fmt.Println(session.ID, session.Budget.MaxListCost.Amount) // sesn_01... 125
  ```

  ```java Java
  var session = client.beta().sessions().create(SessionCreateParams.builder()
      .agent(agent.id())
      .environmentId(environment.id())
      .budget(BetaManagedAgentsBudgetLimit.builder()
          .maxListCost(BetaMonetaryAmount.builder()
              .amount("125")
              .currency(BetaCurrency.USD)
              .build())
          .build())
      .build());
  IO.println(session.id() + " " + session.budget().orElseThrow().maxListCost().amount());  // sesn_01... 125
  ```

  ```php PHP
  $session = $client->beta->sessions->create(
      agent: $agent->id,
      environmentID: $environment->id,
      budget: [
          'type' => 'limit',
          'max_list_cost' => ['amount' => '125', 'currency' => 'USD'],
      ],
  );
  echo "{$session->id} {$session->budget->maxListCost->amount}\n"; // sesn_01... 125
  ```

  ```ruby Ruby
  session = client.beta.sessions.create(
    agent: agent.id,
    environment_id: environment.id,
    budget: {
      type: "limit",
      max_list_cost: {amount: "125", currency: "USD"}
    }
  )
  puts "#{session.id} #{session.budget.max_list_cost.amount}" # sesn_01... 125
  ```

  ```rust Rust
  let max_list_cost = BetaMonetaryAmount::builder()
      .amount("125")
      .currency(BetaCurrency::Usd)
      .build();
  let params = SessionCreateParams::builder()
      .agent(&agent.id)
      .environment_id(&environment.id)
      .budget(BetaManagedAgentsBudget::limit(max_list_cost))
      .build();
  let session = client.beta().sessions().create(params).await?;
  if let Some(BetaManagedAgentsBudget::Limit(budget)) = &session.budget {
      println!("{} {}", session.id, budget.max_list_cost.amount); // sesn_01... 125
  }
  ```
</CodeGroup>
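
If your application stores limits in dollars, they need converting to a string of whole cents before they can be used as `amount`. The following is a minimal sketch of that conversion using `decimal.Decimal`. The helper `usd_budget` is hypothetical and not part of the SDK, and rejecting fractional cents instead of rounding them is a choice made for this sketch.

```python
from decimal import Decimal


def usd_budget(dollars: str) -> dict:
    """Hypothetical helper: turn a dollar string such as "1.25" into a `budget` object."""
    # Decimal keeps the value exact; the input is a string so it never passes through float.
    cents = Decimal(dollars) * 100
    if cents != cents.to_integral_value():
        # Assumption: fail loudly rather than round a fractional cent.
        raise ValueError(f"{dollars} is not a whole number of cents")
    return {
        "type": "limit",
        "max_list_cost": {"amount": str(int(cents)), "currency": "USD"},
    }


print(usd_budget("1.25")["max_list_cost"])  # {'amount': '125', 'currency': 'USD'}
```

Converting through a float can lose a cent on the client side: `int(1.15 * 100)` evaluates to `114`, while `usd_budget("1.15")` produces an amount of `"115"`.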

See [Session budgets](https://platform.claude.com/docs/en/managed-agents/budgets) for how enforcement works, what counts toward list cost, and how budgets behave in multiagent sessions.
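
To see why the final cost can exceed the cap, it can help to model a check that runs only between requests. The following toy simulation is a sketch, not the platform’s implementation: `simulate_budget` is a hypothetical name, and the per-request costs are made-up values in cents.

```python
def simulate_budget(request_costs: list[int], cap: int) -> tuple[int, int]:
    """Hypothetical toy model: return (requests issued, total cost in cents)."""
    issued = 0
    total = 0
    for cost in request_costs:
        # The cap is checked before a request starts, never during one.
        if total >= cap:
            break
        # A request that has started completes and is counted in full.
        total += cost
        issued += 1
    return issued, total


# Made-up costs: four 50-cent requests against a 125-cent cap.
print(simulate_budget([50, 50, 50, 50], cap=125))  # (3, 150)
```

The third request starts at a running total of 100 cents, which is under the cap, so it completes and brings the total to 150. The fourth request is never issued.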

### Turn on async tools

Async tools let the agent keep working and respond to messages while its tool calls run. They change how your client answers tool calls, so read [Async tools in Claude Managed Agents](https://platform.claude.com/docs/en/managed-agents/async-tools) first.

To turn async tools on, set `async_tools` (java, php: `asyncTools`; csharp, go: `AsyncTools`) to `{"type": "enabled"}` when you create the session.
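
The following minimal sketch shows the setting in a Python create call. The wrapper `create_async_session` is hypothetical, and it assumes `client` is the same SDK client used in the other examples on this page.

```python
def create_async_session(client, agent_id: str, environment_id: str):
    """Hypothetical wrapper: create a session with async tools turned on.

    Assumes `client` is an initialized SDK client, as in the other examples.
    """
    return client.beta.sessions.create(
        agent=agent_id,
        environment_id=environment_id,
        # Lets the agent keep working while its tool calls run.
        async_tools={"type": "enabled"},
    )
```

With the `agent` and `environment` objects from earlier, the call would be `create_async_session(client, agent.id, environment.id)`.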

## MCP authentication through vaults

If your agent uses MCP tools that require authentication, pass `vault_ids` (java: `vaultIds`; php: `vaultIDs`; csharp: `VaultIds`; go: `VaultIDs`) when you create the session to reference the vaults that store the OAuth credentials. Anthropic manages token refresh on your behalf. See [Authenticate with vaults](https://platform.claude.com/docs/en/managed-agents/vaults) for how to create vaults and register credentials.

<CodeGroup>
  ```bash cURL
  curl -fsSL https://api.anthropic.com/v1/sessions \
    -H "x-api-key: $ANTHROPIC_API_KEY" \
    -H "anthropic-version: 2026-10-21" \
    -H "anthropic-beta: managed-agents-2026-04-01" \
    -H "content-type: application/json" \
    -d '{
      "agent": "'"$AGENT_ID"'",
      "environment_id": "'"$ENVIRONMENT_ID"'",
      "vault_ids": ["'"$VAULT_ID"'"]
    }'
  ```

  ```bash CLI
  ant beta:sessions create <<YAML
  agent: $AGENT_ID
  environment_id: $ENVIRONMENT_ID
  vault_ids:
    - $VAULT_ID
  YAML
  ```

  ```python Python
  vault_session = client.beta.sessions.create(
      agent=agent.id,
      environment_id=environment.id,
      vault_ids=[vault.id],
  )
  ```

  ```typescript TypeScript
  const vaultSession = await client.beta.sessions.create({
    agent: agent.id,
    environment_id: environment.id,
    vault_ids: [vault.id]
  });
  ```

  ```csharp C#
  var vaultSession = await client.Beta.Sessions.Create(new()
  {
      Agent = agent.ID,
      EnvironmentID = environment.ID,
      VaultIds = [vault.ID],
  });
  ```

  ```go Go
  vaultSession, err := client.Beta.Sessions.New(ctx, anthropic.BetaSessionNewParams{
  	Agent: anthropic.BetaSessionNewParamsAgentUnion{
  		OfString: anthropic.String(agent.ID),
  	},
  	EnvironmentID: environment.ID,
  	VaultIDs:      []string{vault.ID},
  })
  if err != nil {
  	panic(err)
  }
  fmt.Println(vaultSession.ID)
  ```

  ```java Java
  var vaultSession = client.beta().sessions().create(SessionCreateParams.builder()
      .agent(agent.id())
      .environmentId(environment.id())
      .addVaultId(vault.id())
      .build());
  ```

  ```php PHP
  $vaultSession = $client->beta->sessions->create(
      agent: $agent->id,
      environmentID: $environment->id,
      vaultIDs: [$vault->id],
  );
  ```

  ```ruby Ruby
  vault_session = client.beta.sessions.create(
    agent: agent.id,
    environment_id: environment.id,
    vault_ids: [vault.id]
  )
  ```

  ```rust Rust
  let params = SessionCreateParams::builder()
      .agent(&agent.id)
      .environment_id(&environment.id)
      .add_vault_id(&vault.id)
      .build();
  let vault_session = client.beta().sessions().create(params).await?;
  ```
</CodeGroup>

## Starting the session

Creating a session without `initial_events` (java, php: `initialEvents`; csharp, go: `InitialEvents`) registers the session but does not start any work. The environment’s sandbox still starts provisioning as soon as the session is created, so the first tool call does not wait on it.

The session acts as a state machine that tracks progress, and events drive execution. To delegate a task, send the session a [user event](https://platform.claude.com/docs/en/managed-agents/reference#event-types). To supply the first event in the create request instead, see [Seed the session with initial events](https://platform.claude.com/docs/en/managed-agents/sessions#seed-the-session-with-initial-events).

<CodeGroup>
  ```bash cURL
  curl -fsSL "https://api.anthropic.com/v1/sessions/$SESSION_ID/events" \
    -H "x-api-key: $ANTHROPIC_API_KEY" \
    -H "anthropic-version: 2026-10-21" \
    -H "anthropic-beta: managed-agents-2026-04-01" \
    -H "content-type: application/json" \
    -d '{
      "events": [
        {
          "type": "user.message",
          "content": [{"type": "text", "text": "List the files in the working directory."}]
        }
      ]
    }'
  ```

  ```bash CLI
  ant beta:sessions:events send --session-id "$SESSION_ID" <<'YAML'
  events:
    - type: user.message
      content:
        - type: text
          text: List the files in the working directory.
  YAML
  ```

  ```python Python
  client.beta.sessions.events.send(
      session.id,
      events=[
          {
              "type": "user.message",
              "content": [
                  {"type": "text", "text": "List the files in the working directory."}
              ],
          },
      ],
  )
  ```

  ```typescript TypeScript
  await client.beta.sessions.events.send(session.id, {
    events: [
      {
        type: "user.message",
        content: [{ type: "text", text: "List the files in the working directory." }]
      }
    ]
  });
  ```

  ```csharp C#
  await client.Beta.Sessions.Events.Send(session.ID, new()
  {
      Events =
      [
          new BetaManagedAgentsUserMessageEventParams
          {
              Content =
              [
                  new BetaManagedAgentsTextBlock
                  {
                      Text = "List the files in the working directory.",
                  },
              ],
          },
      ],
  });
  ```

  ```go Go
  if _, err := client.Beta.Sessions.Events.Send(ctx, session.ID, anthropic.BetaSessionEventSendParams{
  	Events: []anthropic.BetaManagedAgentsEventParamsUnion{{
  		OfUserMessage: &anthropic.BetaManagedAgentsUserMessageEventParams{
  			Content: []anthropic.BetaManagedAgentsUserMessageEventParamsContentUnion{{
  				OfText: &anthropic.BetaManagedAgentsTextBlockParam{
  					Text: "List the files in the working directory.",
  				},
  			}},
  		},
  	}},
  }); err != nil {
  	panic(err)
  }
  ```

  ```java Java
  client.beta().sessions().events().send(
      session.id(),
      EventSendParams.builder()
          .addEvent(BetaManagedAgentsUserMessageEventParams.builder()
              .addTextContent("List the files in the working directory.")
              .build())
          .build());
  ```

  ```php PHP
  $client->beta->sessions->events->send(
      $session->id,
      events: [
          [
              'type' => 'user.message',
              'content' => [['type' => 'text', 'text' => 'List the files in the working directory.']],
          ],
      ],
  );
  ```

  ```ruby Ruby
  client.beta.sessions.events.send_(
    session.id,
    events: [
      {
        type: :"user.message",
        content: [{type: :text, text: "List the files in the working directory."}]
      }
    ]
  )
  ```

  ```rust Rust
  let message =
      BetaManagedAgentsEventParams::user_message("List the files in the working directory.");
  let params = EventSendParams::builder()
      .session_id(&session.id)
      .events([message])
      .build();
  client.beta().sessions().events().send(params).await?;
  ```
</CodeGroup>
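
The two lifecycle steps, creating the session and sending its first user event, can be chained as in the following minimal sketch. The wrapper `start_task` is hypothetical, it assumes `client` is the same SDK client used in the other examples, and it omits error handling.

```python
def start_task(client, agent_id: str, environment_id: str, task: str) -> str:
    """Hypothetical wrapper: create a session, send one task, return the session ID.

    Assumes `client` is an initialized SDK client, as in the other examples.
    """
    # Step 1: register the session. No work starts yet.
    session = client.beta.sessions.create(
        agent=agent_id,
        environment_id=environment_id,
    )
    # Step 2: a user.message event starts the work.
    client.beta.sessions.events.send(
        session.id,
        events=[
            {
                "type": "user.message",
                "content": [{"type": "text", "text": task}],
            },
        ],
    )
    return session.id
```

Keeping the steps separate is useful when the task is not yet known at creation time; when it is known, seeding the session with initial events does the same in one call.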

See [Session event stream](https://platform.claude.com/docs/en/managed-agents/events-and-streaming) for how to stream the agent’s responses and handle tool confirmations.

See [Session statuses](https://platform.claude.com/docs/en/managed-agents/session-operations#session-statuses) for the statuses a session moves through.

## Next steps

<CardGroup cols={3}>
  <Card title="Session operations" icon="settings" href="https://platform.claude.com/docs/en/managed-agents/session-operations">
    Retrieve, list, update, archive, and delete Claude Managed Agents sessions.
  </Card>

  <Card title="Session event stream" icon="lightning" href="https://platform.claude.com/docs/en/managed-agents/events-and-streaming">
    Send events, stream responses, and interrupt or redirect your session while it runs.
  </Card>

  <Card title="Scheduled deployments" icon="arrows-clockwise" href="https://platform.claude.com/docs/en/managed-agents/scheduled-deployments">
    Create and manage deployments with the Claude API: run an agent on a recurring cron schedule and inspect its run history.
  </Card>
</CardGroup>