---
title: Subscribe to webhooks
url: https://platform.claude.com/docs/en/managed-agents/webhooks
description: Get notified when major events occur without polling.
featureMetadata:
  topic:
    title: Managed Agents
    url: https://platform.claude.com/docs/en/managed-agents/overview
  status: beta
  betaHeader: managed-agents-2026-04-01
  zdr:
    eligibility: not-eligible
    note: Not eligible for ZDR, except for self-hosted Managed Agents under Legacy ZDR. Sessions are stateful resources; transcripts persist until you delete them.
  supportedModels:
    - claude-fable-5-2
    - claude-mythos-5-2
    - claude-fable-5-1
    - claude-mythos-5-1
    - claude-fable-5
    - claude-mythos-5
    - claude-mythos-preview
    - claude-opus-5-6
    - claude-opus-5-5
    - claude-opus-5
    - claude-sonnet-5-6
    - claude-sonnet-5-5
    - claude-sonnet-5
    - claude-haiku-5-5
    - claude-haiku-4-5-20251001
    - claude-opus-4-8
    - claude-opus-4-7
    - claude-opus-4-6
    - claude-sonnet-4-6
    - claude-opus-4-5-20251101
  supportedPlatforms:
    Claude API: beta
    Claude Platform on AWS: beta
---

Sessions are long-running. Most real-time interaction occurs through the [SSE event stream](https://platform.claude.com/docs/en/managed-agents/events-and-streaming); webhooks complement it by notifying you of major state changes without polling.

Webhook events carry the event `type` and the `id` of the affected object, not the full object. When you receive a webhook event, fetch the object with a `GET` call. This avoids delivering stale data on retries and keeps every delivery small.
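
The following minimal sketch shows why an ID-only payload doesn't go stale on a retry. The `sessions` dictionary, the `fetch_session` helper, the `status` field name, and the ID are hypothetical stand-ins for the API.

```python
# Hypothetical in-memory stand-in for the API. Real code would issue a GET call.
sessions = {"sesn_demo": {"status": "idle"}}


def fetch_session(session_id: str) -> dict:
    """Hypothetical helper: return a copy of the session's current state."""
    return dict(sessions[session_id])


# The event names the object but carries none of its state.
event = {"data": {"type": "session.status_idled", "id": "sesn_demo"}}

first_attempt = fetch_session(event["data"]["id"])

# The session changes state before the same event is redelivered.
sessions["sesn_demo"]["status"] = "running"

retry = fetch_session(event["data"]["id"])
print(first_attempt["status"], retry["status"])  # prints: idle running
```

The retried event still says `session.status_idled`, but the fetched object reflects the current state.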

## Supported event types

<Tabs>
  <Tab title="Session events">
    Some of these events are named differently from the matching events on the session’s [event stream](https://platform.claude.com/docs/en/managed-agents/events-and-streaming). For example, the stream’s `session.status_idle` and `session.status_running` correspond to the `session.status_idled` and `session.status_run_started` webhook events.

    | Event | Trigger |
    | ----- | ----- |
    | `session.status_run_started` | The agent started running. This triggers at every session status transition to `running`. |
    | `session.status_idled` | Agent awaiting input, for example, a tool permission approval or a new user message. |
    | `session.budget_reached` | The session reached its [budget](https://platform.claude.com/docs/en/managed-agents/budgets) and paused. Fires at most once for each budget value you set; changing the budget arms it again. |
    | `session.status_rescheduled` | A transient error occurred and the session is retrying automatically. |
    | `session.status_terminated` | The session terminated, either because of an unrecoverable error or because it was archived. |
    | `session.thread_created` | New [multiagent thread](https://platform.claude.com/docs/en/managed-agents/session-threads) opened: either the session’s agent called an additional agent that is starting work, or the session’s [advisor](https://platform.claude.com/docs/en/managed-agents/multiagent-orchestration#give-the-session-an-advisor) is being consulted. This event and the other two thread events in this table also fire for each thread of a [workflow run](https://platform.claude.com/docs/en/managed-agents/workflow-runs#a-runs-threads). |
    | `session.thread_idled` | An agent in a [multiagent interaction](https://platform.claude.com/docs/en/managed-agents/session-threads) is waiting for input. |
    | `session.thread_terminated` | A [multiagent thread](https://platform.claude.com/docs/en/managed-agents/session-threads) terminated, either because the thread was archived or because it exhausted its retries. A subagent that finishes its work goes `idle`, not `terminated` (an advisor thread terminates once its consultation completes, and a workflow run’s threads terminate when the server archives them, by the end of the run). Fires for child threads only; the primary thread’s end, including archiving the whole session, surfaces only as `session.status_terminated`. |
    | `session.outcome_evaluation_ended` | [Outcome evaluation](https://platform.claude.com/docs/en/managed-agents/define-outcomes) for a single iteration completed. |
    | `session.updated` | Session properties changed (for example, its name or configuration was updated). |
    | `session.deleted` | Session permanently deleted. There is no object left to fetch, so treat the event itself as final. |

    With [async tools](https://platform.claude.com/docs/en/managed-agents/async-tools), a call can wait for your answer while the session stays `running`, and `session.status_idled` might not fire for it. [Answer tool calls as they arrive](https://platform.claude.com/docs/en/managed-agents/async-tools-run#answer-tool-calls-as-they-arrive) on the event stream instead.
  </Tab>

  <Tab title="Vault events">
    | Event | Trigger |
    | ----- | ----- |
    | `vault.created` | Vault created. |
    | `vault.archived` | Vault archived. A `vault_credential.archived` event is also emitted for each underlying credential. |
    | `vault.deleted` | Vault deleted. A `vault_credential.deleted` event is also emitted for each underlying credential. There is no object left to fetch, so treat the event itself as final. |
    | `vault_credential.created` | Credential created. |
    | `vault_credential.archived` | Credential archived, either directly or as a result of vault archival. |
    | `vault_credential.deleted` | Credential deleted, either directly or as a result of vault deletion. There is no object left to fetch, so treat the event itself as final. |
    | `vault_credential.refresh_failed` | An `mcp_oauth` credential cannot be refreshed (invalid refresh token, or irrecoverable error from the OAuth server). |
  </Tab>

  <Tab title="Agent events">
    These events track the lifecycle of the agent resources in your workspace, and are distinct from the agent events delivered on a session’s event stream.

    | Event | Trigger |
    | ----- | ----- |
    | `agent.created` | Agent created. |
    | `agent.updated` | A [new version of the agent](https://platform.claude.com/docs/en/managed-agents/agent-setup#update-an-agent) was published. Updates that do not create a new version do not trigger this event. |
    | `agent.archived` | Agent archived. |
    | `agent.deleted` | Agent permanently deleted. There is no object left to fetch, so treat the event itself as final. |
  </Tab>

  <Tab title="Deployment events">
    | Event | Trigger |
    | ----- | ----- |
    | `deployment.created` | [Scheduled deployment](https://platform.claude.com/docs/en/managed-agents/scheduled-deployments) created. |
    | `deployment.updated` | Deployment properties changed (for example, its schedule was updated). |
    | `deployment.paused` | Deployment paused, either by request or automatically when a scheduled run fails with an unrecoverable error, such as an archived subagent or an archived environment. Recoverable failures, including rate limits, don’t pause the deployment. See [Failure behavior](https://platform.claude.com/docs/en/managed-agents/scheduled-deployments#failure-behavior). |
    | `deployment.unpaused` | Deployment unpaused, resuming its schedule. |
    | `deployment.archived` | Deployment archived, either directly or because its agent was archived. If the agent is deleted instead, a scheduled deployment is archived at its next scheduled run; a deployment without a schedule is not archived automatically. |
    | `deployment.deleted` | Deployment permanently deleted. There is no object left to fetch, so treat the event itself as final. |
  </Tab>

  <Tab title="Deployment run events">
    | Event | Trigger |
    | ----- | ----- |
    | `deployment_run.started` | A scheduled run started. Only scheduled runs emit `deployment_run` events; [manual runs](https://platform.claude.com/docs/en/managed-agents/scheduled-deployments#trigger-a-manual-run) do not. |
    | `deployment_run.succeeded` | A scheduled run created its session. The event carries the same `data.id` (the run ID) as the run’s `deployment_run.started` event. To follow the session’s work, subscribe to its session events (the **Session events** tab), or fetch the [deployment run](https://platform.claude.com/docs/en/managed-agents/scheduled-deployments#deployment-runs) for its `session_id` (java: `sessionId`; php: `sessionID`; csharp, go: `SessionID`). |
    | `deployment_run.failed` | A scheduled run did not create a session. The event carries the same `data.id` as the run’s `deployment_run.started` event. Fetch the [deployment run](https://platform.claude.com/docs/en/managed-agents/scheduled-deployments#deployment-runs) for the error details. |
  </Tab>

  <Tab title="Environment events">
    | Event | Trigger |
    | ----- | ----- |
    | `environment.created` | Environment created. |
    | `environment.updated` | Environment updated with at least one changed field. A no-op update emits nothing. |
    | `environment.archived` | Environment archived. Re-archiving an already-archived environment emits nothing. |
    | `environment.deleted` | Environment deleted, including deletion of an already-archived environment. There is no object left to fetch, so treat the event itself as final. |

    An environment’s [work items](https://platform.claude.com/docs/en/managed-agents/self-hosted-sandboxes) emit no webhook events.
  </Tab>

  <Tab title="Memory store events">
    | Event | Trigger |
    | ----- | ----- |
    | `memory_store.created` | Memory store created, either by you or by an Anthropic-operated process that clones one of your existing stores. |
    | `memory_store.archived` | Memory store archived. Re-archiving an already-archived store emits nothing. |
    | `memory_store.deleted` | Memory store deleted, including deletion of an already-archived store. Deleting a store cascades to its memories and memory versions without emitting per-memory events; the single `memory_store.deleted` event is the signal. There is no object left to fetch, so treat the event itself as final. |

    Individual [memories](https://platform.claude.com/docs/en/managed-agents/memory) and memory versions emit no webhook events.
  </Tab>
</Tabs>
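
Every event type in these tables has the form `resource.action`, and every `.deleted` event is final. A minimal routing sketch based on that pattern follows. `Route` and `route_event` are hypothetical names, and the prefix of the event type names the resource.

```python
from typing import NamedTuple


class Route(NamedTuple):
    """Hypothetical routing decision for one webhook event."""

    resource: str
    should_fetch: bool


def route_event(event_type: str) -> Route:
    """Hypothetical helper. The text before the dot names the resource."""
    resource, _, action = event_type.partition(".")
    if not action:
        raise ValueError(f"unexpected event type: {event_type!r}")
    # Deleted objects can't be fetched, so the event itself is the final signal.
    return Route(resource, should_fetch=(action != "deleted"))


print(route_event("vault_credential.refresh_failed"))
print(route_event("memory_store.deleted"))
```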

## Register an endpoint

In the Claude Console, go to the [Webhooks](https://platform.claude.com/settings/webhooks?workspace=default) page (`platform.claude.com/settings/webhooks?workspace=default`). Each endpoint belongs to one workspace. Select the workspace you want in the workspace picker.

A webhook endpoint consists of:

* **URL:** Must be HTTPS on port 443 with a publicly resolvable hostname.
* **Event types:** The list of `data.type` values this endpoint receives. An endpoint only receives events it’s subscribed to.
* **Signing secret:** A 32-byte `whsec_`-prefixed secret generated at creation. It’s shown only once, so store it securely to verify webhook deliveries.
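
You can check the URL requirement locally before registering an endpoint. This is a sketch, not the validation Anthropic runs: `check_endpoint_url` and `resolve` are hypothetical helpers, and using Python's `is_global` as the test for a public address is an assumption.

```python
import ipaddress
import socket
from urllib.parse import urlsplit


def resolve(host: str) -> list:
    """Hypothetical helper: return the IP addresses this machine resolves for host."""
    infos = socket.getaddrinfo(host, 443, type=socket.SOCK_STREAM)
    return [info[4][0] for info in infos]


def check_endpoint_url(url: str, resolver=resolve) -> list:
    """Hypothetical pre-flight check. Returns a list of problems; empty means none found."""
    problems = []
    parts = urlsplit(url)
    if parts.scheme != "https":
        problems.append("scheme must be https")
    # No explicit port means the scheme default, which is 443 for https.
    if parts.port not in (None, 443):
        problems.append("port must be 443")
    if not parts.hostname:
        return problems + ["missing hostname"]
    try:
        addresses = resolver(parts.hostname)
    except OSError:
        return problems + ["hostname does not resolve"]
    for address in addresses:
        # Assumption: is_global approximates "publicly routable".
        if not ipaddress.ip_address(address).is_global:
            problems.append(f"non-public address: {address}")
    return problems


# A stub resolver keeps this example offline.
print(check_endpoint_url("http://example.com:8000/webhook", lambda host: ["10.0.0.5"]))
```

Your local resolver can return different addresses than public DNS (for example, on a split-horizon network), so run the check from outside your private network.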

## Verify the signature

Every delivery carries the `webhook-id`, `webhook-timestamp`, and `webhook-signature` headers. In every SDK except C#, use the `unwrap()` (go: `Unwrap()`; rust: `verify()`) helper to verify the signature and parse the event in one step. It reports an error if the signature is invalid or the payload is more than 5 minutes old.

Set `ANTHROPIC_WEBHOOK_SIGNING_KEY` to the `whsec_`-prefixed secret shown at endpoint creation.

<CodeGroup exclude="shell:cURL, shell:CLI, csharp">
  ```python Python
  from flask import Flask, request
  import anthropic
  import standardwebhooks  # pip install "anthropic[webhooks]"

  client = anthropic.Anthropic()  # reads ANTHROPIC_WEBHOOK_SIGNING_KEY from env
  app = Flask(__name__)


  @app.route("/webhook", methods=["POST"])
  def webhook():
      try:
          # unwrap() raises if the signature is invalid or the payload is stale
          event = client.beta.webhooks.unwrap(
              request.get_data(as_text=True),
              headers=dict(request.headers),
          )
      except standardwebhooks.WebhookVerificationError:
          return "invalid signature", 400

      if event.data.type == "session.status_idled":
          print("session idled:", event.data.id)
      # handle other event types

      return "", 200
  ```

  ```typescript TypeScript
  import express from "express";
  import Anthropic from "@anthropic-ai/sdk";

  const client = new Anthropic(); // reads ANTHROPIC_WEBHOOK_SIGNING_KEY from env
  const app = express();

  // IMPORTANT: use express.raw(), not express.json(). The signature is computed over raw bytes.
  app.post("/webhook", express.raw({ type: "application/json" }), (req, res) => {
    let event;
    try {
      // unwrap() throws if the signature is invalid or the payload is stale
      event = client.beta.webhooks.unwrap(req.body.toString("utf8"), {
        headers: req.headers as Record<string, string>
      });
    } catch {
      return res.status(400).send("invalid signature");
    }

    switch (event.data.type) {
      case "session.status_idled":
        console.log("session idled:", event.data.id);
        break;
      // handle other event types
    }

    res.sendStatus(200);
  });

  app.listen(8000);
  ```

  <CodeGroupItem language="C#">
    The C# SDK does not have `Unwrap()`. Verify the signature with a [Standard Webhooks](https://www.standardwebhooks.com/) library, then deserialize the body into `UnwrapWebhookEvent`.
  </CodeGroupItem>

  ```go Go
  package main

  import (
  	"fmt"
  	"io"
  	"net/http"

  	"github.com/anthropics/anthropic-sdk-go/v2"
  )

  var client = anthropic.NewClient() // reads ANTHROPIC_WEBHOOK_SIGNING_KEY from env

  func webhook(w http.ResponseWriter, r *http.Request) {
  	body, err := io.ReadAll(r.Body)
  	if err != nil {
  		http.Error(w, "could not read body", http.StatusBadRequest)
  		return
  	}

  	// Unwrap returns an error if the signature is invalid or the payload is stale
  	event, err := client.Beta.Webhooks.Unwrap(body, r.Header)
  	if err != nil {
  		http.Error(w, "invalid signature", http.StatusBadRequest)
  		return
  	}

  	switch event.Data.Type {
  	case "session.status_idled":
  		fmt.Println("session idled:", event.Data.ID)
  		// handle other event types
  	}

  	w.WriteHeader(http.StatusOK)
  }

  func main() {
  	http.HandleFunc("/webhook", webhook)
  	if err := http.ListenAndServe(":8000", nil); err != nil {
  		panic(err)
  	}
  }
  ```

  ```java Java
  import com.anthropic.client.AnthropicClient;
  import com.anthropic.client.okhttp.AnthropicOkHttpClient;
  import com.anthropic.core.UnwrapWebhookParams;
  import com.anthropic.core.http.Headers;
  import com.sun.net.httpserver.HttpServer;

  // reads ANTHROPIC_WEBHOOK_SIGNING_KEY from env
  AnthropicClient client = AnthropicOkHttpClient.fromEnv();

  void main() throws Exception {
      var server = HttpServer.create(new InetSocketAddress(8000), 0);
      server.createContext("/webhook", exchange -> {
          var body = new String(exchange.getRequestBody().readAllBytes());
          var headers = Headers.builder();
          exchange.getRequestHeaders().forEach(headers::put);

          try {
              // unwrap() throws if the signature is invalid or the payload is stale
              var event = client.beta().webhooks().unwrap(
                  UnwrapWebhookParams.builder()
                      .body(body)
                      .headers(headers.build())
                      .build());

              event.data().sessionStatusIdled().ifPresent(idled ->
                  IO.println("session idled: " + idled.id()));
              // handle other event types

              exchange.sendResponseHeaders(200, -1);
          } catch (Exception _) {
              exchange.sendResponseHeaders(400, -1);
          }
          exchange.close();
      });
      server.start();
  }
  ```

  ```php PHP
  use Anthropic\Client;
  use Anthropic\Core\Exceptions\WebhookException;

  $client = new Client(); // reads ANTHROPIC_WEBHOOK_SIGNING_KEY from env

  $body = file_get_contents('php://input');
  $headers = getallheaders();

  try {
      // unwrap() throws if the signature is invalid or the payload is stale
      $event = $client->beta->webhooks->unwrap($body, headers: $headers);
  } catch (WebhookException) {
      http_response_code(400);
      exit('invalid signature');
  }

  match ($event->data->type) {
      'session.status_idled' => print "session idled: {$event->data->id}\n",
      // handle other event types
      default => null,
  };

  http_response_code(200);
  ```

  ```ruby Ruby
  require "sinatra"
  require "anthropic"

  client = Anthropic::Client.new # reads ANTHROPIC_WEBHOOK_SIGNING_KEY from env

  post "/webhook" do
    headers = request.env
      .select { |key, _| key.start_with?("HTTP_") }
      .transform_keys { it.delete_prefix("HTTP_").downcase.tr("_", "-") }

    begin
      # unwrap raises if the signature is invalid or the payload is stale
      event = client.beta.webhooks.unwrap(request.body.read, headers: headers)
    rescue StandardError
      halt 400, "invalid signature"
    end

    if event.data.type == :"session.status_idled"
      puts "session idled: #{event.data.id}"
    end
    # handle other event types

    status 200
  end
  ```

  ```rust Rust
  use anthropic::{Client, types::beta::webhooks::BetaWebhookEventData};
  use axum::{
      Router,
      body::Bytes,
      extract::State,
      http::{HeaderMap, StatusCode},
      routing::post,
  };

  async fn webhook(
      State(client): State<Client>,
      headers: HeaderMap,
      body: Bytes,
  ) -> (StatusCode, &'static str) {
      // verify() fails if the signature is invalid or the payload is stale
      let Ok(event) = client.beta().webhooks().verify(body, &headers) else {
          return (StatusCode::BAD_REQUEST, "invalid signature");
      };

      if let BetaWebhookEventData::SessionStatusIdled(data) = event.data
          && let Some(session_id) = data.session_id
      {
          println!("session idled: {session_id}");
      }
      // handle other event types

      (StatusCode::OK, "")
  }

  #[tokio::main]
  async fn main() -> anthropic::Result<()> {
      let client = Client::from_env()?; // reads ANTHROPIC_WEBHOOK_SIGNING_KEY from env
      let app = Router::new()
          .route("/webhook", post(webhook))
          .with_state(client);
      let listener = tokio::net::TcpListener::bind("127.0.0.1:8000").await?;
      axum::serve(listener, app).await?;
      Ok(())
  }
  ```
</CodeGroup>
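
To show why the raw body and all three headers matter, here is a minimal sketch of the check, assuming deliveries use the symmetric `v1` scheme from the Standard Webhooks specification (HMAC-SHA256 over the ID, timestamp, and body joined by dots). It isn't the SDK's implementation: `sign`, `verify`, and the demo values are hypothetical, and rejecting future timestamps is an assumption. Use the SDK helper or a Standard Webhooks library in production.

```python
import base64
import hashlib
import hmac
import time

TOLERANCE_SECONDS = 5 * 60  # the 5-minute freshness window


def sign(secret: str, msg_id: str, timestamp: str, body: bytes) -> str:
    """Hypothetical helper. Assumption: Standard Webhooks v1 (HMAC-SHA256)."""
    key = base64.b64decode(secret.removeprefix("whsec_"))
    content = f"{msg_id}.{timestamp}.".encode() + body
    digest = hmac.new(key, content, hashlib.sha256).digest()
    return "v1," + base64.b64encode(digest).decode()


def verify(secret: str, headers: dict, body: bytes, now=None) -> bool:
    """Hypothetical helper. Expects lowercase header names and the unmodified body bytes."""
    try:
        msg_id = headers["webhook-id"]
        timestamp = headers["webhook-timestamp"]
        candidates = headers["webhook-signature"].split()
        sent_at = int(timestamp)
    except (KeyError, ValueError):
        return False
    now = time.time() if now is None else now
    # Assumption: timestamps too far in the future are rejected as well.
    if abs(now - sent_at) > TOLERANCE_SECONDS:
        return False
    expected = sign(secret, msg_id, timestamp, body).encode()
    # The header can list several signatures; compare each in constant time.
    return any(hmac.compare_digest(expected, c.encode()) for c in candidates)


# Hypothetical demo values.
secret = "whsec_" + base64.b64encode(b"0" * 32).decode()
body = b'{"type":"event"}'
headers = {"webhook-id": "whe_demo", "webhook-timestamp": "1000"}
headers["webhook-signature"] = sign(secret, "whe_demo", "1000", body)

print(verify(secret, headers, body, now=1000))  # prints: True
print(verify(secret, headers, b'{"type": "event"}', now=1000))  # prints: False
```

The second call fails because re-serializing the JSON added one space, which is why a handler must pass the body through unparsed.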

## Handle an event

Parse the body, switch on `data.type`, and fetch the resource by ID. Return any `2xx` to acknowledge. Any other response counts against the endpoint. A `3xx` disables it immediately (redirects are never followed), whereas other failures are retried. For the retry and auto-disable rules, see [Delivery behavior](https://platform.claude.com/docs/en/managed-agents/webhooks#delivery-behavior).
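
These response rules can be modeled as a small function, which can be handy when testing which status your handler returns. `delivery_outcome` and its labels are hypothetical; the limit of three attempts comes from the delivery rules on this page, and the sketch ignores the sustained-failure and non-public-address cases.

```python
MAX_ATTEMPTS = 3  # up to three delivery attempts per endpoint and event


def delivery_outcome(status: int, attempt: int) -> str:
    """Hypothetical model of what follows a response; attempt is 1-based."""
    if 200 <= status < 300:
        return "acknowledged"
    if 300 <= status < 400:
        return "endpoint disabled"  # redirects are never followed or retried
    return "retry" if attempt < MAX_ATTEMPTS else "dropped"


print(delivery_outcome(301, attempt=1))  # prints: endpoint disabled
print(delivery_outcome(500, attempt=3))  # prints: dropped
```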

Every event payload has the same structure. The top-level `id` identifies the event, `created_at` records when it occurred, `data.type` is the event type, and `data.id` identifies the resource to fetch.

```json
{
  "type": "event",
  "id": "whe_9d5c1f7e...",
  "created_at": "2026-03-18T14:05:22Z",
  "data": {
    "type": "session.status_idled",
    "id": "sesn_01XYZ...",
    "organization_id": "8a3d2f1e-...",
    "workspace_id": "c7b0e4d9-..."
  }
}
```

<CodeGroup exclude="shell:cURL, shell:CLI">
  ```python Python
  if event.data.type == "session.status_idled":
      session = client.beta.sessions.retrieve(event.data.id)
      notify_user(session)
  return "", 204
  ```

  ```typescript TypeScript
  // Declare the route handler async so it can use await.
  if (event.data.type === "session.status_idled") {
    const session = await client.beta.sessions.retrieve(event.data.id);
    notifyUser(session);
  }
  res.sendStatus(204);
  ```

  ```csharp C#
  if (webhookEvent.Data.TryPickSessionStatusIdled(out var idled))
  {
      var session = await client.Beta.Sessions.Retrieve(idled.ID);
      NotifyUser(session);
  }
  return Results.StatusCode(204);
  ```

  ```go Go
  if event.Data.Type == "session.status_idled" {
  	session, err := client.Beta.Sessions.Get(r.Context(), event.Data.ID, anthropic.BetaSessionGetParams{})
  	if err != nil {
  		panic(err)
  	}
  	notifyUser(session)
  }
  w.WriteHeader(http.StatusNoContent)
  ```

  ```java Java
  event.data().sessionStatusIdled().ifPresent(idled -> {
      var session = client.beta().sessions().retrieve(idled.id());
      notifyUser(session);
  });
  exchange.sendResponseHeaders(204, -1);
  ```

  ```php PHP
  if ($event->data->type === 'session.status_idled') {
      $session = $client->beta->sessions->retrieve($event->data->id);
      notifyUser($session);
  }
  http_response_code(204);
  ```

  ```ruby Ruby
  if event.data.type == :"session.status_idled"
    session = client.beta.sessions.retrieve(event.data.id)
    notify_user(session)
  end
  status 204
  ```

  ```rust Rust
  if let BetaWebhookEventData::SessionStatusIdled(data) = event.data
      && let Some(session_id) = data.session_id
  {
      let Ok(session) = client.beta().sessions().retrieve(session_id).await else {
          return (StatusCode::INTERNAL_SERVER_ERROR, "session lookup failed");
      };
      notify_user(&session);
  }
  (StatusCode::NO_CONTENT, "")
  ```
</CodeGroup>

The top-level `event.id` is unique for each event, not for each delivery. If you receive the same `event.id` twice, the second delivery is a retry, and you can discard it if you already processed the first.
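
A minimal deduplication sketch follows. `handle_once`, the `process` callback, and the in-memory set are hypothetical; a real service would likely use a durable store with a uniqueness constraint so that concurrent deliveries and restarts are covered.

```python
def handle_once(event: dict, seen: set, process) -> int:
    """Hypothetical helper: process each event.id once and return an HTTP status."""
    if event["id"] in seen:
        return 204  # already processed: acknowledge without repeating the work
    try:
        process(event)
    except Exception:
        return 500  # not recorded, so a retry is processed rather than discarded
    seen.add(event["id"])
    return 204


seen_ids = set()  # assumption: stands in for a durable store
processed = []
event = {"id": "whe_demo", "data": {"type": "session.status_idled", "id": "sesn_demo"}}

handle_once(event, seen_ids, processed.append)
handle_once(event, seen_ids, processed.append)
print(len(processed))  # prints: 1
```

Recording the ID only after processing succeeds keeps a failed first attempt from suppressing its own retry.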

## Delivery behavior

* **Duplicates:** An endpoint can receive the same event more than once, and every attempt delivers the same top-level `event.id` (the same value as the `webhook-id` header). Deduplicate on it.

* **Subscription scope:** An event is delivered only to endpoints subscribed to its type at the moment it’s emitted. An event emitted while no endpoint is subscribed to its type is never delivered, and subscribing later doesn’t backfill it, so subscribe to an event type before you need it.

* **Ordering:** Events aren’t guaranteed to be delivered in the order they occurred: `session.status_idled` might arrive before `session.outcome_evaluation_ended` even if the outcome was produced first, and a `.deleted` event can arrive before the `.archived` event for the same resource. Drive your state from the resource you fetch, not from the order events arrive in.

* **Retries:** For each endpoint and event, Anthropic makes up to three delivery attempts (a response that triggers auto-disable, described later in this section, is never retried) with jittered exponential backoff between 5 and 120 seconds. Every attempt delivers the same `event.id`. After the last attempt fails, the event is dropped: it isn’t queued for later delivery and there’s no signal that it was lost. Webhooks aren’t a durable log, so if you need to observe every transition, reconcile by listing or fetching the resource through the API.

* **Timestamps:** The `webhook-timestamp` header is stamped when a delivery attempt is signed and is regenerated on every retry, so retries aren’t rejected by the SDK’s freshness check. It’s the clock for the delivery attempt, not for the event: use the event payload’s `created_at` (java, php: `createdAt`; csharp, go: `CreatedAt`) for when the event occurred.

* **Auto-disable:** An endpoint is automatically set to `disabled` with a machine-readable `disabled_reason` in three cases:

  * The endpoint returns a `3xx` response. Redirects are never followed; this disables the endpoint immediately, on the first attempt, with the reason `auto-disabled: endpoint URL returned a redirect (3xx)`. If your endpoint moves, add a new endpoint with the new URL and the same event types, then delete the old one. The new endpoint has its own signing secret, so update `ANTHROPIC_WEBHOOK_SIGNING_KEY`.
  * The endpoint’s URL resolves to a non-public IP address when Anthropic connects. This disables the endpoint immediately, with the reason `auto-disabled: endpoint URL resolved to an invalid address`.
  * Deliveries to the endpoint fail continuously for a sustained period, with the reason `auto-disabled after sustained delivery failures`. The trigger is how long the endpoint has been failing without interruption, not a delivery count. A single `2xx` resets the window, so one event that fails intermittently can’t disable the endpoint.

  All three are reversible: after you resolve the issue, re-enable the endpoint in Console, unless you replaced it with a new one. Events emitted while the endpoint was disabled aren’t replayed.
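
The ordering and retry rules above can be sketched together: drive local state from the fetched resource, and reconcile periodically to recover from dropped events. Everything here is hypothetical: `remote` stands in for the API, `fetch` returns `None` where a real lookup would report a missing object, and the field names and IDs are placeholders.

```python
# Hypothetical stand-in for the API's current view of each resource.
remote = {"res_b": {"archived": True}}
# Hypothetical local cache, out of date for both resources.
local = {"res_a": {"archived": False}, "res_b": {"archived": False}}


def fetch(resource_id: str):
    """Hypothetical GET: returns None when the resource no longer exists."""
    return remote.get(resource_id)


def refresh(resource_id: str) -> None:
    """Copy the current remote state into the cache, or drop a missing resource."""
    current = fetch(resource_id)
    if current is None:
        local.pop(resource_id, None)
    else:
        local[resource_id] = dict(current)


def on_event(data: dict) -> None:
    if data["type"].endswith(".deleted"):
        local.pop(data["id"], None)  # final: nothing left to fetch
    else:
        refresh(data["id"])


def reconcile() -> None:
    """Refresh every ID known on either side; `remote` stands in for a list call."""
    for resource_id in set(local) | set(remote):
        refresh(resource_id)


# Out of order: the late .archived event doesn't bring res_a back.
on_event({"type": "vault.deleted", "id": "res_a"})
on_event({"type": "vault.archived", "id": "res_a"})

# The .archived event for res_b was never delivered; reconciling catches up.
reconcile()
print(local)  # prints: {'res_b': {'archived': True}}
```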

## Availability

Webhooks are in beta on every model.

### API support

#### Claude API, [Claude Platform on AWS](https://platform.claude.com/docs/en/build-with-claude/claude-platform-on-aws)

| API | Status | Models |
| ----- | ----- | ----- |
| [Managed Agents](https://platform.claude.com/docs/en/managed-agents/overview) | Beta | [All models](https://platform.claude.com/docs/en/models/overview) |

### Required beta headers

[Beta headers overview](https://platform.claude.com/docs/en/api/beta-headers)

Beta headers allow you to access experimental features and new model capabilities before they become part of the standard API.

* `managed-agents-2026-04-01`

### Data handling

[Data handling overview](https://platform.claude.com/docs/en/manage-claude/api-and-data-retention#feature-eligibility)

| Item | Zero data retention | HIPAA |
| ----- | ----- | ----- |
| Status | Not eligible | Not eligible |
| Details | Not eligible for ZDR, except for self-hosted Managed Agents under Legacy ZDR. Sessions are stateful resources; transcripts persist until you delete them. [Learn more](https://platform.claude.com/docs/en/managed-agents/self-hosted-data-and-access#how-long-data-is-kept) | Not eligible for HIPAA. Applies to all Managed Agents sub-features. |

Applicable endpoints:

* `/v1/agents`
* `/v1/sessions`
* `/v1/environments`
