---
title: Async tools in Claude Managed Agents
url: https://platform.claude.com/docs/en/managed-agents/async-tools
description: Let the agent keep working and respond to your messages while its tool calls run.
featureMetadata:
  topic:
    title: Managed Agents
    url: https://platform.claude.com/docs/en/managed-agents/overview
  status: beta
  betaHeader: managed-agents-2026-04-01
  zdr:
    eligibility: not-eligible
    note: Not eligible for ZDR, except for self-hosted Managed Agents under Legacy ZDR. Sessions are stateful resources; transcripts persist until you delete them.
  supportedModels:
    - claude-fable-5-2
    - claude-mythos-5-2
    - claude-fable-5-1
    - claude-mythos-5-1
    - claude-fable-5
    - claude-mythos-5
    - claude-opus-5-6
    - claude-opus-5-5
    - claude-opus-5
    - claude-sonnet-5-6
    - claude-sonnet-5-5
    - claude-sonnet-5
    - claude-haiku-5-5
    - claude-opus-4-8
  supportedPlatforms:
    Claude API: beta
    Claude Platform on AWS: beta
    Claude Models on Google Cloud (Anthropic managed): beta
---

Suppose your agent starts a deploy that takes several minutes, and you want it to draft the release note in the meantime. By default, the agent can’t answer you or do anything else until the deploy ends.

With async tools, the agent can keep working and respond to your messages while its tool calls run. You turn on async tools per session, when you create the session. If your agent’s tool calls are all short, a session without async tools is simpler. If you run your own tool loop, see [async tools on the Messages API](https://platform.claude.com/docs/en/agents-and-tools/tool-use/async-tools) instead.

When a tool call waits on you, your client has to answer it as soon as its event arrives, so you might need to [update an existing client](https://platform.claude.com/docs/en/managed-agents/async-tools-run#update-an-existing-client). Read [Use async tools safely](https://platform.claude.com/docs/en/managed-agents/async-tools-safety) before you build, especially if a tool takes a risky step, such as a deploy or a payment.
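
The following minimal sketch shows that pattern: the client acts on each allowed custom tool call inside the event loop instead of collecting calls to answer later. The `start_call` callback is your own code: it starts the tool and sends a `user.custom_tool_result` event when the tool completes.

```python
from collections.abc import Callable, Iterable
from typing import Any

# Sample events, trimmed to the fields that this sketch reads.
Event = dict[str, Any]


def run_client(events: Iterable[Event], start_call: Callable[[str], None]) -> list[str]:
    """Start each waiting call when its event arrives, and log what happened."""
    log: list[str] = []
    for event in events:
        if event["type"] == "agent.custom_tool_use":
            start_call(event["id"])  # start the tool now, and keep reading the stream
            log.append(f"started {event['id']}")
        elif event["type"] == "agent.message":
            for block in event["content"]:
                if block["type"] == "text":
                    log.append(f"agent: {block['text']}")
    return log


stream = [
    {"type": "agent.custom_tool_use", "id": "c1"},
    {"type": "agent.message", "content": [{"type": "text", "text": "Drafting the release note."}]},
    {"type": "agent.custom_tool_use", "id": "c2"},
]
started: list[str] = []
print(run_client(stream, started.append))
# ['started c1', 'agent: Drafting the release note.', 'started c2']
```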

## How async tools work

An ordinary tool call holds up the agent until the result arrives. With async tools, a script waits for the result instead, so the conversation goes on while the tool runs.

![The agent starts a script that calls a slow tool, and keeps answering your app until the script gives its output.](https://platform.claude.com/docs/images/async-tools-session.svg)

The sequence diagram shows one session. Your app gives the agent a task. The agent starts a script, and the script calls a slow tool that runs for minutes. Meanwhile, the conversation continues: your app sends another message, and the agent replies. Then the tool returns its result to the script, the script passes its output to the agent, and the agent answers your app.
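
The difference in ordering can be sketched locally with `asyncio`. This is an analogy, not the server’s implementation: a background task stands in for the script, a short sleep stands in for the slow tool, and all names are hypothetical.

```python
import asyncio


async def slow_tool(log: list[str]) -> None:
    """Hypothetical tool; the short sleep stands in for minutes of work."""
    await asyncio.sleep(0.05)
    log.append("tool returns result")


async def ordinary_session() -> list[str]:
    log: list[str] = []
    await slow_tool(log)  # the agent itself waits for the result
    log.append("agent replies to message")
    return log


async def async_tools_session() -> list[str]:
    log: list[str] = []
    script = asyncio.create_task(slow_tool(log))  # a background task waits instead
    log.append("agent replies to message")
    await script  # later, the agent picks up the finished work
    log.append("agent reads script output")
    return log


print(asyncio.run(ordinary_session()))
# ['tool returns result', 'agent replies to message']
print(asyncio.run(async_tools_session()))
# ['agent replies to message', 'tool returns result', 'agent reads script output']
```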

In a session with async tools, the agent can’t call its built-in, MCP, or custom tools directly. Instead, it writes short **scripts** that call them, and Anthropic’s servers run the scripts. A tool’s result goes to the script that made the call, and the agent reads the script’s output. Calls to all three kinds of tool can run while the agent continues.

The agent waits until a script produces output, a script ends, or a message arrives. It can then respond, start more scripts, or wait again. Each call is still subject to its [time limit](https://platform.claude.com/docs/en/managed-agents/async-tools-rules#how-scripts-run), except for calls that run as [MCP Tasks](https://platform.claude.com/docs/en/managed-agents/async-tools-features#mcp-tasks).
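
One way to picture this wait is as a race between three signals, where the first one to fire wakes the agent. The sketch models it with `asyncio.wait`; the function names and timings are hypothetical, and time limits are left out.

```python
import asyncio


async def wait_for_wakeup(
    script: asyncio.Task, output: asyncio.Event, message: asyncio.Event
) -> list[str]:
    """Return the reasons for waking up, without cancelling the script."""
    output_wait = asyncio.create_task(output.wait())
    message_wait = asyncio.create_task(message.wait())
    labels = {output_wait: "output", message_wait: "message", script: "script ended"}
    done, _ = await asyncio.wait(set(labels), return_when=asyncio.FIRST_COMPLETED)
    for waiter in (output_wait, message_wait):
        waiter.cancel()  # no effect on a waiter that has already finished
    return sorted(labels[task] for task in done)


async def demo(script_seconds: float, message_delay: float) -> tuple[list[str], bool]:
    script = asyncio.create_task(asyncio.sleep(script_seconds))  # hypothetical script
    output, message = asyncio.Event(), asyncio.Event()
    asyncio.get_running_loop().call_later(message_delay, message.set)
    reasons = await wait_for_wakeup(script, output, message)
    still_running = not script.done()
    await script  # let the script finish before the loop closes
    return reasons, still_running


print(asyncio.run(demo(0.3, 0.01)))  # (['message'], True)
```

In this model, a message wakes the agent while the script keeps running.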

A call that runs emits the same types of events as in any other session, and no event shows a script or its output. The order changes, because events from the agent’s other work can come between a call and its result.

### Terms

The async tools pages use these terms for the state of the work:

* A call **waits on you** while it needs a confirmation or a result from your application or, in a [self-hosted sandbox](https://platform.claude.com/docs/en/managed-agents/self-hosted-sandboxes), from your worker.
* A call is **open** until it has a result.
* A script is **open** until either the server ends it, or its code has completed and none of its calls is still open.
* A **stop** halts the agent and usually leaves its scripts open. Reaching the budget, a refusal, and many errors each cause a stop.
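
The call and script definitions can be written as predicates, which makes one edge case visible: a script whose code has completed is still open while one of its calls has no result. The classes and fields are hypothetical, not API objects.

```python
from dataclasses import dataclass, field
from typing import Optional


@dataclass
class Call:  # hypothetical model of a tool call
    result: Optional[str] = None
    needs_client: bool = False  # needs a confirmation or a result from you

    @property
    def is_open(self) -> bool:
        return self.result is None

    @property
    def waits_on_you(self) -> bool:
        return self.is_open and self.needs_client


@dataclass
class Script:  # hypothetical model of a script
    calls: list[Call] = field(default_factory=list)
    code_completed: bool = False
    ended_by_server: bool = False

    @property
    def is_open(self) -> bool:
        settled = self.code_completed and not any(c.is_open for c in self.calls)
        return not (self.ended_by_server or settled)


payment = Call(needs_client=True)
script = Script(calls=[payment], code_completed=True)
print(script.is_open, payment.waits_on_you)  # True True
payment.result = "approved"
print(script.is_open, payment.waits_on_you)  # False False
```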

## Choose your path

* [Run a session with async tools](https://platform.claude.com/docs/en/managed-agents/async-tools-run): You want to turn async tools on and answer tool calls, in a new client or an existing one.
* [Build a client for async tools](https://platform.claude.com/docs/en/managed-agents/async-tools-tutorial): You want to learn by building one complete program.
* [Use async tools safely](https://platform.claude.com/docs/en/managed-agents/async-tools-safety): Your agent takes a risky step, or you rely on approvals.
* [Manage a session with async tools](https://platform.claude.com/docs/en/managed-agents/async-tools-manage): Your client works, and you want to send a message while calls run, end work early, or reconnect.
* [Async tools with other session features](https://platform.claude.com/docs/en/managed-agents/async-tools-features): You use another feature, such as subagents, outcomes, or scheduled deployments.
* [Script and thread rules for async tools](https://platform.claude.com/docs/en/managed-agents/async-tools-rules): You need an exact rule, such as a call’s time limit, when a thread goes idle, or what happens to scripts when the agent stops.
* [Errors in sessions with async tools](https://platform.claude.com/docs/en/managed-agents/async-tools-errors): A request failed, or the session reported an error.

## Availability

Async tools in Claude Managed Agents are in beta on select models.

### API support

* **[Managed Agents](https://platform.claude.com/docs/en/managed-agents/overview)**: Set `async_tools` to `{"type": "enabled"}` when you create the session.
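
The following sketch shows where the setting might sit in the body of a request that creates a session. The `async_tools` value comes from this page. The `agent` and `environment_id` fields and the placeholder IDs are assumptions, so check them against the API reference.

```python
import json


def session_body(agent_id: str, environment_id: str) -> str:
    """Build a JSON body for creating a session with async tools turned on."""
    body = {
        "agent": agent_id,  # assumed field name
        "environment_id": environment_id,  # assumed field name
        "async_tools": {"type": "enabled"},
    }
    return json.dumps(body)


# Placeholder IDs for illustration only.
print(session_body("YOUR_AGENT_ID", "YOUR_ENVIRONMENT_ID"))
```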

#### Claude API, [Claude Models on Google Cloud (Anthropic managed)](https://platform.claude.com/docs/en/build-with-claude/claude-models-on-google-cloud/anthropic-managed)

| API | Status | Models |
| ----- | ----- | ----- |
| [Managed Agents](https://platform.claude.com/docs/en/managed-agents/overview) | Beta | [Claude Fable 5.2](https://platform.claude.com/docs/en/models/fable-5-2/overview), [Claude Mythos 5.2](https://platform.claude.com/docs/en/models/mythos-5-2/overview), [Claude Fable 5.1](https://platform.claude.com/docs/en/models/fable-5-1/overview), [Claude Mythos 5.1](https://platform.claude.com/docs/en/models/mythos-5-1/overview), [Claude Fable 5](https://platform.claude.com/docs/en/models/fable-5/overview), [Claude Mythos 5](https://platform.claude.com/docs/en/models/mythos-5/overview), [Claude Opus 5.6](https://platform.claude.com/docs/en/models/opus-5-6/overview), [Claude Opus 5.5](https://platform.claude.com/docs/en/models/opus-5-5/overview), [Claude Opus 5](https://platform.claude.com/docs/en/models/opus-5/overview), [Claude Opus 4.8](https://platform.claude.com/docs/en/models/opus-4-8/overview), [Claude Sonnet 5.6](https://platform.claude.com/docs/en/models/sonnet-5-6/overview), [Claude Sonnet 5.5](https://platform.claude.com/docs/en/models/sonnet-5-5/overview), [Claude Sonnet 5](https://platform.claude.com/docs/en/models/sonnet-5/overview), [Claude Haiku 5.5](https://platform.claude.com/docs/en/models/haiku-5-5/overview) |

#### [Claude Platform on AWS](https://platform.claude.com/docs/en/build-with-claude/claude-platform-on-aws)

| API | Status | Models |
| ----- | ----- | ----- |
| [Managed Agents](https://platform.claude.com/docs/en/managed-agents/overview) | Beta | Claude Fable 5.2, Claude Fable 5.1, Claude Fable 5, Claude Opus 5.6, Claude Opus 5.5, Claude Opus 5, Claude Opus 4.8, Claude Sonnet 5.6, Claude Sonnet 5.5, Claude Sonnet 5, Claude Haiku 5.5 |
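
If you deploy to more than one platform, a small lookup can catch an unsupported pairing early. This sketch copies the model names from the two tables; the platform keys and the `supports_async_tools` helper are hypothetical, and the lists might change during the beta.

```python
# Model names as listed in the Claude Platform on AWS table.
AWS = {
    "Claude Fable 5.2", "Claude Fable 5.1", "Claude Fable 5",
    "Claude Opus 5.6", "Claude Opus 5.5", "Claude Opus 5", "Claude Opus 4.8",
    "Claude Sonnet 5.6", "Claude Sonnet 5.5", "Claude Sonnet 5", "Claude Haiku 5.5",
}
# The Claude API and Google Cloud table lists the same models plus Mythos.
FULL = AWS | {"Claude Mythos 5.2", "Claude Mythos 5.1", "Claude Mythos 5"}

# Hypothetical platform keys.
SUPPORT = {"claude-api": FULL, "google-cloud": FULL, "aws": AWS}


def supports_async_tools(platform: str, model: str) -> bool:
    return model in SUPPORT.get(platform, set())


print(supports_async_tools("claude-api", "Claude Mythos 5"))  # True
print(supports_async_tools("aws", "Claude Mythos 5"))  # False
```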

### Required beta headers

Beta headers give you access to experimental features and new model capabilities before they become part of the standard API. For details, see the [beta headers overview](https://platform.claude.com/docs/en/api/beta-headers). Async tools require this header value:

* `managed-agents-2026-04-01`
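
For raw HTTP requests to the Claude API, the value goes in the `anthropic-beta` header, and multiple values are comma-separated. A minimal sketch follows; the `build_headers` helper is hypothetical, and other platforms might authenticate differently.

```python
MANAGED_AGENTS_BETA = "managed-agents-2026-04-01"


def build_headers(api_key: str, *extra_betas: str) -> dict[str, str]:
    """Hypothetical helper: headers for a raw Managed Agents request."""
    return {
        "x-api-key": api_key,
        "anthropic-version": "2026-10-21",
        "anthropic-beta": ",".join([MANAGED_AGENTS_BETA, *extra_betas]),
        "content-type": "application/json",
    }


print(build_headers("YOUR_API_KEY")["anthropic-beta"])  # managed-agents-2026-04-01
```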

### Data handling

[Data handling overview](https://platform.claude.com/docs/en/manage-claude/api-and-data-retention#feature-eligibility)

| Item | Zero data retention (ZDR) | HIPAA |
| ----- | ----- | ----- |
| Status | Not eligible | Not eligible |
| Details | Not eligible for ZDR, except for self-hosted Managed Agents under Legacy ZDR. Sessions are stateful resources; transcripts persist until you delete them. [Learn more](https://platform.claude.com/docs/en/managed-agents/self-hosted-data-and-access#how-long-data-is-kept) | Not eligible for HIPAA. Applies to all Managed Agents sub-features. |

Applicable endpoints:

* `/v1/agents`
* `/v1/sessions`
* `/v1/environments`