---
title: Async tools with other session features
url: https://platform.claude.com/docs/en/managed-agents/async-tools-features
description: Check whether a Claude Managed Agents feature works with async tools, and which rules apply when it does.
featureMetadata:
  topic:
    title: Managed Agents
    url: https://platform.claude.com/docs/en/managed-agents/overview
  status: beta
  betaHeader: managed-agents-2026-04-01
---

This page describes how other Claude Managed Agents features work with [async tools](https://platform.claude.com/docs/en/managed-agents/async-tools). For definitions of “open,” “stop,” and “waits on you,” see the [async tools terms](https://platform.claude.com/docs/en/managed-agents/async-tools#terms).

## Feature support

This table shows how each feature works in a session with async tools:

| Feature | With async tools |
| ----- | ----- |
| [Permission policies](https://platform.claude.com/docs/en/managed-agents/permission-policies) | Supported. See [what an approval holds back](https://platform.claude.com/docs/en/managed-agents/async-tools-safety#approvals-hold-one-call). |
| [Session budgets](https://platform.claude.com/docs/en/managed-agents/budgets) | Supported. See the [rules at the cap](https://platform.claude.com/docs/en/managed-agents/async-tools-features#session-budgets). |
| [Subagents and advisors](https://platform.claude.com/docs/en/managed-agents/multiagent-orchestration) | Supported. See the [rules for other threads](https://platform.claude.com/docs/en/managed-agents/async-tools-features#subagents-workflow-runs-and-advisors). |
| [Workflow runs](https://platform.claude.com/docs/en/managed-agents/workflow-runs) | Supported. See the [rules for other threads](https://platform.claude.com/docs/en/managed-agents/async-tools-features#subagents-workflow-runs-and-advisors). |
| [Defined outcomes](https://platform.claude.com/docs/en/managed-agents/define-outcomes) | Supported. See [when an evaluation starts](https://platform.claude.com/docs/en/managed-agents/async-tools-features#outcomes). |
| [MCP servers](https://platform.claude.com/docs/en/managed-agents/mcp-connector) | Supported. See the [time limits for calls](https://platform.claude.com/docs/en/managed-agents/async-tools-rules#how-scripts-run). |
| [Self-hosted sandboxes](https://platform.claude.com/docs/en/managed-agents/self-hosted-sandboxes) | Supported. First, [update your worker](https://platform.claude.com/docs/en/managed-agents/async-tools-run#update-an-existing-client). |
| [Session webhooks](https://platform.claude.com/docs/en/managed-agents/webhooks) | Supported, but [a call might get no webhook](https://platform.claude.com/docs/en/managed-agents/async-tools-run#answer-tool-calls-as-they-arrive). |
| [Web fetch](https://platform.claude.com/docs/en/managed-agents/secure-deployment#restrict-web-search-and-web-fetch) | Supported. See the [rule for URLs in results](https://platform.claude.com/docs/en/managed-agents/async-tools-features#web-fetch). |
| [Scheduled deployments](https://platform.claude.com/docs/en/managed-agents/scheduled-deployments) | Supported. See [Run sessions with async tools](https://platform.claude.com/docs/en/managed-agents/scheduled-deployments#run-sessions-with-async-tools). |
| [OpenTelemetry spans](https://platform.claude.com/docs/en/api/opentelemetry/spans) | Supported. See [which spans appear](https://platform.claude.com/docs/en/managed-agents/async-tools-features#open-telemetry). |

## Session budgets

When the session reaches the cap of its [session budget](https://platform.claude.com/docs/en/managed-agents/budgets), these rules apply:

* New calls don’t run. A script gets an error for the first new call that it makes.
* Open scripts and their open calls can continue, and they add to the list cost until they end. A call that you allow at the cap still runs.
* If a script makes another call after that error, the server ends the script once its open calls have results.
* If the server has paused a thread’s scripts because the agent has a lot of unread output, it ends them once that thread has no call that runs or waits on you.
* To keep those paused scripts, raise or remove the budget before any of that thread’s open calls gets a result. For a call that waits on you, that means before you answer it.
* If the only calls that run on a thread are [MCP Tasks](https://platform.claude.com/docs/en/managed-agents/async-tools-features#mcp-tasks), the server cancels them and ends their scripts. It closes those scripts’ open calls, even calls that wait on you.
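
The first three rules can be read as a small state machine for one open script. The following is a minimal sketch of that reading, not server code or an SDK type. `ScriptAtCap`, its methods, and the returned strings are hypothetical, and the sketch leaves out paused scripts and MCP Tasks.

```python
from dataclasses import dataclass


@dataclass
class ScriptAtCap:
    """Hypothetical model of one open script after the session reaches its cap."""

    open_calls: int
    got_cap_error: bool = False
    ending: bool = False
    ended: bool = False

    def make_call(self) -> str:
        """Model a new call at the cap. The call never runs."""
        if not self.got_cap_error:
            # First new call: the script gets an error and can continue.
            self.got_cap_error = True
            return "error"
        # Another call after the error: the script ends once open calls finish.
        self.ending = True
        self._end_if_no_open_calls()
        return "ending"

    def receive_result(self) -> None:
        """Model a result for a call that was already open."""
        self.open_calls -= 1
        self._end_if_no_open_calls()

    def _end_if_no_open_calls(self) -> None:
        if self.ending and self.open_calls == 0:
            self.ended = True


script = ScriptAtCap(open_calls=1)
print(script.make_call())  # error
print(script.make_call())  # ending
print(script.ended)  # False, because one call is still open
script.receive_result()
print(script.ended)  # True
```

In this model, a script that makes no further call after the first error keeps running and still receives the results of its open calls.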

## Subagents, workflow runs, and advisors

The following rules apply when a session has more than one thread:

* A subagent’s call that waits on you reaches the primary thread’s stream immediately. A result that the server writes for that call appears on the subagent’s stream. If the server closes the call or you deny it, a copy of the error result also appears on the primary thread’s stream. The copy can arrive before the call’s event, so don’t start a call that already has a result. If the subagent’s thread is archived, the primary thread’s stream might not get a copy.
* A subagent can read a script’s output and then wait without replying to the primary thread. The server can remind it once to reply, which adds a model request.
* A subagent’s final reply to the primary thread waits until the subagent’s turn ends, but the subagent can send a message sooner.
* A [run’s thread](https://platform.claude.com/docs/en/managed-agents/workflow-runs#a-runs-threads) follows the rules for a subagent’s thread and two rules of its own. A [stop other than the budget](https://platform.claude.com/docs/en/managed-agents/async-tools-rules#if-a-turn-stops-while-scripts-are-open) fails the thread, ends its scripts, and closes its open calls, even calls that wait on you. When the server accepts the thread’s result, it also ends the thread’s scripts and closes their calls. A result that you send for such a call can return 400 once the server has archived the thread. See [While a run is open](https://platform.claude.com/docs/en/managed-agents/workflow-runs#while-a-run-is-open).
* A thread stays `running` while it consults an [advisor model](https://platform.claude.com/docs/en/managed-agents/multiagent-orchestration#give-the-session-an-advisor), and a message can wait for the advice.
* Async tools don’t apply to an advisor’s thread or to the thread of an outcome evaluation.
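
Because a copied error result can reach the primary thread’s stream before the call’s own event, a client can record results as they arrive and check that record before it starts a call. This is a minimal sketch, assuming you first map stream events to a simplified shape. `Event`, its `kind` values, and `call_id` are hypothetical names, not API fields.

```python
from collections.abc import Iterable, Iterator
from typing import NamedTuple


class Event(NamedTuple):
    """Hypothetical simplified event from the primary thread's stream."""

    kind: str  # Assumed values: "call" or "result"
    call_id: str


def calls_to_start(events: Iterable[Event]) -> Iterator[str]:
    """Yield each call ID once, skipping calls that already have a result."""
    handled: set[str] = set()
    for event in events:
        if event.kind == "result":
            # Remember the result even if the call's event hasn't arrived yet.
            handled.add(event.call_id)
        elif event.kind == "call" and event.call_id not in handled:
            handled.add(event.call_id)
            yield event.call_id


stream = [Event("result", "a"), Event("call", "a"), Event("call", "b")]
print(list(calls_to_start(stream)))  # ['b']
```

A missing copy doesn’t prove that a call is still open, because an archived thread might not produce one. The code that sends results should still handle a 400 response.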

## Outcomes

An outcome evaluation waits until the [turn ends](https://platform.claude.com/docs/en/managed-agents/async-tools-rules#when-the-session-goes-idle), and so does a `user.define_outcome` event that you send while the session is `running`. If you send that event while the session is at `requires_action`, it gets a 400 error.
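
One way to avoid that error is to hold the event while the session is at `requires_action` or paused at its budget (`budget_reached`), and try again later. This is a minimal sketch under a few assumptions: `try_define_outcome` and `send` are hypothetical, `state` is a single value that your client derives from session events, and the event body omits the outcome’s own fields.

```python
from collections.abc import Callable


def try_define_outcome(
    state: str, event: dict, send: Callable[[dict], None]
) -> bool:
    """Send the event unless the session is at requires_action or budget_reached.

    Hypothetical helper. Returns False when the caller should retry later.
    """
    if state in ("requires_action", "budget_reached"):
        return False  # Sending now would get a 400 error.
    # While running, the event waits until the turn ends.
    send(event)
    return True


sent: list[dict] = []
outcome = {"type": "user.define_outcome"}  # Outcome fields omitted.
print(try_define_outcome("requires_action", outcome, sent.append))  # False
print(try_define_outcome("running", outcome, sent.append))  # True
```

The state can change between the check and the request, so treat a 400 response as another signal to retry.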

## MCP Tasks

An MCP server can run a call as an **MCP Task**, which can last longer than the [usual time limit for an MCP tool](https://platform.claude.com/docs/en/managed-agents/async-tools-rules#how-scripts-run). The agent can do other work in the meantime, and the script gets the result when the MCP Task ends.

To use MCP Tasks, the session must have async tools, and the MCP server must support the [MCP Tasks extension](https://modelcontextprotocol.io/extensions/tasks/overview) and protocol version `2026-07-28`. The MCP server determines which calls become MCP Tasks. To connect an MCP server, see [MCP connector](https://platform.claude.com/docs/en/managed-agents/mcp-connector) and [Authenticate with vaults](https://platform.claude.com/docs/en/managed-agents/vaults).

* **Events:** An MCP Task has the same events as any other MCP tool call. Its `agent.mcp_tool_result` event comes when the call ends.
* **Status:** The thread stays `running` while an MCP Task runs, so runtime accrues. For what happens at a session’s budget, see [Session budgets](https://platform.claude.com/docs/en/managed-agents/async-tools-features#session-budgets).
* **Progress:** The agent can’t see the progress of a running MCP Task, even if the MCP server reports it.
* **Time limit:** A call that becomes an MCP Task can stay open for up to 24 hours.
* **Reauthentication:** If the session requires reauthentication before the MCP Task ends, the session goes idle with an error, and the script doesn’t get the result. On [Claude Platform on AWS](https://platform.claude.com/docs/en/build-with-claude/claude-platform-on-aws#claude-managed-agents), the session requires reauthentication 6 hours after the last user event, so send a `user.message` before then. That message doesn’t reauthenticate a subagent’s thread, so run long MCP Tasks on the primary thread. On first-party Claude Managed Agents, a session can require reauthentication once it’s several days old, so start long MCP Tasks in a new session.
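
On Claude Platform on AWS, the 24-hour time limit is longer than the 6-hour reauthentication window, so a long MCP Task can need several messages. The following minimal sketch computes when to send them on the primary thread. The 30-minute margin and the `message_times` helper are assumptions, and the sketch assumes that no other user event arrives in between.

```python
from datetime import datetime, timedelta, timezone

REAUTH_WINDOW = timedelta(hours=6)  # Time after the last user event.
TASK_LIMIT = timedelta(hours=24)  # Longest time an MCP Task call stays open.
MARGIN = timedelta(minutes=30)  # Assumption: send this long before the deadline.


def message_times(
    last_user_event: datetime, expected_end: datetime
) -> list[datetime]:
    """Hypothetical helper: times at which to send a user.message."""
    times = []
    last = last_user_event
    # A message is needed only if the window would close before the task ends.
    while last + REAUTH_WINDOW <= expected_end:
        last += REAUTH_WINDOW - MARGIN  # Each message becomes the last user event.
        times.append(last)
    return times


start = datetime(2026, 1, 1, tzinfo=timezone.utc)
schedule = message_times(start, start + TASK_LIMIT)
print([t.strftime("%H:%M") for t in schedule])
# ['05:30', '11:00', '16:30', '22:00']
```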

Anthropic’s server checks an MCP Task’s status until the MCP Task ends. In cases such as those in the following table, Anthropic’s server [closes the call with an error result](https://platform.claude.com/docs/en/managed-agents/async-tools-rules#if-the-server-closes-a-call) instead. The work might still complete on the MCP server.

For each case, the table shows whether the MCP server gets a request to cancel the MCP Task:

| Case | Cancel request |
| ----- | ----- |
| Anthropic’s server ends the script, such as at an interrupt | Yes |
| The MCP Task asks for input, which a session can’t give | Yes |
| The call reaches its time limit | No |
| The MCP server rejects a status check, or status checks keep failing | No |
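
Two of these cases send no cancel request, so an MCP server that you operate can’t rely on that request alone to stop unneeded work. One option is to apply the call’s time limit on the MCP server too. This is a minimal sketch, not part of the MCP Tasks extension. `TaskRecord` and `should_stop` are hypothetical, and the sketch counts its local limit from when the task started.

```python
from dataclasses import dataclass
from datetime import datetime, timedelta, timezone

CALL_LIMIT = timedelta(hours=24)  # The call can't stay open longer than this.


@dataclass
class TaskRecord:
    """Hypothetical record that an MCP server keeps for each task."""

    started_at: datetime
    cancel_requested: bool = False


def should_stop(task: TaskRecord, now: datetime) -> bool:
    """Return True when the session can no longer use the task's result."""
    if task.cancel_requested:
        return True  # Covers the table's "Yes" cases.
    # No cancel request arrives at the time limit, so check the age locally.
    return now - task.started_at >= CALL_LIMIT


start = datetime(2026, 1, 1, tzinfo=timezone.utc)
task = TaskRecord(started_at=start)
print(should_stop(task, start + timedelta(hours=1)))  # False
print(should_stop(task, start + timedelta(hours=24)))  # True
```

If status checks fail early, this check doesn’t detect it, and the work continues until it finishes or reaches the local limit.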

## Web fetch

A URL in a custom tool’s result might not count as a [URL that appeared in the session](https://platform.claude.com/docs/en/managed-agents/secure-deployment#restrict-web-search-and-web-fetch). If the agent must fetch the URL, confirm that it’s one you expect, and then send it in a `user.message`.
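
The check can be as simple as a host allowlist. This minimal sketch builds a message only for an HTTPS URL on an allowed host. `ALLOWED_HOSTS`, `docs.example.com`, and both functions are hypothetical, and the `content` shape of the event is an assumption to verify against the API reference.

```python
from urllib.parse import urlsplit

ALLOWED_HOSTS = {"docs.example.com"}  # Hypothetical allowlist.


def is_expected_url(url: str) -> bool:
    """Accept only HTTPS URLs whose network location is an allowed host."""
    if any(char.isspace() for char in url):
        return False  # Whitespace could carry extra text into the message.
    try:
        parts = urlsplit(url)
    except ValueError:
        return False
    # Comparing netloc also rejects URLs with credentials or an explicit port.
    return parts.scheme == "https" and parts.netloc.lower() in ALLOWED_HOSTS


def message_for_url(url: str) -> dict:
    """Build a user.message event. The content shape is an assumption."""
    if not is_expected_url(url):
        raise ValueError(f"unexpected URL: {url!r}")
    return {"type": "user.message", "content": [{"type": "text", "text": url}]}


print(is_expected_url("https://docs.example.com/guide"))  # True
print(is_expected_url("https://docs.example.com@evil.test/"))  # False
```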

## OpenTelemetry

A script has no [OpenTelemetry span](https://platform.claude.com/docs/en/api/opentelemetry/spans), and neither does a call that has no event. The span of a call that the API runs is a child of the turn span in which the call runs, and it can overlap model requests. A turn span covers one period of `running`, so a turn that goes idle at `requires_action` has more than one turn span.
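
Because call spans can overlap model requests, adding the durations of a turn span’s children can overstate elapsed time. The following minimal sketch measures the union of the intervals instead. `covered_seconds` is a hypothetical helper, and the `(start, end)` pairs are made-up values in seconds, not real trace data.

```python
def covered_seconds(spans: list[tuple[float, float]]) -> float:
    """Return the time covered by at least one span, counting overlaps once."""
    total = 0.0
    covered_until = float("-inf")
    for start, end in sorted(spans):
        if end <= covered_until:
            continue  # Earlier spans already cover this one.
        total += end - max(start, covered_until)
        covered_until = end
    return total


# Made-up children of one turn span: model request, call, model request.
children = [(0.0, 4.0), (2.0, 7.0), (6.0, 9.0)]
print(sum(end - start for start, end in children))  # 12.0
print(covered_seconds(children))  # 9.0
```

For a turn with several turn spans, pass the children of all of them. The idle time between the spans isn’t counted unless a child span covers it.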