---
title: Build a client for async tools
url: https://platform.claude.com/docs/en/managed-agents/async-tools-tutorial
description: Write a complete program that runs a slow custom tool in the background and messages the agent while the tool runs.
featureMetadata:
  topic:
    title: Managed Agents
    url: https://platform.claude.com/docs/en/managed-agents/overview
  status: beta
  betaHeader: managed-agents-2026-04-01
---

Suppose you ask your release agent to deploy, and then remember that the release note is due. You want the draft now, not after the deploy ends.

In this tutorial, you’ll build a client that uses [async tools](https://platform.claude.com/docs/en/managed-agents/async-tools) to get both the deploy and the draft from one session. You’ll learn how to run a custom tool in the background, send a message while it runs, and tell when the turn is over. It takes about 10 minutes.

## Before you begin

You need the following:

* The [latest version of the SDK](https://platform.claude.com/docs/en/cli-sdks-libraries/overview#latest-versions)
* A credential that the SDK can find, such as your [CLI sign-in](https://platform.claude.com/docs/en/manage-claude/authentication#sign-in-with-the-cli)
* An [agent environment](https://platform.claude.com/docs/en/managed-agents/environments)

## Create the agent

Create an agent with one [custom tool](https://platform.claude.com/docs/en/managed-agents/tools#custom-tools), `deploy`. Async tools need no change to a tool’s definition:

<CodeGroup defaultLanguage="CLI">
  <CodeGroupItem>
    This request sends the access token from your [CLI sign-in](https://platform.claude.com/docs/en/manage-claude/authentication#sign-in-with-the-cli). A workload, such as a CI job, uses a token from [Workload Identity Federation](https://platform.claude.com/docs/en/manage-claude/workload-identity-federation#authenticate-from-your-workload) instead. If you have a Developer API key, [send the key in place of the token](https://platform.claude.com/docs/en/manage-claude/api-keys#run-the-docs-samples-with-a-key).

    ```bash cURL
    curl -fsSL https://api.anthropic.com/v1/agents \
      -H "Authorization: Bearer $(ant auth print-credentials --access-token)" \
      -H "anthropic-version: 2026-10-21" \
      -H "anthropic-beta: managed-agents-2026-04-01" \
      -H "content-type: application/json" \
      -d '{
        "name": "Release Agent",
        "model": "claude-opus-5-6",
        "tools": [
          {
            "type": "custom",
            "name": "deploy",
            "description": "Deploy a Git branch to staging",
            "input_schema": {
              "type": "object",
              "properties": {
                "branch": {"type": "string", "description": "Branch name"}
              },
              "required": ["branch"]
            }
          }
        ]
      }'
    ```
  </CodeGroupItem>

  <CodeGroupItem>
    ```bash CLI
    ant apply agent.md
    ```

    <File filename="agent.md">
      ```markdown
      ---
      name: Release Agent
      model: claude-opus-5-6
      tools:
        - type: custom
          name: deploy
          description: Deploy a Git branch to staging
          input_schema:
            type: object
            properties:
              branch:
                type: string
                description: Branch name
            required:
              - branch
      ---
      ```
    </File>

    The agent’s ID is in `claude-lock.json`.
  </CodeGroupItem>

  ```python Python
  from anthropic import Anthropic

  client = Anthropic()

  agent = client.beta.agents.create(
      name="Release Agent",
      model="claude-opus-5-6",
      tools=[
          {
              "type": "custom",
              "name": "deploy",
              "description": "Deploy a Git branch to staging",
              "input_schema": {
                  "type": "object",
                  "properties": {
                      "branch": {"type": "string", "description": "Branch name"},
                  },
                  "required": ["branch"],
              },
          },
      ],
  )
  print(agent.id)
  ```

  ```typescript TypeScript
  import Anthropic from "@anthropic-ai/sdk";

  const client = new Anthropic();

  const agent = await client.beta.agents.create({
    name: "Release Agent",
    model: "claude-opus-5-6",
    tools: [
      {
        type: "custom",
        name: "deploy",
        description: "Deploy a Git branch to staging",
        input_schema: {
          type: "object",
          properties: { branch: { type: "string", description: "Branch name" } },
          required: ["branch"]
        }
      }
    ]
  });
  console.log(agent.id);
  ```

  ```csharp C#
  using System.Text.Json;
  using Anthropic;
  using Anthropic.Models.Beta.Agents;

  var client = new AnthropicClient();

  var agent = await client.Beta.Agents.Create(new()
  {
      Name = "Release Agent",
      Model = BetaManagedAgentsModel.ClaudeOpus5_6,
      Tools =
      [
          new BetaManagedAgentsCustomToolParams
          {
              Name = "deploy",
              Description = "Deploy a Git branch to staging",
              InputSchema = new()
              {
                  Properties = new Dictionary<string, JsonElement>
                  {
                      ["branch"] = JsonSerializer.SerializeToElement(
                          new { type = "string", description = "Branch name" }
                      ),
                  },
                  Required = ["branch"],
              },
          },
      ],
  });
  Console.WriteLine(agent.ID);
  ```

  ```go Go
  package main

  import (
  	"context"
  	"fmt"

  	"github.com/anthropics/anthropic-sdk-go/v2"
  )

  func main() {
  	client := anthropic.NewClient()
  	ctx := context.Background()

  	agent, err := client.Beta.Agents.New(ctx, anthropic.BetaAgentNewParams{
  		Name: "Release Agent",
  		Model: anthropic.BetaManagedAgentsModelConfigParams{
  			ID: anthropic.BetaManagedAgentsModelClaudeOpus5_6,
  		},
  		Tools: []anthropic.BetaAgentNewParamsToolUnion{{
  			OfCustom: &anthropic.BetaManagedAgentsCustomToolParams{
  				Name:        "deploy",
  				Description: "Deploy a Git branch to staging",
  				InputSchema: anthropic.BetaManagedAgentsCustomToolInputSchemaParam{
  					Properties: map[string]any{
  						"branch": map[string]any{
  							"type":        "string",
  							"description": "Branch name",
  						},
  					},
  					Required: []string{"branch"},
  				},
  			},
  		}},
  	})
  	if err != nil {
  		panic(err)
  	}
  	fmt.Println(agent.ID)
  }
  ```

  ```java Java
  import com.anthropic.client.okhttp.AnthropicOkHttpClient;
  import com.anthropic.core.JsonValue;
  import com.anthropic.models.beta.agents.*;
  import java.util.Map;

  void main() {
      var client = AnthropicOkHttpClient.fromEnv();

      var agent = client.beta().agents().create(AgentCreateParams.builder()
          .name("Release Agent")
          .model(BetaManagedAgentsModel.CLAUDE_OPUS_5_6)
          .addTool(BetaManagedAgentsCustomToolParams.builder()
              .name("deploy")
              .description("Deploy a Git branch to staging")
              .inputSchema(BetaManagedAgentsCustomToolInputSchema.builder()
                  .properties(BetaManagedAgentsCustomToolInputSchema.Properties.builder()
                      .putAdditionalProperty("branch", JsonValue.from(Map.of(
                          "type", "string",
                          "description", "Branch name")))
                      .build())
                  .addRequired("branch")
                  .build())
              .build())
          .build());
      IO.println(agent.id());
  }
  ```

  ```php PHP
  // Start the file with the opening PHP tag
  use Anthropic\Beta\Agents\BetaManagedAgentsCustomToolInputSchema;
  use Anthropic\Beta\Agents\BetaManagedAgentsCustomToolParams;
  use Anthropic\Beta\Agents\BetaManagedAgentsModel;
  use Anthropic\Client;

  require_once __DIR__ . '/vendor/autoload.php';

  $client = new Client();

  $agent = $client->beta->agents->create(
      name: 'Release Agent',
      model: BetaManagedAgentsModel::CLAUDE_OPUS_5_6,
      tools: [
          BetaManagedAgentsCustomToolParams::with(
              name: 'deploy',
              description: 'Deploy a Git branch to staging',
              inputSchema: BetaManagedAgentsCustomToolInputSchema::with(
                  properties: ['branch' => ['type' => 'string', 'description' => 'Branch name']],
                  required: ['branch'],
              ),
          ),
      ],
  );
  echo $agent->id, PHP_EOL;
  ```

  ```ruby Ruby
  require "anthropic"

  client = Anthropic::Client.new

  agent = client.beta.agents.create(
    name: "Release Agent",
    model: Anthropic::Beta::BetaManagedAgentsModel::CLAUDE_OPUS_5_6,
    tools: [
      {
        type: :custom,
        name: "deploy",
        description: "Deploy a Git branch to staging",
        input_schema: {
          type: :object,
          properties: { branch: { type: "string", description: "Branch name" } },
          required: ["branch"]
        }
      }
    ]
  )
  puts agent.id
  ```

  ```rust Rust
  use anthropic::{
      Client,
      types::beta::agents::{
          AgentCreateParams, BetaManagedAgentsCustomToolInputSchema,
          BetaManagedAgentsCustomToolParams, BetaManagedAgentsModel,
      },
  };
  use serde_json::json;

  #[tokio::main]
  async fn main() -> anthropic::Result<()> {
      let client = Client::from_env()?;

      let schema = BetaManagedAgentsCustomToolInputSchema::try_from(json!({
          "type": "object",
          "properties": {
              "branch": { "type": "string", "description": "Branch name" },
          },
          "required": ["branch"],
      }))?;
      let deploy = BetaManagedAgentsCustomToolParams::builder()
          .name("deploy")
          .description("Deploy a Git branch to staging")
          .input_schema(schema)
          .build();
      let params = AgentCreateParams::builder()
          .name("Release Agent")
          .model(BetaManagedAgentsModel::ClaudeOpus5_6)
          .add_tool(deploy)
          .build();
      let agent = client.beta().agents().create(params).await?;
      println!("{}", agent.id);
      Ok(())
  }
  ```
</CodeGroup>

Keep the agent’s ID, which starts with `agent_`.

## Create the session

Create a session for that agent, as [Turn on async tools](https://platform.claude.com/docs/en/managed-agents/async-tools-run#turn-on-async-tools) shows. Keep the session’s ID, which starts with `sesn_`. If the request returns a 400 error, see the [errors for creating a session](https://platform.claude.com/docs/en/managed-agents/async-tools-errors#while-you-create-a-session).
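
You now have two IDs, and they’re easy to mix up. The following minimal Python sketch shows one way to catch that mistake by checking the prefix before you call the API. It assumes that you keep the IDs in environment variables. The helper `read_id`, the variable names `AGENT_ID` and `SESSION_ID`, and the example values are hypothetical and aren’t part of the SDK:

```python
import os
from collections.abc import Mapping


# Hypothetical helper, not part of the SDK
def read_id(name: str, prefix: str, env: Mapping[str, str] = os.environ) -> str:
    """Return the ID stored under `name`, or raise if it lacks the prefix."""
    value = env.get(name, "")
    if not value.startswith(prefix):
        raise ValueError(f"{name} must start with {prefix}")
    return value


# Assumed variable names with placeholder values, in place of the real environment
example_env = {"AGENT_ID": "agent_example", "SESSION_ID": "sesn_example"}
print(read_id("SESSION_ID", "sesn_", example_env))  # sesn_example
```

With the variable set in your shell, `read_id("SESSION_ID", "sesn_")` can replace a hard-coded session ID. The check covers only the prefix, so it can’t tell whether the session exists.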

## Set up the program

This section and the next two each add one part of a single program. Put the parts for your language in order in one new file. The program isn’t complete until you add the last part: before then, it prints nothing, and in Go, Java, and Rust it doesn’t compile.

The first part creates the client and defines a stand-in for your deployment code. The stand-in sleeps for 2 seconds, and then fails if the input has no `branch`. Replace `sesn_...` with your session’s ID:

<CodeGroup exclude="shell:cURL, shell:CLI">
  <CodeGroupItem language="cURL">
    This workflow needs more logic than a single shell command. Use the [Anthropic SDK](https://platform.claude.com/docs/en/cli-sdks-libraries/overview) to run it.
  </CodeGroupItem>

  <CodeGroupItem language="CLI">
    This workflow needs more logic than a single shell command. Use the [Anthropic SDK](https://platform.claude.com/docs/en/cli-sdks-libraries/overview) to run it.
  </CodeGroupItem>

  ```python Python
  import threading
  import time

  from anthropic import Anthropic

  client = Anthropic()

  session_id = "sesn_..."


  def run_deploy(tool_input: dict[str, object]) -> str:
      time.sleep(2)
      if "branch" not in tool_input:
          raise ValueError("branch is required")
      return "Deployed to staging."
  ```

  ```typescript TypeScript
  import Anthropic from "@anthropic-ai/sdk";

  const client = new Anthropic();

  const sessionId = "sesn_...";

  async function runDeploy(input: Record<string, unknown>): Promise<string> {
    await new Promise((resolve) => setTimeout(resolve, 2000));
    if (!("branch" in input)) {
      throw new Error("branch is required");
    }
    return "Deployed to staging.";
  }
  ```

  ```csharp C#
  using System.Text.Json;
  using Anthropic;
  using Anthropic.Models.Beta.Sessions.Events;

  var client = new AnthropicClient();

  var sessionId = "sesn_...";

  static async Task<string> RunDeploy(IReadOnlyDictionary<string, JsonElement> input)
  {
      await Task.Delay(TimeSpan.FromSeconds(2));
      return input.ContainsKey("branch")
          ? "Deployed to staging."
          : throw new ArgumentException("branch is required");
  }
  ```

  ```go Go
  package main

  import (
  	"context"
  	"errors"
  	"fmt"
  	"log"
  	"sync"
  	"time"

  	"github.com/anthropics/anthropic-sdk-go/v2"
  )

  func runDeploy(input map[string]any) (string, error) {
  	time.Sleep(2 * time.Second)
  	if _, ok := input["branch"]; !ok {
  		return "", errors.New("branch is required")
  	}
  	return "Deployed to staging.", nil
  }

  func main() {
  	ctx := context.Background()
  	client := anthropic.NewClient()

  	sessionID := "sesn_..."
  ```

  ```java Java
  import com.anthropic.client.AnthropicClient;
  import com.anthropic.client.okhttp.AnthropicOkHttpClient;
  import com.anthropic.models.beta.sessions.events.BetaManagedAgentsAgentCustomToolUseEvent;
  import com.anthropic.models.beta.sessions.events.BetaManagedAgentsUserCustomToolResultEventParams;
  import com.anthropic.models.beta.sessions.events.BetaManagedAgentsUserMessageEventParams;
  import com.anthropic.models.beta.sessions.events.EventSendParams;
  import java.time.Duration;
  import java.util.concurrent.Executors;

  final AnthropicClient client = AnthropicOkHttpClient.fromEnv();

  final String sessionId = "sesn_...";

  String runDeploy(BetaManagedAgentsAgentCustomToolUseEvent.Input input) throws InterruptedException {
      Thread.sleep(Duration.ofSeconds(2));
      if (!input._additionalProperties().containsKey("branch")) {
          throw new IllegalArgumentException("branch is required");
      }
      return "Deployed to staging.";
  }
  ```

  ```php PHP
  // Start the file with the opening PHP tag
  use Anthropic\Beta\Sessions\Events\ManagedAgentsTextBlock;
  use Anthropic\Beta\Sessions\Events\ManagedAgentsUserCustomToolResultEventParams;
  use Anthropic\Beta\Sessions\Events\ManagedAgentsUserMessageEventParams;
  use Anthropic\Client;

  require_once __DIR__ . '/vendor/autoload.php';

  $client = new Client();

  $sessionId = 'sesn_...';

  $runDeploy = function (mixed $input): string {
      sleep(2);
      if (!is_array($input) || !array_key_exists('branch', $input)) {
          throw new \InvalidArgumentException('branch is required');
      }
      return 'Deployed to staging.';
  };
  ```

  ```ruby Ruby
  require "anthropic"

  client = Anthropic::Client.new

  session_id = "sesn_..."

  run_deploy = lambda do |input|
    sleep 2
    raise ArgumentError, "branch is required" unless input.key?(:branch)
    "Deployed to staging."
  end
  ```

  ```rust Rust
  use std::time::Duration;

  use anthropic::{
      Client,
      types::beta::sessions::events::{
          BetaManagedAgentsAgentCustomToolUseEvent,
          BetaManagedAgentsAgentMessageContentBlock as Block, BetaManagedAgentsEventParams,
          BetaManagedAgentsSessionStatusIdleEventStopReason as StopReason,
          BetaManagedAgentsStreamSessionEvents as Event,
          BetaManagedAgentsUserCustomToolResultEventParams, EventSendParams,
      },
  };
  use serde_json::Value;

  const SESSION_ID: &str = "sesn_...";

  #[tokio::main]
  async fn main() -> anyhow::Result<()> {
      let client = Client::from_env()?;
      serve(&client).await
  }

  async fn run_deploy(input: &Value) -> anyhow::Result<&'static str> {
      tokio::time::sleep(Duration::from_secs(2)).await;
      anyhow::ensure!(input.get("branch").is_some(), "branch is required");
      Ok("Deployed to staging.")
  }
  ```
</CodeGroup>
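
When you replace the stand-in later, keep its contract: return text on success and raise on failure. The following minimal Python sketch shows that contract, assuming that your deploy is a command that takes the branch as its last argument. `DEPLOY_COMMAND` and the 600-second timeout are hypothetical, and the command here only prints a line. The sketch runs on its own and isn’t one of the tutorial’s parts:

```python
import subprocess
import sys

# Hypothetical command: replace it with your real deploy command.
# This one prints a line that includes its argument.
DEPLOY_COMMAND = [
    sys.executable,
    "-c",
    "import sys; print(f'Deployed {sys.argv[1]} to staging.')",
]


def run_deploy(tool_input: dict[str, object]) -> str:
    branch = tool_input.get("branch")
    # Reject a missing branch, and one that the command could read as an option
    if not isinstance(branch, str) or not branch or branch.startswith("-"):
        raise ValueError("branch must be a branch name")
    completed = subprocess.run(
        [*DEPLOY_COMMAND, branch],  # A list of arguments, so no shell parses the branch
        capture_output=True,
        text=True,
        timeout=600,  # Assumed limit in seconds; raises TimeoutExpired when exceeded
        check=True,  # Raises CalledProcessError on a nonzero exit code
    )
    return completed.stdout.strip()


print(run_deploy({"branch": "main"}))  # Deployed main to staging.
```

The timeout turns a deploy that hangs into an exception, so your code still has a failure to report.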

## Run the tool and send its result

Next, add the code that sends a message and the code that runs the tool. If the deploy fails, the program still sends a result, marked as an error, because a call stays open until it has a result:

<CodeGroup exclude="shell:cURL, shell:CLI">
  <CodeGroupItem language="cURL">
    This workflow needs more logic than a single shell command. Use the [Anthropic SDK](https://platform.claude.com/docs/en/cli-sdks-libraries/overview) to run it.
  </CodeGroupItem>

  <CodeGroupItem language="CLI">
    This workflow needs more logic than a single shell command. Use the [Anthropic SDK](https://platform.claude.com/docs/en/cli-sdks-libraries/overview) to run it.
  </CodeGroupItem>

  ```python Python
  def send_message(text: str) -> None:
      client.beta.sessions.events.send(
          session_id,
          events=[{"type": "user.message", "content": [{"type": "text", "text": text}]}],
      )


  def deploy(call_id: str, tool_input: dict[str, object]) -> None:
      try:
          text, is_error = run_deploy(tool_input), False  # Your own code
      except Exception as error:
          text, is_error = f"Deploy failed: {error}", True
      client.beta.sessions.events.send(
          session_id,
          events=[
              {
                  "type": "user.custom_tool_result",
                  "custom_tool_use_id": call_id,
                  "content": [{"type": "text", "text": text}],
                  "is_error": is_error,
              },
          ],
      )
  ```

  ```typescript TypeScript
  async function sendMessage(text: string): Promise<void> {
    await client.beta.sessions.events.send(sessionId, {
      events: [{ type: "user.message", content: [{ type: "text", text }] }]
    });
  }

  async function deploy(callId: string, input: Record<string, unknown>): Promise<void> {
    let text: string;
    let isError = false;
    try {
      text = await runDeploy(input); // Your own code
    } catch (error) {
      text = `Deploy failed: ${error instanceof Error ? error.message : error}`;
      isError = true;
    }
    await client.beta.sessions.events.send(sessionId, {
      events: [
        {
          type: "user.custom_tool_result",
          custom_tool_use_id: callId,
          content: [{ type: "text", text }],
          is_error: isError
        }
      ]
    });
  }
  ```

  ```csharp C#
  Task SendMessage(string text) => client.Beta.Sessions.Events.Send(sessionId, new()
  {
      Events =
      [
          new BetaManagedAgentsUserMessageEventParams
          {
              Content = [new BetaManagedAgentsTextBlock { Text = text }],
          },
      ],
  });

  async Task Deploy(string callId, IReadOnlyDictionary<string, JsonElement> input)
  {
      var (text, isError) = ("", false);
      try
      {
          text = await RunDeploy(input);  // Your own code
      }
      catch (Exception error)
      {
          (text, isError) = ($"Deploy failed: {error.Message}", true);
      }
      try
      {
          await client.Beta.Sessions.Events.Send(sessionId, new()
          {
              Events =
              [
                  new BetaManagedAgentsUserCustomToolResultEventParams
                  {
                      CustomToolUseID = callId,
                      Content = [new BetaManagedAgentsTextBlock { Text = text }],
                      IsError = isError,
                  },
              ],
          });
      }
      catch (Exception error)
      {
          Console.Error.WriteLine(error);
      }
  }
  ```

  ```go Go
  	send := func(event anthropic.BetaManagedAgentsEventParamsUnion) error {
  		_, err := client.Beta.Sessions.Events.Send(ctx, sessionID, anthropic.BetaSessionEventSendParams{
  			Events: []anthropic.BetaManagedAgentsEventParamsUnion{event},
  		})
  		return err
  	}
  	sendMessage := func(text string) {
  		if err := send(anthropic.BetaManagedAgentsEventParamsUnion{
  			OfUserMessage: &anthropic.BetaManagedAgentsUserMessageEventParams{
  				Content: []anthropic.BetaManagedAgentsUserMessageEventParamsContentUnion{{
  					OfText: &anthropic.BetaManagedAgentsTextBlockParam{Text: text},
  				}},
  			},
  		}); err != nil {
  			panic(err)
  		}
  	}
  	deploy := func(callID string, input map[string]any) {
  		text, deployErr := runDeploy(input) // Your own code
  		if deployErr != nil {
  			text = "Deploy failed: " + deployErr.Error()
  		}
  		if err := send(anthropic.BetaManagedAgentsEventParamsUnion{
  			OfUserCustomToolResult: &anthropic.BetaManagedAgentsUserCustomToolResultEventParams{
  				CustomToolUseID: callID,
  				Content: []anthropic.BetaManagedAgentsUserCustomToolResultEventParamsContentUnion{{
  					OfText: &anthropic.BetaManagedAgentsTextBlockParam{Text: text},
  				}},
  				IsError: anthropic.Bool(deployErr != nil),
  			},
  		}); err != nil {
  			log.Print(err)
  		}
  	}
  ```

  ```java Java
  void sendMessage(String text) {
      client.beta().sessions().events().send(
          sessionId,
          EventSendParams.builder()
              .addEvent(BetaManagedAgentsUserMessageEventParams.builder()
                  .addTextContent(text)
                  .build())
              .build());
  }

  void deploy(String callId, BetaManagedAgentsAgentCustomToolUseEvent.Input input) {
      var result = BetaManagedAgentsUserCustomToolResultEventParams.builder()
          .customToolUseId(callId);
      try {
          var output = runDeploy(input);  // Your own code
          result.addTextContent(output)
              .isError(false);
      } catch (Exception error) {
          result.addTextContent("Deploy failed: " + error.getMessage())
              .isError(true);
      }
      client.beta().sessions().events().send(
          sessionId,
          EventSendParams.builder()
              .addEvent(result.build())
              .build());
  }
  ```

  ```php PHP
  // PHP has no built-in threads, so each call runs this command-line script again
  // in its own process. Put this block above any code that creates API resources.
  if (isset($argv[3])) {
      [, $sessionId, $callId, $input] = $argv;
      try {
          [$text, $isError] = [$runDeploy(json_decode($input, true)), false]; // Your own code
      } catch (\Throwable $error) {
          [$text, $isError] = ["Deploy failed: {$error->getMessage()}", true];
      }
      $client->beta->sessions->events->send($sessionId, events: [
          ManagedAgentsUserCustomToolResultEventParams::with(
              customToolUseID: $callId,
              content: [ManagedAgentsTextBlock::with(text: $text)],
              isError: $isError,
          ),
      ]);
      exit;
  }

  $sendMessage = fn (string $text) => $client->beta->sessions->events->send($sessionId, events: [
      ManagedAgentsUserMessageEventParams::with(content: [ManagedAgentsTextBlock::with(text: $text)]),
  ]);
  ```

  ```ruby Ruby
  send_message = lambda do |text|
    client.beta.sessions.events.send_(
      session_id,
      events: [{ type: "user.message", content: [{ type: "text", text: text }] }]
    )
  end

  deploy = lambda do |call_id, input|
    text, is_error = begin
      [run_deploy.call(input), false] # Your own code
    rescue => error
      ["Deploy failed: #{error.message}", true]
    end
    client.beta.sessions.events.send_(
      session_id,
      events: [{
        type: "user.custom_tool_result",
        custom_tool_use_id: call_id,
        content: [{ type: "text", text: text }],
        is_error: is_error
      }]
    )
  end
  ```

  ```rust Rust
  async fn send(client: &Client, event: BetaManagedAgentsEventParams) -> anyhow::Result<()> {
      let params = EventSendParams::builder()
          .session_id(SESSION_ID)
          .events([event])
          .build();
      client.beta().sessions().events().send(params).await?;
      Ok(())
  }

  async fn send_message(client: &Client, text: &str) -> anyhow::Result<()> {
      send(client, BetaManagedAgentsEventParams::user_message(text)).await
  }

  async fn deploy(
      client: Client,
      call: BetaManagedAgentsAgentCustomToolUseEvent,
  ) -> anyhow::Result<()> {
      let result = BetaManagedAgentsUserCustomToolResultEventParams::new(call.id);
      // Your own code
      let result = match run_deploy(&call.input).await {
          Ok(text) => result.content(text),
          Err(error) => result
              .content(format!("Deploy failed: {error}"))
              .is_error(true),
      };
      send(&client, result.into()).await
  }
  ```
</CodeGroup>
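
To check both outcomes without calling the API, you can build the result event apart from sending it. The following minimal Python sketch uses the same event fields as the Python `deploy` function. The names `build_result` and `fake_deploy` and the call IDs are hypothetical. The sketch runs on its own and isn’t one of the tutorial’s parts:

```python
from collections.abc import Callable

ToolInput = dict[str, object]


# Hypothetical helper: runs the tool and returns the event to send
def build_result(
    call_id: str, tool: Callable[[ToolInput], str], tool_input: ToolInput
) -> dict[str, object]:
    try:
        text, is_error = tool(tool_input), False
    except Exception as error:
        # A failure also produces a result, so the call can close
        text, is_error = f"Deploy failed: {error}", True
    return {
        "type": "user.custom_tool_result",
        "custom_tool_use_id": call_id,
        "content": [{"type": "text", "text": text}],
        "is_error": is_error,
    }


# Hypothetical tool: the stand-in without its 2-second sleep
def fake_deploy(tool_input: ToolInput) -> str:
    if "branch" not in tool_input:
        raise ValueError("branch is required")
    return "Deployed to staging."


# Placeholder call IDs. A real ID comes from the agent.custom_tool_use event.
succeeded = build_result("call_1", fake_deploy, {"branch": "main"})
failed = build_result("call_2", fake_deploy, {})
print(succeeded["is_error"], failed["is_error"])  # False True
```

Both paths return an event with the same shape. Only the text and `is_error` depend on how the tool ended.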

## Read the event stream

The last part opens the event stream and asks for a deploy. When the call’s event arrives, the program starts `deploy` in the background and asks for the release note. If the session goes idle with the stop reason `requires_action`, the program keeps reading, because the turn isn’t over while a call [waits on you](https://platform.claude.com/docs/en/managed-agents/async-tools#terms). It stops reading at any other stop reason, or when the session terminates.

The program doesn’t check each call’s [permission outcome](https://platform.claude.com/docs/en/managed-agents/permission-policies#act-on-the-outcome-of-each-call), so use it only with tools on `always_allow`. That’s the default for a custom tool that you create through the API.
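
To see why the loop continues at `requires_action`, you can run it against a fake session first. The following minimal Python sketch is separate from the tutorial’s program and doesn’t call the API. `FakeSession` and `serve` are hypothetical. The sketch uses one possible order of events, and a real session might order its events differently:

```python
import queue
import threading
import time
from typing import Any


class FakeSession:
    """Hypothetical stand-in that queues events in one possible order."""

    def __init__(self) -> None:
        self.events: queue.Queue[dict[str, Any]] = queue.Queue()

    def send_message(self, text: str) -> None:
        if text.startswith("Deploy"):
            self.events.put({"type": "agent.custom_tool_use", "name": "deploy"})
        else:
            # The draft arrives while the deploy call is still open
            self.events.put(
                {
                    "type": "agent.message",
                    "content": [{"type": "text", "text": "Release note draft"}],
                }
            )
            self.events.put(
                {"type": "session.status_idle", "stop_reason": {"type": "requires_action"}}
            )

    def send_result(self, text: str) -> None:
        self.events.put(
            {"type": "agent.message", "content": [{"type": "text", "text": text}]}
        )
        # "end_turn" is the stop reason that shows the turn is over
        self.events.put(
            {"type": "session.status_idle", "stop_reason": {"type": "end_turn"}}
        )


def deploy(session: FakeSession) -> None:
    time.sleep(0.2)  # A slow tool
    session.send_result("Deployed to staging.")


def serve(session: FakeSession) -> list[str]:
    """Read events until the turn is over, and return the lines to print."""
    lines: list[str] = []
    session.send_message("Deploy main to staging.")
    while True:
        event = session.events.get(timeout=5)
        if event["type"] == "agent.custom_tool_use" and event["name"] == "deploy":
            # Run the tool in the background
            threading.Thread(target=deploy, args=(session,)).start()
            session.send_message("While that runs, draft the release note.")
        elif event["type"] == "agent.message":
            for block in event["content"]:
                if block["type"] == "text":
                    lines.append(block["text"])
        elif event["type"] == "session.status_idle":
            # At requires_action, a call waits on you, so keep reading
            if event["stop_reason"]["type"] != "requires_action":
                lines.append(f"Session idle: {event['stop_reason']['type']}")
                return lines


print("\n".join(serve(FakeSession())))
```

In this sketch, the draft arrives before the deploy result. A loop that stopped at the first idle event would miss the message that follows the result. The tutorial’s last part applies the same logic to the real stream: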

<CodeGroup exclude="shell:cURL, shell:CLI">
  <CodeGroupItem language="cURL">
    This workflow needs more logic than a single shell command. Use the [Anthropic SDK](https://platform.claude.com/docs/en/cli-sdks-libraries/overview) to run it.
  </CodeGroupItem>

  <CodeGroupItem language="CLI">
    This workflow needs more logic than a single shell command. Use the [Anthropic SDK](https://platform.claude.com/docs/en/cli-sdks-libraries/overview) to run it.
  </CodeGroupItem>

  ```python Python
  # Open the stream first, then send the user message
  with client.beta.sessions.events.stream(session_id) as stream:
      send_message("Deploy main to staging.")
      for event in stream:
          match event.type:
              case "agent.custom_tool_use" if event.name == "deploy":
                  # Run the tool in the background
                  threading.Thread(target=deploy, args=(event.id, event.input)).start()
                  send_message("While that runs, draft the release note.")
              case "agent.message":
                  for block in event.content:
                      if block.type == "text":
                          print(block.text)
              case "session.status_idle":
                  # At requires_action, a call waits on you, so keep reading
                  if event.stop_reason.type != "requires_action":
                      print(f"Session idle: {event.stop_reason.type}")
                      break
              case "session.status_terminated":
                  break
  ```

  ```typescript TypeScript
  // Open the stream first, then send the user message
  const stream = await client.beta.sessions.events.stream(sessionId);
  await sendMessage("Deploy main to staging.");

  events: for await (const event of stream) {
    switch (event.type) {
      case "agent.custom_tool_use":
        if (event.name === "deploy") {
          // Run the tool in the background
          deploy(event.id, event.input).catch(console.error);
          await sendMessage("While that runs, draft the release note.");
        }
        break;
      case "agent.message":
        for (const block of event.content) {
          if (block.type === "text") {
            console.log(block.text);
          }
        }
        break;
      case "session.status_idle":
        // At requires_action, a call waits on you, so keep reading
        if (event.stop_reason.type !== "requires_action") {
          console.log(`Session idle: ${event.stop_reason.type}`);
          break events;
        }
        break;
      case "session.status_terminated":
        break events;
    }
  }
  ```

  ```csharp C#
  var deploys = new List<Task>();

  // Open the stream first, then send the user message. The raw-response call
  // opens the stream now. The plain call would wait for the first read.
  using var stream = await client.Beta.Sessions.Events.WithRawResponse.StreamStreaming(sessionId);
  await SendMessage("Deploy main to staging.");

  await foreach (var streamEvent in stream.Enumerate())
  {
      if (streamEvent.Value is BetaManagedAgentsAgentCustomToolUseEvent { Name: "deploy" } call)
      {
          // Run the tool in the background
          deploys.Add(Task.Run(() => Deploy(call.ID, call.Input)));
          await SendMessage("While that runs, draft the release note.");
      }
      else if (streamEvent.Value is BetaManagedAgentsAgentMessageEvent message)
      {
          foreach (var block in message.Content)
          {
              if (block.Value is BetaManagedAgentsTextBlock textBlock)
              {
                  Console.WriteLine(textBlock.Text);
              }
          }
      }
      else if (streamEvent.Value is BetaManagedAgentsSessionStatusIdleEvent idle)
      {
          // At requires_action, a call waits on you, so keep reading
          if (idle.StopReason.Value is not BetaManagedAgentsSessionRequiresAction)
          {
              Console.WriteLine($"Session idle: {idle.StopReason.Type.Raw()}");
              break;
          }
      }
      else if (streamEvent.Value is BetaManagedAgentsSessionStatusTerminatedEvent)
      {
          break;
      }
  }
  await Task.WhenAll(deploys);
  ```

  ```go Go
  	var deploys sync.WaitGroup
  	defer deploys.Wait()

  	// Open the stream first, then send the user message
  	stream := client.Beta.Sessions.Events.StreamEvents(ctx, sessionID, anthropic.BetaSessionEventStreamParams{})
  	defer stream.Close()
  	if err := stream.Err(); err != nil {
  		panic(err)
  	}
  	sendMessage("Deploy main to staging.")

  events:
  	for stream.Next() {
  		switch event := stream.Current().AsAny().(type) {
  		case anthropic.BetaManagedAgentsAgentCustomToolUseEvent:
  			if event.Name == "deploy" {
  				// Run the tool in the background. WaitGroup.Go needs Go 1.25 or later.
  				deploys.Go(func() { deploy(event.ID, event.Input) })
  				sendMessage("While that runs, draft the release note.")
  			}
  		case anthropic.BetaManagedAgentsAgentMessageEvent:
  			for _, block := range event.Content {
  				if block.Type == "text" {
  					fmt.Println(block.Text)
  				}
  			}
  		case anthropic.BetaManagedAgentsSessionStatusIdleEvent:
  			// At requires_action, a call waits on you, so keep reading
  			if event.StopReason.Type != "requires_action" {
  				fmt.Printf("Session idle: %s\n", event.StopReason.Type)
  				break events
  			}
  		case anthropic.BetaManagedAgentsSessionStatusTerminatedEvent:
  			break events
  		}
  	}
  	if err := stream.Err(); err != nil {
  		panic(err)
  	}
  }
  ```

  ```java Java
  void main() {
      // Open the stream first, then send the user message
      try (var deploys = Executors.newVirtualThreadPerTaskExecutor();
          var stream = client.beta().sessions().events().streamStreaming(sessionId)) {
          sendMessage("Deploy main to staging.");

          events:
          for (var event : stream) {
              switch (event.type().value()) {
                  case AGENT_CUSTOM_TOOL_USE -> {
                      var call = event.asAgentCustomToolUse();
                      if (call.name().equals("deploy")) {
                          // Run the tool in the background
                          deploys.execute(() -> deploy(call.id(), call.input()));
                          sendMessage("While that runs, draft the release note.");
                      }
                  }
                  case AGENT_MESSAGE -> event.asAgentMessage().content().forEach(block ->
                      block.text().ifPresent(textBlock -> IO.println(textBlock.text())));
                  case SESSION_STATUS_IDLE -> {
                      // At requires_action, a call waits on you, so keep reading
                      var stopReason = event.asSessionStatusIdle().stopReason();
                      if (!stopReason.isRequiresAction()) {
                          IO.println("Session idle: " + stopReason.type().asString());
                          break events;
                      }
                  }
                  case SESSION_STATUS_TERMINATED -> {
                      break events;
                  }
                  default -> {}
              }
          }
      }
  }
  ```

  ```php PHP
  $deploys = [];

  // Open the stream first, then send the user message
  $stream = $client->beta->sessions->events->streamStream($sessionId);
  $sendMessage('Deploy main to staging.');

  foreach ($stream as $event) {
      switch (true) {
          case $event instanceof \Anthropic\Beta\Sessions\Events\ManagedAgentsAgentCustomToolUseEvent:
              if ($event->name === 'deploy') {
                  // Run the tool in the background
                  $input = json_encode($event->input, JSON_THROW_ON_ERROR);
                  $command = [PHP_BINARY, __FILE__, $sessionId, $event->id, $input];
                  $deploys[] = proc_open($command, [], $pipes)
                      ?: throw new \RuntimeException('Could not start the deploy process');
                  $sendMessage('While that runs, draft the release note.');
              }
              break;
          case $event instanceof \Anthropic\Beta\Sessions\Events\ManagedAgentsAgentMessageEvent:
              foreach ($event->content as $block) {
                  if ($block instanceof \Anthropic\Beta\Sessions\Events\ManagedAgentsTextBlock) {
                      echo $block->text, PHP_EOL;
                  }
              }
              break;
          case $event instanceof \Anthropic\Beta\Sessions\Events\ManagedAgentsSessionStatusIdleEvent:
              // At requires_action, a call waits on you, so keep reading
              if (!$event->stopReason instanceof \Anthropic\Beta\Sessions\Events\ManagedAgentsSessionRequiresAction) {
                  echo "Session idle: {$event->stopReason->type}", PHP_EOL;
                  break 2; // Break foreach loop
              }
              break;
          case $event instanceof \Anthropic\Beta\Sessions\Events\ManagedAgentsSessionStatusTerminatedEvent:
              break 2; // Break foreach loop
      }
  }
  $stream->close();
  // Wait for each deploy process to exit
  array_map(proc_close(...), $deploys);
  ```

  ```ruby Ruby
  deploys = []

  # Open the stream first, then send the user message
  stream = client.beta.sessions.events.stream_events(session_id)
  send_message.call("Deploy main to staging.")

  stream.each do |event|
    case event
    when Anthropic::Beta::Sessions::BetaManagedAgentsAgentCustomToolUseEvent
      next unless event.name == "deploy"
      # Run the tool in the background
      deploys << Thread.new { deploy.call(event.id, event.input) }
      send_message.call("While that runs, draft the release note.")
    when Anthropic::Beta::Sessions::BetaManagedAgentsAgentMessageEvent
      event.content.each do |block|
        puts block.text if block.is_a?(Anthropic::Beta::Sessions::BetaManagedAgentsTextBlock)
      end
    when Anthropic::Beta::Sessions::BetaManagedAgentsSessionStatusIdleEvent
      # At requires_action, a call waits on you, so keep reading
      stop_reason = event.stop_reason
      next if stop_reason.is_a?(Anthropic::Beta::Sessions::BetaManagedAgentsSessionRequiresAction)
      puts "Session idle: #{stop_reason.type}"
      break
    when Anthropic::Beta::Sessions::BetaManagedAgentsSessionStatusTerminatedEvent
      break
    end
  end
  # Wait for each deploy thread to finish
  deploys.each(&:join)
  ```

  ```rust Rust
  async fn serve(client: &Client) -> anyhow::Result<()> {
      // Open the stream first, then send the user message
      let events = client.beta().sessions().events();
      let mut stream = events.stream(SESSION_ID).await?;
      send_message(client, "Deploy main to staging.").await?;

      let mut deploys = tokio::task::JoinSet::new();
      while let Some(event) = stream.try_next().await? {
          match event {
              Event::AgentCustomToolUse(call) if call.name == "deploy" => {
                  // Run the tool in the background
                  let deploy = deploy(client.clone(), call);
                  deploys.spawn(async move {
                      if let Err(error) = deploy.await {
                          eprintln!("{error}");
                      }
                  });
                  send_message(client, "While that runs, draft the release note.").await?;
              }
              Event::AgentMessage(message) => {
                  for block in message.content {
                      if let Block::Text(block) = block {
                          println!("{}", block.text);
                      }
                  }
              }
              // At requires_action, a call waits on you, so keep reading
              Event::SessionStatusIdle(idle) => match idle.stop_reason {
                  StopReason::RequiresAction(_) => {}
                  reason => {
                      println!("Session idle: {}", reason.kind());
                      break;
                  }
              },
              Event::SessionStatusTerminated(_) => break,
              _ => {}
          }
      }
      // Wait for each deploy task to finish
      deploys.join_all().await;
      Ok(())
  }
  ```
</CodeGroup>
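
To see the control flow without a session, you can run it against a scripted stream. The following is a minimal sketch, not SDK code: the call ID, the order of the events, and the helper functions are hypothetical stand-ins for the real events and requests.

```python
import threading
import time

sent_messages = []  # Messages the client sends to the agent
sent_results = []  # Call IDs whose results the client has sent
result_sent = threading.Event()


def fake_stream():
    """Scripted events as plain dictionaries."""
    yield {"type": "agent.custom_tool_use", "name": "deploy", "id": "call_1"}
    yield {"type": "session.status_idle", "stop_reason": {"type": "requires_action"}}
    yield {
        "type": "agent.message",
        "content": [{"type": "text", "text": "Here is the release note draft."}],
    }
    result_sent.wait(timeout=5)  # Hold the last events until the result arrives
    yield {
        "type": "agent.message",
        "content": [{"type": "text", "text": "The deploy finished."}],
    }
    yield {"type": "session.status_idle", "stop_reason": {"type": "end_turn"}}


def deploy(call_id):
    """Hypothetical slow tool that records its result when it finishes."""
    time.sleep(0.1)
    sent_results.append(call_id)
    result_sent.set()


def serve(events):
    """Read events until the turn ends, and return the stop reason."""
    workers, stop_reason = [], None
    for event in events:
        if event["type"] == "agent.custom_tool_use" and event["name"] == "deploy":
            # Run the tool in the background so the loop keeps reading
            worker = threading.Thread(target=deploy, args=(event["id"],))
            worker.start()
            workers.append(worker)
            sent_messages.append("While that runs, draft the release note.")
        elif event["type"] == "agent.message":
            for block in event["content"]:
                if block["type"] == "text":
                    print(block["text"])
        elif event["type"] == "session.status_idle":
            # At requires_action, a call waits on you, so keep reading
            if event["stop_reason"]["type"] != "requires_action":
                stop_reason = event["stop_reason"]["type"]
                print(f"Session idle: {stop_reason}")
                break
        elif event["type"] == "session.status_terminated":
            break
    for worker in workers:
        worker.join()  # Wait for any tool that is still running
    return stop_reason


final_reason = serve(fake_stream())
```

The first idle event doesn’t end the loop, because its stop reason is `requires_action`. The loop ends only at the second one.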

## Run the program

Run the program. It prints the agent’s messages, which usually include the draft and the outcome of the deploy. Their wording and order differ from run to run. The last line shows that the turn is over:

```text Output wrap
Session idle: end_turn
```

The `deploy` stand-in can finish before the agent writes the draft. To give the draft time to arrive first, make the stand-in sleep for 60 seconds, and then run the program again with a new session.
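
The deploy and the draft run at the same time, so whichever takes less time arrives first. This rough sketch models that race with two timers. The function name and the delays are hypothetical, and the delays are scaled down so that it finishes in about a second.

```python
import threading


def arrival_order(deploy_seconds, draft_seconds):
    """Hypothetical model: return the order in which the two tasks finish."""
    order = []
    timers = [
        threading.Timer(deploy_seconds, order.append, args=("deploy result",)),
        threading.Timer(draft_seconds, order.append, args=("draft",)),
    ]
    for timer in timers:
        timer.start()  # Both tasks start at the same moment
    for timer in timers:
        timer.join()  # Wait until both have finished
    return order


fast_deploy = arrival_order(deploy_seconds=0.01, draft_seconds=0.3)
slow_deploy = arrival_order(deploy_seconds=0.6, draft_seconds=0.3)
print(fast_deploy)
print(slow_deploy)
```

A longer sleep makes the draft more likely to arrive first, but it doesn’t guarantee the order, because the time the agent takes varies.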

If the last line names another stop reason, see [how a thread goes idle after a stop](https://platform.claude.com/docs/en/managed-agents/async-tools-rules#how-a-thread-goes-idle-after-a-stop).
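
If a script runs the program for you, it can read the stop reason from the last line of output. This is a minimal sketch that assumes the `Session idle:` format the program prints. The `stop_reason_from` helper and the sample output are hypothetical.

```python
PREFIX = "Session idle: "


def stop_reason_from(output):
    """Hypothetical helper: return the stop reason, or None if it's missing."""
    lines = output.strip().splitlines()
    if lines and lines[-1].startswith(PREFIX):
        return lines[-1][len(PREFIX):]
    return None


# Hypothetical sample output from one run
sample = "Here is the release note draft.\nSession idle: end_turn\n"
reason = stop_reason_from(sample)
print(reason)  # prints "end_turn"
```

A result of `None` means that the program exited without printing an idle line, for example because the session terminated.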

## What you built

You built a client that starts a tool when the event for its call arrives, messages the agent while the tool runs, and sends the result when it’s ready.

The program assumes one `deploy` call, no budget, and no other call that waits on you. To use it in your application, replace the stand-in with your own code and [handle failures](https://platform.claude.com/docs/en/managed-agents/async-tools-run#handle-failures), such as a stream that ends early.
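
As a starting point, this sketch shows one way to handle two failures: a stream that ends before the turn is over, and a tool that raises an error. It is not SDK code. The `send_result` callback and the exception class are hypothetical.

```python
class StreamEndedEarly(Exception):
    """Hypothetical error: the stream closed before the turn was over."""


def wait_for_turn_end(events):
    """Return how the turn ended, or raise if the events run out first."""
    for event in events:
        if (
            event["type"] == "session.status_idle"
            and event["stop_reason"]["type"] != "requires_action"
        ):
            return event["stop_reason"]["type"]
        if event["type"] == "session.status_terminated":
            return "terminated"
    raise StreamEndedEarly("The stream closed before the turn was over")


def run_tool(call_id, tool, send_result):
    """Run the tool and send a result whether it succeeds or fails."""
    try:
        text, is_error = tool(), False
    except Exception as error:
        text, is_error = f"Tool failed: {error}", True
    send_result(call_id, text, is_error)  # Hypothetical callback


def broken_deploy():
    raise RuntimeError("staging is unreachable")


results = []
run_tool("call_1", broken_deploy, lambda *result: results.append(result))

try:
    # This stream stops while a call still waits on the client
    wait_for_turn_end(
        [{"type": "session.status_idle", "stop_reason": {"type": "requires_action"}}]
    )
    ended_early = False
except StreamEndedEarly:
    ended_early = True  # Decide here whether to reconnect or give up
```

Sending a result on failure tells the agent what went wrong and doesn’t leave the call waiting on you.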

## Next steps

<CardGroup cols={2}>
  <Card title="Use async tools safely" icon="lock" href="https://platform.claude.com/docs/en/managed-agents/async-tools-safety">
    Keep a risky step from running before its approval.
  </Card>

  <Card title="Manage a session with async tools" icon="settings" href="https://platform.claude.com/docs/en/managed-agents/async-tools-manage">
    Send a message, end work early, or reconnect.
  </Card>
</CardGroup>