---
title: Errors in sessions with async tools
url: https://platform.claude.com/docs/en/managed-agents/async-tools-errors
description: Find the cause of and the fix for errors that you can get in a session with async tools.
featureMetadata:
  topic:
    title: Managed Agents
    url: https://platform.claude.com/docs/en/managed-agents/overview
  status: beta
  betaHeader: managed-agents-2026-04-01
---

This page lists the errors that the API returns or reports for a session with [async tools](https://platform.claude.com/docs/en/managed-agents/async-tools). For what “open,” “stop,” and “waits on you” mean, see the [async tools terms](https://platform.claude.com/docs/en/managed-agents/async-tools#terms).

## While you create a session

Each of these errors has the HTTP status 400. The first two have the error code `async_tools_unsupported`, and their headings quote part of the error message.

### `does not support async tools`

Choose a model that [supports async tools](https://platform.claude.com/docs/en/managed-agents/async-tools#availability-feature-support), or omit `async_tools` (`asyncTools` in Java and PHP; `AsyncTools` in C# and Go).

**Cause:** The model that the message names doesn’t support async tools. The API checks the agent’s model after any [configuration overrides](https://platform.claude.com/docs/en/managed-agents/sessions#override-agent-configuration-for-a-session). It also checks the model of each [predefined agent](https://platform.claude.com/docs/en/managed-agents/multiagent-orchestration#predefined-and-inline-agents) that the agent lists, even one that the session never starts. It doesn’t check the advisor’s model.
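
To catch this error before you send the request, you can repeat the check in your own code. The following minimal sketch shows which models the check covers. The function, its parameters, and the model names are hypothetical, and it assumes that you keep your own list of supported models.

```python
from typing import Iterable, Optional


# Hypothetical helper, not part of any SDK.
def find_unsupported_models(
    agent_model: str,
    predefined_agent_models: Iterable[str],
    supported_models: set[str],
    override_model: Optional[str] = None,
) -> list[str]:
    """Return the checked models that are missing from supported_models."""
    # A configuration override replaces the agent's model before the check.
    effective_model = override_model if override_model is not None else agent_model
    # Every listed predefined agent counts, even one that never starts.
    # The advisor's model isn't checked, so it isn't a parameter.
    checked = {effective_model, *predefined_agent_models}
    return sorted(checked - supported_models)


# Placeholder model names (assumption).
unsupported = find_unsupported_models(
    agent_model="model-a",
    predefined_agent_models=["model-b", "model-c"],
    supported_models={"model-a", "model-b"},
)
print(unsupported)  # ['model-c']
```

In this example, the agent’s own model is supported, but one predefined agent’s model isn’t, so the request would still fail.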

### `is not available for this session`

Omit `async_tools` (`asyncTools` in Java and PHP; `AsyncTools` in C# and Go), or contact support.

**Cause:** Anthropic doesn’t offer async tools to the caller or for the session’s configuration, or it has stopped offering them. If Anthropic stops offering async tools for new sessions, existing sessions keep them.
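
Both `async_tools_unsupported` errors share a status and a code, so one way to tell them apart is by the quoted part of the message. The following is a minimal sketch. The function and its return labels are hypothetical, and it assumes that you already extracted the status, code, and message from the error response.

```python
# Hypothetical helper; the return labels are illustrative.
def diagnose_create_error(status: int, code: str, message: str) -> str:
    """Classify an error from a request to create a session."""
    if status != 400 or code != "async_tools_unsupported":
        return "other"
    if "does not support async tools" in message:
        # Fix: choose a supported model, or omit async_tools.
        return "model_unsupported"
    if "is not available for this session" in message:
        # Fix: omit async_tools, or contact support.
        return "not_offered"
    return "other"


# The message is only the quoted fragment, not a full API message.
diagnosis = diagnose_create_error(
    400, "async_tools_unsupported", "is not available for this session"
)
print(diagnosis)  # not_offered
```

The sketch checks the code before the message and falls back to `other`, so a change in the message wording doesn’t produce a wrong diagnosis.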

### The request sets the field to `null`

To create the session without async tools, omit `async_tools` or set it to `{"type": "disabled"}`. In both cases, the field is `{"type": "disabled"}` in the response.

**Cause:** The API doesn’t accept `"async_tools": null`.
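
If you build the JSON body yourself, an unset value can serialize to `null`. For example, Python’s `json` module writes `None` as `null`. The following minimal sketch drops the key instead. The function and the `agent` field with its placeholder value are assumptions for illustration.

```python
import json
from typing import Optional


# Hypothetical helper, not part of any SDK.
def build_session_body(base: dict, async_tools: Optional[dict] = None) -> dict:
    """Copy base and include async_tools only when it has a value."""
    body = dict(base)
    # Remove any existing entry so that a None value never reaches the JSON.
    body.pop("async_tools", None)
    if async_tools is not None:
        body["async_tools"] = async_tools
    return body


# The "agent" field and its value are placeholders (assumption).
base = {"agent": "AGENT_ID", "async_tools": None}

omitted = json.dumps(build_session_body(base))
disabled = json.dumps(build_session_body(base, {"type": "disabled"}))
print(omitted)   # {"agent": "AGENT_ID"}
print(disabled)  # {"agent": "AGENT_ID", "async_tools": {"type": "disabled"}}
```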

## While you send a message

The API can reject a `user.message` event in cases such as these:

| Cause | Status | Fix |
| ----- | ----- | ----- |
| The request also has a `user.interrupt` or `user.define_outcome` event while the session is at `requires_action`. | 400 | Send the interrupt in its own request. Answer the calls that wait on you before you define an outcome. |
| The session reached its budget. | 400 | [Raise or remove the budget](https://platform.claude.com/docs/en/managed-agents/budgets#resume-a-session-at-its-budget). |
| The request uses a credential that Anthropic issued to the agent’s environment or limited to one session. | 403 or 400 | Send the message from your application instead. |
| The workspace doesn’t allow the session’s [inference geography](https://platform.claude.com/docs/en/manage-claude/data-residency). An answer to a call might get this error too. | 400 | Allow the geography again. You can still interrupt the agent. |
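
The fix in the first row can be sketched as a step that splits your events before you send them. This minimal sketch assumes that each event is a dictionary with a `type` key. The function and its parameters are hypothetical.

```python
# Hypothetical helper; assumes each event is a dict with a "type" key.
def plan_requests(
    events: list[dict], at_requires_action: bool
) -> tuple[list[list[dict]], list[dict]]:
    """Return (batches to send in order, events to hold back)."""
    if not at_requires_action:
        return ([list(events)] if events else []), []

    batches: list[list[dict]] = []
    current: list[dict] = []
    held: list[dict] = []
    for event in events:
        if event["type"] == "user.interrupt":
            # Close the batch in progress, then send the interrupt alone.
            if current:
                batches.append(current)
                current = []
            batches.append([event])
        elif event["type"] == "user.define_outcome":
            # Hold the outcome until the calls are answered.
            held.append(event)
        else:
            current.append(event)
    if current:
        batches.append(current)
    return batches, held


batches, held = plan_requests(
    [
        {"type": "user.interrupt"},
        {"type": "user.message"},
        {"type": "user.define_outcome"},
    ],
    at_requires_action=True,
)
print([[e["type"] for e in batch] for batch in batches])
# [['user.interrupt'], ['user.message']]
print([e["type"] for e in held])
# ['user.define_outcome']
```

Each batch becomes one request, and the batches keep the original order of the events.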

## While the session runs

These errors appear as events on the session’s stream.

### The session stays `running` after a `session.error` event

This is expected while scripts are open. To end them, [interrupt the agent](https://platform.claude.com/docs/en/managed-agents/async-tools-manage#interrupt-the-agent).

**Cause:** Many errors [stop the agent but leave its scripts open](https://platform.claude.com/docs/en/managed-agents/async-tools-rules#if-a-turn-stops-while-scripts-are-open).
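
Because the status alone doesn’t tell you that the agent stopped, your stream handler can decide whether to end the scripts. The following is a minimal sketch. The function and the `keep_scripts` flag are hypothetical, and it assumes that an interrupt event needs only its `type`.

```python
# Hypothetical helper; keep_scripts is your application's own policy flag.
def events_after_error(
    event_type: str, session_status: str, keep_scripts: bool
) -> list[dict]:
    """Return the events to send in response to a stream event."""
    still_running_after_error = (
        event_type == "session.error" and session_status == "running"
    )
    if still_running_after_error and not keep_scripts:
        # Assumption: the interrupt event carries only its type.
        return [{"type": "user.interrupt"}]
    # Send nothing, so any open scripts stay open.
    return []


to_send = events_after_error("session.error", "running", keep_scripts=False)
print(to_send)  # [{'type': 'user.interrupt'}]
```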

### `model_request_failed_error`

This error type isn’t specific to async tools: other failed model requests have it too. In a session with async tools, also check these causes:

* **The Messages API refuses async tools for the thread’s model or for your organization:** Interrupt the agent to end its open scripts. Then, create a new session without async tools or, if the model is the cause, with a supported model.
* **The workspace doesn’t allow the session’s inference geography:** Allow the geography again, and then send a message. The error’s message doesn’t name the geography.

For what these errors do to open scripts, see [If an error ends the scripts](https://platform.claude.com/docs/en/managed-agents/async-tools-rules#if-an-error-ends-the-scripts).
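
The two causes and their fixes can be sketched as a decision function. Because the message doesn’t name the geography, this minimal sketch assumes that you look up the session’s geography and the workspace’s allowed geographies yourself. The function, its parameters, the order of the checks, and the geography names are hypothetical.

```python
# Hypothetical helper; you supply each input from your own records.
def recovery_steps(
    org_allowed: bool,
    model_supported: bool,
    session_geography: str,
    allowed_geographies: set[str],
) -> list[str]:
    """Return the steps to recover from model_request_failed_error."""
    if not org_allowed:
        # A different model doesn't help when the organization is the cause.
        return ["interrupt", "create session without async tools"]
    if not model_supported:
        # Creating the session without async tools also works here.
        return ["interrupt", "create session with a supported model"]
    if session_geography not in allowed_geographies:
        return ["allow the geography", "send a message"]
    # Neither cause applies; treat it like any other failed model request.
    return []


# Placeholder geography names (assumption).
steps = recovery_steps(True, True, "geo-a", {"geo-b"})
print(steps)  # ['allow the geography', 'send a message']
```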

### A call has an error result that you didn’t send

Stop the call’s work in your own code if it must not continue.

**Cause:** The server [closed the call](https://platform.claude.com/docs/en/managed-agents/async-tools-rules#if-the-server-closes-a-call), for example because of an interrupt. A denied call also gets an error result, and so does a built-in or MCP call that fails.
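
One way to stop the work is to keep a cancel flag for each call that your code runs. The following minimal sketch uses `threading.Event` for the flag. The `CallTracker` class, its methods, and the call IDs are hypothetical, and it assumes that you can match an error result to its call by ID.

```python
import threading


# Hypothetical class, not part of any SDK.
class CallTracker:
    """Track calls that your code runs and hasn't answered yet."""

    def __init__(self) -> None:
        self._lock = threading.Lock()
        self._flags: dict[str, threading.Event] = {}

    def start(self, call_id: str) -> threading.Event:
        """Register a call and return the flag that its worker checks."""
        flag = threading.Event()
        with self._lock:
            self._flags[call_id] = flag
        return flag

    def mark_answered(self, call_id: str) -> None:
        """Forget a call just before you send your own result."""
        with self._lock:
            self._flags.pop(call_id, None)

    def on_error_result(self, call_id: str) -> bool:
        """Signal the worker to stop. Return True if the call was tracked."""
        with self._lock:
            flag = self._flags.pop(call_id, None)
        if flag is None:
            # You already answered the call, or your code never ran it.
            return False
        flag.set()
        return True


tracker = CallTracker()
cancelled = tracker.start("call-1")  # Placeholder call ID (assumption).
tracker.on_error_result("call-1")
print(cancelled.is_set())  # True
```

The worker checks `cancelled.is_set()` between steps and returns when it’s true. Error results for built-in or MCP calls have no flag, so the tracker ignores them.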

## Next steps

<CardGroup cols={2}>
  <Card title="Claude API errors" icon="info" href="https://platform.claude.com/docs/en/api/errors">
    Look up errors that aren’t specific to async tools.
  </Card>
</CardGroup>