---
title: Manage a session with async tools
url: https://platform.claude.com/docs/en/managed-agents/async-tools-manage
description: Send a message, get a report, end work early, or reconnect while a session's tool calls run.
featureMetadata:
  topic:
    title: Managed Agents
    url: https://platform.claude.com/docs/en/managed-agents/overview
  status: beta
  betaHeader: managed-agents-2026-04-01
---

Suppose a deploy has been running for 10 minutes. Your user asks how far it has gotten and then cancels it. Both requests arrive while the deploy is still in progress.

This page covers the tasks that come up in a session with [async tools](https://platform.claude.com/docs/en/managed-agents/async-tools) while the agent’s [scripts and tool calls are open](https://platform.claude.com/docs/en/managed-agents/async-tools#terms).

## Before you begin

You need a session and a client that answers its tool calls, as [Run a session with async tools](https://platform.claude.com/docs/en/managed-agents/async-tools-run) describes.

## Send a message while calls are open

You can send a `user.message` event without waiting for the session to go idle. The agent might read it and respond before its scripts end, or it might read it later, so the reply might not come until a script produces output. If the agent starts a script or a wait in the same response, the reply might never reach you as an `agent.message` event. See [Get a report from the agent](https://platform.claude.com/docs/en/managed-agents/async-tools-manage#get-a-report-from-the-agent).

A message doesn’t allow or deny a call. It also doesn’t close a call or end a script, except after some kinds of turn stop. See [what each stop does to scripts](https://platform.claude.com/docs/en/managed-agents/async-tools-rules#if-a-turn-stops-while-scripts-are-open).

The API accepts a `user.message` even at `requires_action`, but it still [rejects a message in a few cases](https://platform.claude.com/docs/en/managed-agents/async-tools-errors#while-you-send-a-message).
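The following minimal sketch sends a message right away and waits only a limited time for an `agent.message` event, because one might never arrive. The `send` coroutine and the `events` queue are assumptions for illustration, not SDK names.

```python
import asyncio


async def ask(send, events, text, timeout):
    """Send text now and return the next agent.message event, or None.

    Hypothetical inputs: `send` posts one event to the session, and `events`
    is an asyncio.Queue that receives a copy of each streamed event.
    """
    # content is a list of text blocks.
    await send({"type": "user.message", "content": [{"type": "text", "text": text}]})

    async def next_agent_message():
        while True:
            event = await events.get()
            if event["type"] == "agent.message":
                return event
            # Other events are skipped here. The code that answers tool calls
            # must read its own copy of the stream.

    try:
        return await asyncio.wait_for(next_agent_message(), timeout)
    except asyncio.TimeoutError:
        # No agent.message arrived within the time limit.
        return None
```

The next `agent.message` event isn’t necessarily the reply to your message, and `None` doesn’t mean that the agent missed it.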

A [`system.message`](https://platform.claude.com/docs/en/managed-agents/events-and-streaming#send-system-messages) that you send with a call’s result can take effect before the agent reads the script’s output.

## Get a report from the agent

Text that the agent writes in the same response as a script or a wait might not appear as an `agent.message` event. To make a report more likely while scripts are open, send a message that asks for one.

Because a call has only one result, a custom tool can’t send progress while it runs. To give the agent an update, send a message instead. The primary thread reads it, even if a subagent made the call.
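As a minimal sketch, a multistep tool can report each finished step as a message and keep its single result for the end. The `send` function and the `MessageRejected` exception are assumptions for illustration.

```python
class MessageRejected(Exception):
    """Hypothetical error that `send` raises when the API rejects a message."""


def text_content(text):
    # content is a list of text blocks.
    return [{"type": "text", "text": text}]


def run_with_updates(send, call_id, steps):
    """Run each step, send progress messages between steps, then send one result.

    Hypothetical inputs: `send` posts one event, and `steps` is a list of
    functions that take no arguments.
    """
    total = len(steps)
    for done, step in enumerate(steps, start=1):
        step()
        if done < total:
            # Name the call: the primary thread reads this message even if a
            # subagent made the call.
            update = f"Progress on call {call_id}: {done} of {total} steps done."
            try:
                send({"type": "user.message", "content": text_content(update)})
            except MessageRejected:
                pass  # A rejected update shouldn't stop the work.

    # The call gets exactly one result.
    send({
        "type": "user.custom_tool_result",
        "custom_tool_use_id": call_id,
        "content": text_content(f"All {total} steps done."),
    })
```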

## End a custom tool call early

Set your own [time limit for each call](https://platform.claude.com/docs/en/managed-agents/async-tools-rules#how-scripts-run) that your code answers. The agent might call the tool again after you end a call, so make the tool safe to call more than once. To end a call at your time limit or at a user’s request, follow these steps:

1. Stop the work in your own code.
2. Send a [`user.custom_tool_result` event](https://platform.claude.com/docs/en/managed-agents/events-and-streaming#return-a-custom-tool-result) with `is_error` (java, php: `isError`; csharp, go: `IsError`) set to `true`. In its text, say that you stopped the call and whether you know the outcome.

The script that made the call gets the error, and the agent’s other scripts continue. If the call still waits for your confirmation, deny it instead of sending a result.
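A minimal sketch of both steps, assuming that your tool’s work is a cancelable coroutine, might look like the following. The `send` coroutine and the `user_cancel` event are assumptions for illustration.

```python
import asyncio


async def answer_call(send, call_id, work, limit, user_cancel):
    """Run work() and send one result, ending early at the limit or on request.

    Hypothetical inputs: `send` posts one event, `work` is a coroutine function
    that returns text, and `user_cancel` is an asyncio.Event.
    """
    task = asyncio.create_task(work())
    cancel = asyncio.create_task(user_cancel.wait())
    done, _ = await asyncio.wait(
        {task, cancel}, timeout=limit, return_when=asyncio.FIRST_COMPLETED
    )
    cancel.cancel()

    if task in done:
        error = task.exception()
        is_error = error is not None
        text = f"The call failed: {error}" if is_error else task.result()
    else:
        # Step 1: stop the work and wait until the task has finished.
        task.cancel()
        await asyncio.gather(task, return_exceptions=True)
        reason = "at the user's request" if cancel in done else f"after {limit} seconds"
        is_error = True
        text = f"Stopped the call {reason}. The outcome is unknown."

    # Step 2: send the result, with is_error set when the call didn't succeed.
    await send({
        "type": "user.custom_tool_result",
        "custom_tool_use_id": call_id,
        "content": [{"type": "text", "text": text}],
        "is_error": is_error,
    })
```

Canceling the task stops only the coroutine. If it started an external job, such as a deploy, stop that job too.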

## Interrupt the agent

A [`user.interrupt` event](https://platform.claude.com/docs/en/managed-agents/events-and-streaming#interrupt-the-agent) ends every open script of the threads that it reaches and closes their open calls. To find which threads an interrupt reaches, see [Interrupt a session thread](https://platform.claude.com/docs/en/managed-agents/session-threads#interrupt-a-session-thread).
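An interrupt closes calls on the server, but work in your own process keeps running until you stop it. The following minimal sketch pairs the interrupt with local cleanup. The `send` coroutine, the `running` record, and the `reached` set are assumptions for illustration, and the event omits any field that targets a thread.

```python
import asyncio


async def interrupt(send, running, reached):
    """Interrupt the agent and cancel local work for the calls that it closes.

    Hypothetical inputs: `send` posts one event, `running` maps a call ID to
    (thread ID, asyncio task), and `reached` holds the IDs of the threads
    that the interrupt reaches.
    """
    await send({"type": "user.interrupt"})

    closed = [
        call_id
        for call_id, (thread_id, _) in running.items()
        if thread_id in reached
    ]
    # Remove those calls from the record and cancel their tasks.
    tasks = [running.pop(call_id)[1] for call_id in closed]
    for task in tasks:
        task.cancel()
    # Wait until every canceled task has finished.
    await asyncio.gather(*tasks, return_exceptions=True)
    return closed
```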

## Ask the agent to end one script

To end only part of the primary thread’s work, send a `user.message` that asks the agent to end that part. The agent can list the thread’s open scripts and end one of them. The server then [closes that script’s open calls](https://platform.claude.com/docs/en/managed-agents/async-tools-rules#if-the-server-closes-a-call). The agent might not act on your request, so if a script must end, [interrupt the agent](https://platform.claude.com/docs/en/managed-agents/async-tools-manage#interrupt-the-agent).
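One way to combine the two options, sketched here under assumptions, is to ask first and interrupt only if the script must end and is still open after a grace period. The `send` coroutine, the `script_ended` event, and the grace period are hypothetical.

```python
import asyncio


async def end_script(send, description, script_ended, grace, must_end):
    """Ask the agent to end one script, and interrupt as a fallback.

    Hypothetical inputs: `send` posts one event, and `script_ended` is an
    asyncio.Event that your code sets when it sees the script's calls close.
    """
    request = f"End the script that {description}. Keep the other scripts running."
    # content is a list of text blocks.
    await send({"type": "user.message", "content": [{"type": "text", "text": request}]})

    try:
        await asyncio.wait_for(script_ended.wait(), grace)
        return "ended"
    except asyncio.TimeoutError:
        if not must_end:
            return "still open"
        # The agent didn't end the script in time, so interrupt it.
        await send({"type": "user.interrupt"})
        return "interrupted"
```

The fallback is broader than the request: it ends every open script of the threads that it reaches, not only the one that you described.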

## Reconnect to a session

Follow [Reconnect without missing events](https://platform.claude.com/docs/en/managed-agents/events-and-streaming#reconnect-without-missing-events), but don’t skip the calls in the history. A call can wait on you while the thread is `running`, so the latest idle event might not list it.

To find and answer the calls that still wait on you, follow these steps:

1. [List the threads](https://platform.claude.com/docs/en/managed-agents/session-threads#list-threads), and then [list the events of each thread](https://platform.claude.com/docs/en/managed-agents/session-threads#session-thread-events) from the start. An event can become readable later than an event that follows it, so you might miss a call if you resume from the last event that you read.
2. Collect the custom tool calls and the calls whose `evaluated_permission` (java, php: `evaluatedPermission`; csharp, go: `EvaluatedPermission`) is `ask`. The primary thread also lists its subagents’ calls, so keep only one entry for each call.
3. Drop each call that has a result on the thread that made it. Also, drop each built-in or MCP call that has a confirmation there.
4. Drop each call that a `terminated` thread made, because that thread accepts no further input.
5. Drop each call that an idle thread made if that thread’s latest `session.thread_status_idle` event has `retries_exhausted`. Match the event to the thread by `session_thread_id` (java: `sessionThreadId`; php: `sessionThreadID`; csharp, go: `SessionThreadID`). The server [closes those calls when the thread next runs](https://platform.claude.com/docs/en/managed-agents/async-tools-rules#if-an-error-comes-as-a-thread-starts-to-run-again).
6. Check the rest against your own [record of the calls that you started](https://platform.claude.com/docs/en/managed-agents/async-tools-run#handle-failures), and don’t start a recorded call again. Send its result when you have it. If the work was lost, send an error result that says the outcome is unknown.
7. Answer the calls that are left. A custom tool call that you already allowed still shows `ask`, so run it and [return a custom tool result](https://platform.claude.com/docs/en/managed-agents/events-and-streaming#return-a-custom-tool-result) without another confirmation.
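Steps 2 through 7 can be sketched as a filter over the histories that step 1 returns. The sketch assumes that you first normalize the events: the `call`, `result`, and `confirmation` types and the `id`, `owner`, `custom`, `call_id`, `allowed`, `time`, and `stop` fields are hypothetical.

```python
def plan_after_reconnect(threads, history, started):
    """Return {call ID: action} for the calls that still wait on you.

    Hypothetical inputs: `threads` maps a thread ID to its status, `history`
    maps a thread ID to its full list of normalized events, and `started` is
    your record of the call IDs that you started.
    """
    calls, results, confirmations, last_idle = {}, set(), {}, {}
    for thread_id, events in history.items():
        for event in events:
            kind = event["type"]
            if kind == "call":
                # Step 2: keep one entry for each custom or "ask" call.
                if event["custom"] or event.get("evaluated_permission") == "ask":
                    calls.setdefault(event["id"], event)
            elif kind == "result":
                results.add((thread_id, event["call_id"]))
            elif kind == "confirmation":
                confirmations[(thread_id, event["call_id"])] = event["allowed"]
            elif kind == "session.thread_status_idle":
                # Keep the latest idle event for the thread that it names.
                owner = event["session_thread_id"]
                if owner not in last_idle or event["time"] > last_idle[owner]["time"]:
                    last_idle[owner] = event

    plan = {}
    for call_id, call in calls.items():
        owner = call["owner"]  # The thread that made the call.
        key = (owner, call_id)
        status = threads[owner]
        if key in results or (not call["custom"] and key in confirmations):
            continue  # Step 3: already answered on the thread that made it.
        if status == "terminated":
            continue  # Step 4: the thread accepts no further input.
        if status == "idle" and last_idle.get(owner, {}).get("stop") == "retries_exhausted":
            continue  # Step 5: the server closes these calls later.
        if call_id in started:
            plan[call_id] = "send result"  # Step 6: don't start it again.
        elif call.get("evaluated_permission") == "ask" and not confirmations.get(key):
            plan[call_id] = "confirm"  # Step 7: allow or deny it.
        else:
            plan[call_id] = "run"  # Step 7: custom call that needs no confirmation.
    return plan
```

The sketch doesn’t treat a custom tool call that you denied as a separate case. For `send result`, send the real result when you have it, or an error result if the work was lost.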