---
title: Run a session with async tools
url: https://platform.claude.com/docs/en/managed-agents/async-tools-run
description: Turn on async tools when you create a session, and answer each tool call when its event arrives.
featureMetadata:
  topic:
    title: Managed Agents
    url: https://platform.claude.com/docs/en/managed-agents/overview
  status: beta
  betaHeader: managed-agents-2026-04-01
---

Suppose your agent goes quiet for minutes each time it calls a slow tool. Your users can’t ask it anything until the tool returns.

With [async tools](https://platform.claude.com/docs/en/managed-agents/async-tools), the agent can keep working and respond to your messages while its tool calls run. It makes those calls from short scripts that it writes. Turn async tools on when you create a session, and then answer each tool call when its event arrives.

## Before you begin

To use async tools, you need the following:

* A [configured agent](https://platform.claude.com/docs/en/managed-agents/agent-setup) whose model [supports async tools](https://platform.claude.com/docs/en/managed-agents/async-tools#availability-feature-support)
* A supported model on each [predefined agent](https://platform.claude.com/docs/en/managed-agents/multiagent-orchestration#predefined-and-inline-agents) that the agent lists for subagents or workflows
* An [agent environment](https://platform.claude.com/docs/en/managed-agents/environments)
* The [latest version](https://platform.claude.com/docs/en/cli-sdks-libraries/overview#latest-versions) of the SDK or the CLI

## Turn on async tools

Set `async_tools` (java, php: `asyncTools`; csharp, go: `AsyncTools`) to `{"type": "enabled"}` when you create the session. You can’t change this setting afterward, and it can add [runtime and token costs](https://platform.claude.com/docs/en/managed-agents/async-tools-run#cost-and-budgets). To limit the cost, set a [session budget](https://platform.claude.com/docs/en/managed-agents/budgets) in the same request, because you can’t add one later. The following example sets no budget. Its SDK versions expect an existing `client`, `agent`, and `environment`, and its shell versions read `AGENT_ID` and `ENVIRONMENT_ID`:

<CodeGroup>
  <CodeGroupItem>
    This request sends the access token from your [CLI sign-in](https://platform.claude.com/docs/en/manage-claude/authentication#sign-in-with-the-cli). A workload, such as a CI job, uses a token from [Workload Identity Federation](https://platform.claude.com/docs/en/manage-claude/workload-identity-federation#authenticate-from-your-workload) instead. If you have a Developer API key, [send the key in place of the token](https://platform.claude.com/docs/en/manage-claude/api-keys#run-the-docs-samples-with-a-key).

    ```bash cURL
    curl -sS --fail-with-body https://api.anthropic.com/v1/sessions \
      -H "Authorization: Bearer $(ant auth print-credentials --access-token)" \
      -H "anthropic-version: 2026-10-21" \
      -H "anthropic-beta: managed-agents-2026-04-01" \
      -H "content-type: application/json" \
      -d '{
        "agent": "'"$AGENT_ID"'",
        "environment_id": "'"$ENVIRONMENT_ID"'",
        "async_tools": {"type": "enabled"}
      }'
    ```
  </CodeGroupItem>

  ```bash CLI
  ant beta:sessions create \
    --agent "$AGENT_ID" \
    --environment-id "$ENVIRONMENT_ID" \
    --async-tools '{type: enabled}'
  ```

  ```python Python
  session = client.beta.sessions.create(
      agent=agent.id,
      environment_id=environment.id,
      async_tools={"type": "enabled"},
  )
  print(session.id, session.async_tools.type)  # sesn_01... enabled
  ```

  ```typescript TypeScript
  const session = await client.beta.sessions.create({
    agent: agent.id,
    environment_id: environment.id,
    async_tools: { type: "enabled" }
  });
  console.log(session.id, session.async_tools.type); // sesn_01... enabled
  ```

  ```csharp C#
  var session = await client.Beta.Sessions.Create(new()
  {
      Agent = agent.ID,
      EnvironmentID = environment.ID,
      AsyncTools = new BetaManagedAgentsSessionAsyncToolsEnabledParams(),
  });
  Console.WriteLine($"{session.ID} {session.AsyncTools.Type.Raw()}");  // sesn_01... enabled
  ```

  ```go Go
  session, err := client.Beta.Sessions.New(ctx, anthropic.BetaSessionNewParams{
  	Agent: anthropic.BetaSessionNewParamsAgentUnion{
  		OfString: anthropic.String(agent.ID),
  	},
  	EnvironmentID: environment.ID,
  	AsyncTools: anthropic.BetaManagedAgentsSessionAsyncToolsParamsUnion{
  		OfEnabled: &anthropic.BetaManagedAgentsSessionAsyncToolsEnabledParams{},
  	},
  })
  if err != nil {
  	panic(err)
  }
  fmt.Println(session.ID, session.AsyncTools.Type) // sesn_01... enabled
  ```

  ```java Java
  var session = client.beta().sessions().create(SessionCreateParams.builder()
      .agent(agent.id())
      .environmentId(environment.id())
      .asyncTools(BetaManagedAgentsSessionAsyncToolsEnabledParams.builder().build())
      .build());
  IO.println(session.id() + " " + session.asyncTools().type().asString());  // sesn_01... enabled
  ```

  ```php PHP
  $session = $client->beta->sessions->create(
      agent: $agent->id,
      environmentID: $environment->id,
      asyncTools: ['type' => 'enabled'],
  );
  echo "{$session->id} {$session->asyncTools->type}\n"; // sesn_01... enabled
  ```

  ```ruby Ruby
  session = client.beta.sessions.create(
    agent: agent.id,
    environment_id: environment.id,
    async_tools: { type: :enabled }
  )
  puts "#{session.id} #{session.async_tools.type}" # sesn_01... enabled
  ```

  ```rust Rust
  let params = SessionCreateParams::builder()
      .agent(&agent.id)
      .environment_id(&environment.id)
      .async_tools(BetaManagedAgentsSessionAsyncToolsParams::enabled())
      .build();
  let session = client.beta().sessions().create(params).await?;
  let kind = session.async_tools.as_ref().map(|tools| tools.kind());
  println!("{} {}", session.id, kind.unwrap_or_default()); // sesn_01... enabled
  ```
</CodeGroup>

The setting covers the [primary thread and subagents](https://platform.claude.com/docs/en/managed-agents/session-threads#primary-thread-and-session-threads) and the threads of [workflow runs](https://platform.claude.com/docs/en/managed-agents/workflow-runs).

If the request returns a 400 error, see the [errors for creating a session](https://platform.claude.com/docs/en/managed-agents/async-tools-errors#while-you-create-a-session).

## Answer tool calls as they arrive

Keep an [event stream](https://platform.claude.com/docs/en/managed-agents/events-and-streaming#stream-events) open, and act on each tool call’s own event. Don’t wait for `session.status_idle`. The session stays `running` while other work continues, so an idle event or a webhook for the call might never come. When an idle event does come, it can list a call that you already started, so run each call only once.

| Event | What to do |
| ----- | ----- |
| `agent.custom_tool_use` | If the [call is allowed](https://platform.claude.com/docs/en/managed-agents/permission-policies#act-on-the-outcome-of-each-call), start the tool and keep reading the stream. Send a [`user.custom_tool_result` event](https://platform.claude.com/docs/en/managed-agents/events-and-streaming#return-a-custom-tool-result) when the tool completes. |
| `agent.tool_use`, `agent.mcp_tool_use`, or `agent.custom_tool_use` whose `evaluated_permission` (java, php: `evaluatedPermission`; csharp, go: `EvaluatedPermission`) is `ask` | Review the call and keep reading the stream. Send a [`user.tool_confirmation` event](https://platform.claude.com/docs/en/managed-agents/events-and-streaming#confirm-a-tool-call) with your decision. |
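
The table can be sketched as a small routing function that also handles each call only once. This is a minimal sketch over plain dictionaries, not SDK code. The `id` field, the `allow` and `deny` values, the `route` helper, and its action names are assumptions, so check them against the events and permission references.

```python
TOOL_EVENTS = {"agent.tool_use", "agent.mcp_tool_use", "agent.custom_tool_use"}


def route(event: dict, handled: set) -> str:
    """Hypothetical helper: pick the client's action for one stream event."""
    kind = event.get("type")
    # Idle events and messages never start a call in this client.
    if kind not in TOOL_EVENTS:
        return "keep_reading"
    call_id = event["id"]  # Assumption: the event's ID is in "id".
    if call_id in handled:
        return "keep_reading"
    permission = event.get("evaluated_permission")
    if permission == "ask":
        handled.add(call_id)
        return "confirm"
    # Assumption: an allowed call reports "allow".
    if kind == "agent.custom_tool_use" and permission == "allow":
        handled.add(call_id)
        return "run"
    return "keep_reading"


events = [
    {"type": "agent.custom_tool_use", "id": "E1", "evaluated_permission": "allow"},
    {"type": "agent.tool_use", "id": "E2", "evaluated_permission": "ask"},
    {"type": "session.status_idle"},
    {"type": "agent.custom_tool_use", "id": "E3", "evaluated_permission": "deny"},
]
handled = set()
actions = [route(event, handled) for event in events]
print(actions)  # ['run', 'confirm', 'keep_reading', 'keep_reading']
```

The `ask` check comes first so that a custom tool call that needs confirmation doesn’t start before you review it.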

You can send these answers in any order while the session is `running`. The exception is a custom tool call that needs confirmation: send the confirmation before the result. If you send the result first, the request returns a 400 error. The server can hold back a call until you answer others, so answer each call as soon as you can instead of waiting for more calls to arrive.
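
One way to follow both rules is to give each call its own task, so the stream loop never waits for a tool and each task keeps its own answers in order. In this sketch the stream, `send`, `approve`, and both tools are hypothetical stand-ins.

```python
import asyncio


async def answer(call, send, approve, tools):
    """Hypothetical helper: answer one custom tool call."""
    if call.get("evaluated_permission") == "deny":
        return  # The server closes this call with an error result itself.
    if call.get("evaluated_permission") == "ask":
        allowed = await approve(call)
        # The confirmation goes out before the result for the same call.
        await send("user.tool_confirmation", call["id"], allowed)
        if not allowed:
            return  # Run the tool only if you allow the call.
    output = await tools[call["name"]]()
    await send("user.custom_tool_result", call["id"], output)


async def main():
    sent = []

    async def stream():  # Stand-in for the event stream.
        yield {"id": "E1", "name": "deploy", "evaluated_permission": "ask"}
        yield {"id": "E2", "name": "lookup", "evaluated_permission": "allow"}

    async def send(event_type, event_id, value):  # Stand-in for the request that sends an event.
        sent.append((event_type, event_id))

    async def approve(call):  # Stand-in for your review step.
        return True

    async def deploy():  # A slow tool.
        await asyncio.sleep(0.05)
        return "deployed"

    async def lookup():  # A fast tool.
        return "found"

    tools = {"deploy": deploy, "lookup": lookup}
    tasks = []
    async for call in stream():
        # Start the call in the background and keep reading the stream.
        tasks.append(asyncio.create_task(answer(call, send, approve, tools)))
    await asyncio.gather(*tasks)
    return sent


sent = asyncio.run(main())
for item in sent:
    print(item)
```

The fast call’s result goes out before the slow call’s result, but the confirmation for `E1` still comes before the result for `E1`.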

<Warning>
  A call that [waits on you](https://platform.claude.com/docs/en/managed-agents/async-tools#terms) doesn’t stop the agent’s other work. If you rely on an approval to hold back an action, read [Approvals hold one call](https://platform.claude.com/docs/en/managed-agents/async-tools-safety#approvals-hold-one-call) first.
</Warning>

Handle every custom tool that the agent has, and every call that can need confirmation. For a complete program that answers a custom tool call this way, see [Build a client for async tools](https://platform.claude.com/docs/en/managed-agents/async-tools-tutorial).

## Check the result

To check that async tools work, send a message while a call is open. The agent can respond to it before the call’s result arrives. The following is one possible order of the main events on the stream after you ask for a deploy. You send the two `user` events, and `E1` is the ID of the call’s event:

```text wrap
agent.custom_tool_use      E1, deploy
session.status_idle        requires_action, event_ids: [E1]
session.status_running
user.message               "While that runs, draft the release note."
agent.message              the draft
session.status_idle        requires_action, event_ids: [E1]
session.status_running
user.custom_tool_result    E1
agent.message              the outcome of the deploy
session.status_idle        end_turn
```

The session goes idle with `requires_action` here because nothing else runs while your tool works. Your client can ignore both `requires_action` idle events because it already started `E1`.

Other orders are also valid, so don’t rely on a response arriving before a call’s result.
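
Replaying the sample order shows why the client acts on the call’s own event. This is a rough sketch: the `(type, ids)` tuples are a simplified stand-in for real events, and both helper functions are hypothetical.

```python
# Simplified stand-in for the sample stream: (event type, call IDs it names).
EVENTS = [
    ("agent.custom_tool_use", ["E1"]),
    ("session.status_idle", ["E1"]),
    ("session.status_running", []),
    ("user.message", []),
    ("agent.message", []),
    ("session.status_idle", ["E1"]),
    ("session.status_running", []),
    ("user.custom_tool_result", ["E1"]),
    ("agent.message", []),
    ("session.status_idle", []),
]


def runs_on_idle(events):
    """Hypothetical client that runs every call an idle event lists."""
    return [cid for kind, ids in events if kind == "session.status_idle" for cid in ids]


def runs_on_call_event(events):
    """Hypothetical client that runs each call once, from the call's own event."""
    started = []
    for kind, ids in events:
        if kind == "agent.custom_tool_use":
            for cid in ids:
                if cid not in started:
                    started.append(cid)
    return started


print(runs_on_idle(EVENTS))        # ['E1', 'E1']
print(runs_on_call_event(EVENTS))  # ['E1']
```

A client that runs whatever an idle event lists would start the deploy twice in this order.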

## Handle failures

Your client also has to handle these cases:

* **A result that fails to send:** If the request fails with a network error, a 429, or a 5xx status, send the result again. The call keeps waiting until it has a result, and a second result has no effect on the call.
* **A stream that ends early:** A stream can drop, and the server can end it without an error after several minutes pass with no event. In storage that outlives your client, record each call’s ID before you start the call, and record its result before you send it. When the stream ends, follow [Reconnect to a session](https://platform.claude.com/docs/en/managed-agents/async-tools-manage#reconnect-to-a-session).
* **A model refusal or an error:** The agent can stop while its [scripts stay open](https://platform.claude.com/docs/en/managed-agents/async-tools#terms), and those scripts can keep the session `running`. See [If a turn stops while scripts are open](https://platform.claude.com/docs/en/managed-agents/async-tools-rules#if-a-turn-stops-while-scripts-are-open).
* **A call that the server closes:** The server can [close a call](https://platform.claude.com/docs/en/managed-agents/async-tools-rules#if-the-server-closes-a-call) while your code runs it, such as at an interrupt. The server then ignores your result, but your code keeps running, so [watch for the server’s error result](https://platform.claude.com/docs/en/managed-agents/async-tools-errors#a-call-has-an-error-result-that-you-didnt-send). A self-hosted worker can also still run the closed call. For a subagent’s call, see [where its result appears](https://platform.claude.com/docs/en/managed-agents/async-tools-features#subagents-workflow-runs-and-advisors).
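
The first two cases can share one pattern: record the call, record the result, and then retry the send. The following is a minimal sketch that assumes SQLite for storage and exponential backoff for retries, neither of which the API requires. `CallLedger`, `send_with_retry`, `handle`, and the `post` callback are hypothetical, and `post` is assumed to return an HTTP status or raise `ConnectionError`.

```python
import sqlite3
import time


class CallLedger:
    """Hypothetical record of started calls and their results."""

    def __init__(self, path):
        self.db = sqlite3.connect(path)
        with self.db:
            self.db.execute(
                "CREATE TABLE IF NOT EXISTS calls (id TEXT PRIMARY KEY, result TEXT)"
            )

    def claim(self, call_id):
        """Record the ID, and return True only the first time."""
        with self.db:
            cursor = self.db.execute("INSERT OR IGNORE INTO calls (id) VALUES (?)", (call_id,))
        return cursor.rowcount == 1

    def save_result(self, call_id, result):
        with self.db:
            self.db.execute("UPDATE calls SET result = ? WHERE id = ?", (result, call_id))

    def result(self, call_id):
        row = self.db.execute("SELECT result FROM calls WHERE id = ?", (call_id,)).fetchone()
        return row[0] if row else None


def send_with_retry(post, call_id, result, attempts=5, base_delay=0.5):
    """Retry on a network error, a 429, or a 5xx status."""
    for attempt in range(attempts):
        try:
            status = post(call_id, result)
        except ConnectionError:  # Assumption: how post reports a network error.
            status = None
        if status is not None and status != 429 and status < 500:
            return status
        if attempt < attempts - 1:
            time.sleep(base_delay * 2**attempt)
    raise RuntimeError(f"result for {call_id} is stored but not sent")


def handle(ledger, call_id, run, post, base_delay=0.5):
    if ledger.claim(call_id):  # Record the ID before the tool starts.
        ledger.save_result(call_id, run())  # Record the result before the send.
    result = ledger.result(call_id)
    if result is None:
        return None  # Started earlier with no stored result, so don't run it again.
    return send_with_retry(post, call_id, result, base_delay=base_delay)


ledger = CallLedger(":memory:")  # Use a file path so the record outlives the client.
statuses = iter([503, 429, 200, 200])  # Made-up responses.
runs = []


def run():
    runs.append("E1")
    return "deployed"


def post(call_id, result):
    return next(statuses)


first = handle(ledger, "E1", run, post, base_delay=0.01)
second = handle(ledger, "E1", run, post, base_delay=0.01)  # As after a reconnect.
print(first, second, len(runs))  # 200 200 1
```

Sending the stored result again is safe because a second result has no effect on the call. The tool itself runs only once.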

## Update an existing client

If you wrote a client for sessions without async tools, check it against each row of this table:

| If your client | In a session with async tools |
| ----- | ----- |
| Runs the calls that an idle event lists | Act on each call’s event. Several idle events can list the same call, so run each call only once. |
| Waits for a webhook to find calls | Keep a stream open, or list the events of `running` sessions too. |
| Expects a call’s result event right after the call’s event | Match each result to its call by ID because other events can come between them. |
| Treats each `user.custom_tool_result` on the stream as its own | Don’t assume that you sent it. The server also writes this event when it [closes a call](https://platform.claude.com/docs/en/managed-agents/async-tools-rules#if-the-server-closes-a-call), and a [script can send it](https://platform.claude.com/docs/en/managed-agents/async-tools-safety#put-an-approval-on-the-action-itself). |
| Assumes that nothing runs at `requires_action` until every call has an answer | Expect the thread to go `running` after only some of your answers or with no input from you. See [When the session goes idle](https://platform.claude.com/docs/en/managed-agents/async-tools-rules#when-the-session-goes-idle). |
| Serves calls with `EnvironmentWorker` or the session tool runner | Update to the latest version before you use async tools. To learn how many calls run at the same time, see their [`max_concurrent_calls` (typescript: `maxConcurrentCalls`; go: `MaxConcurrentCalls`) option](https://platform.claude.com/docs/en/managed-agents/self-hosted-sandboxes-reference#environment-worker). |
| Delays messages at `requires_action` | Send the message. See [Send a message while calls are open](https://platform.claude.com/docs/en/managed-agents/async-tools-manage#send-a-message-while-calls-are-open). |
| Confirms `bash` calls | Expect the shell’s state to change while the call waits. See [Approvals hold one call](https://platform.claude.com/docs/en/managed-agents/async-tools-safety#approvals-hold-one-call). |
| Reads a refusal or a failed turn from `stop_reason` (java, php: `stopReason`; csharp, go: `StopReason`) | Also read `stop_details` (java, php: `stopDetails`; csharp, go: `StopDetails`) on idle events, and read `session.error` events. See [How a thread goes idle after a stop](https://platform.claude.com/docs/en/managed-agents/async-tools-rules#how-a-thread-goes-idle-after-a-stop). |
| Expects an `agent.message` for all of the agent’s text | Don’t depend on that event. See [Get a report from the agent](https://platform.claude.com/docs/en/managed-agents/async-tools-manage#get-a-report-from-the-agent). |
| Skips earlier events when it reconnects | Answer the calls that the agent made while your client was away. See [Reconnect to a session](https://platform.claude.com/docs/en/managed-agents/async-tools-manage#reconnect-to-a-session). |

A call has at most one result event on the stream of the thread that made the call. If a custom tool call’s result appears before you send yours, it isn’t yours. If it appears afterward, the call ID alone doesn’t show whether your client, the server, or a script wrote it.
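
A small tracker can match results to calls by ID and report what the client can know about each result’s author. This is a sketch under assumptions: `ResultTracker`, its methods, and its labels are hypothetical, and your code is assumed to call `mark_sent` just before it sends a result.

```python
class ResultTracker:
    """Hypothetical helper: match result events to calls by ID."""

    def __init__(self):
        self.open_calls = {}  # Call ID to tool name.
        self.sent = set()  # Calls whose result this client began to send.

    def on_call(self, call_id, name):
        self.open_calls[call_id] = name

    def mark_sent(self, call_id):
        self.sent.add(call_id)

    def on_result(self, call_id):
        """Close the call, and return its tool name and an author label."""
        name = self.open_calls.pop(call_id, None)
        # Before your send, the result can't be yours. After it, the ID can't tell.
        author = "unknown" if call_id in self.sent else "not_mine"
        return name, author


tracker = ResultTracker()
tracker.on_call("E1", "deploy")
tracker.on_call("E2", "lookup")
tracker.mark_sent("E2")
second = tracker.on_result("E2")  # Results can arrive out of call order.
first = tracker.on_result("E1")
print(second, first)  # ('lookup', 'unknown') ('deploy', 'not_mine')
```

The tracker has no “mine” label on purpose, because the call ID can’t prove that the result came from your client.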

## Cost and budgets

[Session runtime](https://platform.claude.com/docs/en/about-claude/pricing#session-runtime) accrues while the session is `running`. That includes time when the agent is only waiting for a script or for a call that the server runs. A call that waits on you accrues no runtime once nothing else runs and the session is idle. After a refusal or an error [stops the agent](https://platform.claude.com/docs/en/managed-agents/async-tools-rules#if-a-turn-stops-while-scripts-are-open), runtime accrues for as long as open scripts keep working. It can also accrue while the [server has paused the scripts](https://platform.claude.com/docs/en/managed-agents/async-tools-rules#how-a-thread-goes-idle-after-a-stop).
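
As a rough estimate, you can add up the time between each `session.status_running` event and the next `session.status_idle`, `session.status_rescheduled`, or `session.status_terminated` event. This sketch isn’t the billing calculation. The `running_seconds` helper is hypothetical, and the timestamps are made up.

```python
NOT_RUNNING = {
    "session.status_idle",
    "session.status_rescheduled",
    "session.status_terminated",
}


def running_seconds(events, now):
    """Hypothetical estimate of the time a session spent running."""
    total = 0
    since = None  # Start of the current running interval, if any.
    for timestamp, kind in events:
        if kind == "session.status_running" and since is None:
            since = timestamp
        elif kind in NOT_RUNNING and since is not None:
            total += timestamp - since
            since = None
    if since is not None:
        total += now - since  # Still running, such as while scripts stay open.
    return total


# Made-up timestamps in seconds. The idle gaps are calls that wait on you.
timeline = [
    (0, "session.status_running"),
    (20, "session.status_idle"),
    (320, "session.status_running"),
    (335, "session.status_idle"),
    (600, "session.status_running"),
    (610, "session.status_idle"),
]
print(running_seconds(timeline, now=700))  # 45
```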

The agent uses two tools that the server provides, one to start scripts and one to wait. Their definitions count toward the input tokens of each model request. Each time a script produces output, the agent can read it in a new model request.

If a [session budget](https://platform.claude.com/docs/en/managed-agents/budgets) is set, the server checks it before each model request and when a script makes a call. Open work can continue after the session reaches the cap, so the session’s [list cost](https://platform.claude.com/docs/en/managed-agents/budgets#how-list-cost-is-measured) can exceed the budget. For the rules at the cap, see [Session budgets with async tools](https://platform.claude.com/docs/en/managed-agents/async-tools-features#session-budgets).
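
A toy model shows how a cost that is checked only at certain points can end up above the budget. It isn’t the server’s logic. The step names, the costs, and the `simulate` helper are made up, and it models only the check before each model request, which stops new model requests once spending reaches the budget.

```python
CHECKED = {"model_request"}  # The only check that this toy model covers.


def simulate(steps, budget):
    """Hypothetical model: return the total cost and the blocked steps."""
    spent = 0
    blocked = []
    for kind, cost in steps:
        # No new model request starts once spending reaches the budget.
        if kind in CHECKED and spent >= budget:
            blocked.append(kind)
            continue
        spent += cost  # Open work can continue at the cap and add cost.
    return spent, blocked


# Made-up costs in arbitrary units.
steps = [
    ("model_request", 60),
    ("model_request", 30),
    ("model_request", 25),  # Passes the check at 90, and ends at 115.
    ("open_work", 10),  # Continues at the cap.
    ("model_request", 40),  # Blocked.
]
print(simulate(steps, budget=100))  # (125, ['model_request'])
```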

## Rules

For how scripts run and when a thread goes idle, see [Script and thread rules for async tools](https://platform.claude.com/docs/en/managed-agents/async-tools-rules).

### For agents

* When your code handles a session that it didn’t create, check `async_tools` (java, php: `asyncTools`; csharp, go: `AsyncTools`) on the session response to decide how to answer calls.
* Tolerate a `type` (csharp, go: `Type`) or a field in `async_tools` (java, php: `asyncTools`; csharp, go: `AsyncTools`) that your code doesn’t recognize.
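
Both rules can be sketched as one check on the session response, read here as a plain dictionary. The `answer_mode` helper and its mode names are made up. Treating an unrecognized type like `enabled` is a choice that this sketch makes, not a documented rule.

```python
def answer_mode(session: dict) -> str:
    """Hypothetical helper: choose how this client answers tool calls."""
    setting = session["async_tools"]
    kind = setting["type"]  # Any other fields in the setting are ignored.
    # A session created without async tools reports "disabled".
    if kind == "disabled":
        return "on_idle"
    # "enabled", or a type this code doesn't recognize: act on each call's event.
    return "per_event"


print(answer_mode({"async_tools": {"type": "enabled"}}))  # per_event
print(answer_mode({"async_tools": {"type": "future_mode", "extra": 1}}))  # per_event
print(answer_mode({"async_tools": {"type": "disabled"}}))  # on_idle
```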

## Next steps

<CardGroup cols={2}>
  <Card title="Inspect sessions and track usage" icon="book" href="https://platform.claude.com/docs/en/managed-agents/session-observability">
    See what a session did and what it used.
  </Card>

  <Card title="Secure your Managed Agents deployment" icon="lock" href="https://platform.claude.com/docs/en/managed-agents/secure-deployment">
    Limit what your agent can reach and do.
  </Card>
</CardGroup>