---
title: Script and thread rules for async tools
url: https://platform.claude.com/docs/en/managed-agents/async-tools-rules
description: Look up how scripts, shell commands, thread status, closed calls, and stops work in a session with async tools.
featureMetadata:
  topic:
    title: Managed Agents
    url: https://platform.claude.com/docs/en/managed-agents/overview
  status: beta
  betaHeader: managed-agents-2026-04-01
---

This page lists the rules for scripts, their calls, and threads in a session with [async tools](https://platform.claude.com/docs/en/managed-agents/async-tools). For what “open,” “stop,” and “waits on you” mean, see the [async tools terms](https://platform.claude.com/docs/en/managed-agents/async-tools#terms).

## How scripts run

The following rules apply to scripts and their calls:

* A script reaches files, the network, and credentials only through calls.
* If the agent calls one of its tools outside a script, the call doesn’t run and has no event, and the agent gets an error. The same holds when the agent or a script calls a tool that the session doesn’t have, such as a tool that you removed. A call to a tool of an [MCP server that the API couldn’t use](https://platform.claude.com/docs/en/managed-agents/mcp-connector#handle-connection-and-authentication-failures) fails too, but it can have events.
* The agent waits after each response that only starts scripts or that uses no tool. The wait ends when a script gives output, a script ends, or a message arrives. It can also end when a call becomes an [MCP Task](https://platform.claude.com/docs/en/managed-agents/async-tools-features#mcp-tasks).
* A message can come from you or from inside the session. A message from inside is a subagent’s reply, a follow-up from the primary thread, or the notice that a workflow run ended.
* The agent continues immediately if a response that starts scripts is cut off or a script fails to start.
* Async tools don’t change the value of any limit, except the time limit for a call that becomes an [MCP Task](https://platform.claude.com/docs/en/managed-agents/async-tools-features#mcp-tasks). The limits on a script’s output and on its calls’ results count over the script’s whole life.
* Calls keep their time limits: about 5 minutes for `bash` and about 4 minutes for an MCP tool (about 5 if the MCP server keeps streaming its response). In the latest version of the SDK, the limit is 325 seconds for other tools that [`EnvironmentWorker`](https://platform.claude.com/docs/en/managed-agents/self-hosted-sandboxes-reference#environment-worker) or the session tool runner runs. A custom tool call that your code answers without either helper has no time limit of its own.
* The server can delay a call while other calls run or wait on you. It can also delay one while the agent responds, lists the thread’s scripts, or ends one of them.
* The server can pause scripts while the agent has a lot of unread output.
* The server limits the memory that a thread’s open scripts use together. Each script, its data, and its open calls count toward the limit. The limit can be lower while other threads or sessions use a lot of memory. Past the limit, the server ends one or more of the scripts and [closes their open calls](https://platform.claude.com/docs/en/managed-agents/async-tools-rules#if-the-server-closes-a-call), and the agent gets an error. A script that ends might not be the one that passed the limit.
* When your organization’s sessions hit a rate limit, the server retries the script’s call later. The thread does nothing else until that retry.
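
Because a custom tool call that your code answers without either helper has no time limit of its own, you might want to set one yourself. The following minimal sketch assumes an async handler. The `answer_with_deadline` function and the shape of the dictionary it returns are hypothetical, not part of the SDK; only the `is_error` name comes from this page.

```python
import asyncio
from typing import Awaitable, Callable


# Hypothetical helper: the name and the returned dict shape are assumptions.
async def answer_with_deadline(
    handler: Callable[[], Awaitable[str]], seconds: float
) -> dict:
    """Run a custom tool handler and return a result even if it hangs or fails."""
    try:
        # wait_for cancels the handler when the deadline passes.
        text = await asyncio.wait_for(handler(), timeout=seconds)
        return {"is_error": False, "text": text}
    except asyncio.TimeoutError:
        return {"is_error": True, "text": f"timed out after {seconds:g} s"}
    except Exception as exc:
        # Report a handler failure as an error result instead of never answering.
        return {"is_error": True, "text": str(exc)}
```

Returning an error result in every failure case keeps the call from waiting on you indefinitely.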

## Shell commands

Calls can run at the same time, even when they change the same files. The API doesn’t guarantee that any two calls overlap.

In a [cloud environment](https://platform.claude.com/docs/en/managed-agents/cloud-sandboxes-reference), all the scripts of a thread share the thread’s shell:

* **Order:** The server can delay a `bash` call until the thread’s running `bash` call ends, even when a different script made that call. A call that waits for your confirmation doesn’t hold the shell, so later calls can run first.
* **Shared state:** The working directory and environment variables can carry over from one call to the next, even across scripts. The shell can restart at any time, so don’t rely on them.
* **Background processes:** A process that a call leaves in the background doesn’t keep the thread `running`, and it can outlive the call’s timeout or an interrupt. It can stop when the sandbox gets no calls for a few minutes, even while a script is open.
* **Scripts that the agent ends:** When the agent ends a script, the server also ends the script’s running command and the background processes that the command started. The command can’t clean up, so it can leave locks or partly written files. The same occurs when the server ends a script at the [memory limit](https://platform.claude.com/docs/en/managed-agents/async-tools-rules#how-scripts-run).
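
One way to work within these rules is to make each command independent of shell state and to write output files through a rename. The following sketch builds such command strings. Both helper functions, the paths, and the variable names are hypothetical, and the sketch assumes that the sandbox has `env`, `mktemp`, and `mv`.

```python
import shlex


# Hypothetical helper, not part of any SDK.
def self_contained(workdir: str, env: dict[str, str], argv: list[str]) -> str:
    """Set the directory and variables in the command itself."""
    assignments = [f"{name}={value}" for name, value in env.items()]
    # The parentheses start a subshell, so the cd doesn't carry over to later calls.
    return f"(cd {shlex.quote(workdir)} && {shlex.join(['env', *assignments, *argv])})"


# Hypothetical helper, not part of any SDK.
def atomic_output(command: str, path: str) -> str:
    """Write to a unique temporary file, then rename it to the target path."""
    target = shlex.quote(path)
    # If the command is ended partway, the mv never runs and the target is untouched.
    return f'(tmp=$(mktemp {target}.XXXXXX) && {command} > "$tmp" && mv "$tmp" {target})'


report = self_contained("/work/app", {"MODE": "test"}, ["make", "report"])
print(atomic_output(report, "/work/app/report.txt"))
```

An ended command can still leave the temporary file behind, but the target path holds either the old contents or the complete new contents.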

In a [self-hosted sandbox](https://platform.claude.com/docs/en/managed-agents/self-hosted-sandboxes), several `bash` calls can be open at the same time, and the worker determines which shell runs each one.

## When the session goes idle

Async tools add no status, stop reason, or event type. They change the points at which a thread’s status changes. The session goes idle only when no thread is `running`.

| Thread status | When |
| ----- | ----- |
| Stays `running` | The agent responds, a script computes, or the server runs a call. This holds even when another call waits on you. |
| Goes idle with `requires_action` | A call waits on you, and nothing else can continue without an answer. The `stop_reason.event_ids` array names every call that waits on you at that moment. |
| Goes from `requires_action` to `running` | You answer the last call that waits on you. Other input can do this sooner. |
| Goes idle with `end_turn` | The agent waits with no script open and nothing left to read, or you interrupt it. |
| Goes idle after a stop, such as the budget | See [How a thread goes idle after a stop](https://platform.claude.com/docs/en/managed-agents/async-tools-rules#how-a-thread-goes-idle-after-a-stop). |

An answer can move a thread from `requires_action` to `running` even while other calls wait on you. So can an accepted message, a message from inside the session, or an update that [removes a waiting call’s tool](https://platform.claude.com/docs/en/managed-agents/async-tools-rules#if-the-server-closes-a-call). The thread can go idle again with no response from the agent.
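
Because a thread can go idle with `requires_action` several times while the same call waits, its ID can appear in `stop_reason.event_ids` more than once. The following sketch hands each waiting call to your code only once. The `PendingCalls` class is hypothetical, and the sketch assumes that an idle event is a dictionary whose `stop_reason` has a `type` field.

```python
# Hypothetical tracker; the event dict shape beyond event_ids is an assumption.
class PendingCalls:
    def __init__(self) -> None:
        self.seen: set[str] = set()

    def on_idle(self, event: dict) -> list[str]:
        """Return the waiting calls that this tracker hasn't returned before."""
        reason = event["stop_reason"]
        if reason["type"] != "requires_action":
            return []
        # event_ids lists every waiting call, including ones reported earlier.
        new_ids = [i for i in reason["event_ids"] if i not in self.seen]
        self.seen.update(new_ids)
        return new_ids
```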

A turn can span several messages. Unless a stop ends it, a turn lasts until no script is open. Until the turn ends, a message that the agent reads continues it, so the limits on a turn keep counting across messages.

## If the server closes a call

The server closes a call by writing a result with `is_error` (Java, PHP: `isError`; C#, Go: `IsError`) set to `true`. The type of the result event depends on the call:

| Call | Result event |
| ----- | ----- |
| Call to one of the agent’s custom tools | `user.custom_tool_result` |
| MCP tool call | `agent.mcp_tool_result` |
| Built-in tool call | `agent.tool_result` |

The server closes a script’s open calls when it ends the script, even calls that wait on you. It ends a script in cases such as these:

* You interrupt the agent.
* The agent ends the script.
* The server can’t resume the script.
* The thread’s open scripts pass their [memory limit](https://platform.claude.com/docs/en/managed-agents/async-tools-rules#how-scripts-run).
* The session is at its budget, and one of the [rules at the cap](https://platform.claude.com/docs/en/managed-agents/async-tools-features#session-budgets) ends the script.
* An [error ends the scripts](https://platform.claude.com/docs/en/managed-agents/async-tools-rules#if-an-error-ends-the-scripts), or a stop other than the budget [fails the thread of a workflow run](https://platform.claude.com/docs/en/managed-agents/async-tools-features#subagents-workflow-runs-and-advisors).

On the primary thread, you can [update the agent’s tools](https://platform.claude.com/docs/en/managed-agents/session-operations#updating-the-agent-configuration) and remove the tool of a call that waits on you. The server then closes the call, and its script gets the error and continues, so the session can go `running` with no event from you. The close can wait until the thread next runs, such as after your next `user.message`. A confirmation doesn’t allow the call in the meantime.

An answer for a closed call has no effect on the call. The thread can still go `running` and then idle again.
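
To avoid work on calls that no longer accept an answer, you can watch for error results on calls that you haven’t answered yet. The following sketch uses the three result event types from this section, each with the field that links a result to its call. The `drop_if_closed` function is a placeholder.

```python
# Result event types that the server can use to close a call,
# each with the field that links the result to its call.
RESULT_TYPES = {
    "user.custom_tool_result": "custom_tool_use_id",
    "agent.mcp_tool_result": "mcp_tool_use_id",
    "agent.tool_result": "tool_use_id",
}


# Hypothetical helper.
def drop_if_closed(event: dict, unanswered: set[str]) -> bool:
    """Remove a call from `unanswered` when an error result arrives for it."""
    if event.get("type") not in RESULT_TYPES or not event.get("is_error"):
        return False
    call_id = event.get(RESULT_TYPES[event["type"]])
    # An error result for a call you already answered doesn't indicate a close here.
    if call_id not in unanswered:
        return False
    unanswered.remove(call_id)
    return True
```

The check against `unanswered` matters because `is_error` can also appear on a result that your own code sent.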

In a self-hosted sandbox, a worker can still run a call that the server closed, such as when it next claims the session. Don’t rely on a closed call to prevent an action there.
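
If an action must not run after you cancel it, one option is a check that you own, placed inside the tool. The following sketch uses marker files in a directory that your application and the worker are assumed to share. The `revoke` and `run_if_allowed` functions and the `action_id` value are hypothetical.

```python
from pathlib import Path
from typing import Callable


# Hypothetical helper: your application calls this when it cancels an action.
def revoke(store: Path, action_id: str) -> None:
    (store / action_id).touch()


# Hypothetical helper: the tool calls this on the worker before any side effect.
def run_if_allowed(store: Path, action_id: str, action: Callable[[], str]) -> str:
    if (store / action_id).exists():
        return "skipped: action was revoked"
    # A revoke that lands after this check doesn't stop the action.
    return action()
```

The check narrows the window but doesn’t close it, so actions that are safe to repeat or undo remain the safer design.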

## If a turn stops while scripts are open

After most stops, the agent’s scripts stay open. They continue with no time limit, and the thread stays `running` while they work, so runtime accrues. To end them, [interrupt the agent](https://platform.claude.com/docs/en/managed-agents/async-tools-manage#interrupt-the-agent). At the budget, the server [ends some scripts itself](https://platform.claude.com/docs/en/managed-agents/async-tools-features#session-budgets).

The following table shows what each stop does on the primary thread. An `exhausted` error is a `session.error` event whose `retry_status` (Java, PHP: `retryStatus`; C#, Go: `RetryStatus`) has the type `exhausted`. [Some of these errors end the scripts](https://platform.claude.com/docs/en/managed-agents/async-tools-rules#if-an-error-ends-the-scripts) and aren’t stops.

| Stop | New calls | Your next message |
| ----- | ----- | ----- |
| The budget | Fail | Gets a 400 error |
| A refusal | Fail | Leaves scripts open |
| `billing_error` | Can run | Leaves scripts open |
| The tool use limit or the compaction limit | Can run | Leaves scripts open |
| Another `exhausted` error from a model request | Can run | Leaves scripts open |
| Another `exhausted` error from outside a model request | Can run | Ends scripts |

The following rules also apply after a stop:

* **The tool use limit and the compaction limit:** Their errors are `tool_use_limit_reached_error` and `compaction_limit_reached_error`.
* **New calls that fail:** They have no event. After a refusal, they fail until the agent gives a response that isn’t a refusal.
* **New calls after a `billing_error`:** The `auto` [permission policy](https://platform.claude.com/docs/en/managed-agents/permission-policies) can deny a call because of the error.
* **A message that leaves scripts open:** The agent can read it before the scripts end.
* **A message at the budget:** A message that the API accepted just before the cap waits at least until you raise or remove the budget.
* **A message while the workspace doesn’t allow the session’s inference geography:** The API [rejects the message](https://platform.claude.com/docs/en/managed-agents/async-tools-errors#while-you-send-a-message).
* **A message that ends scripts:** The message ends scripts only if it arrives before the thread goes idle. A script that waits only on you stays open. This rule doesn’t apply to an error that comes [as a thread starts to run again](https://platform.claude.com/docs/en/managed-agents/async-tools-rules#if-an-error-comes-as-a-thread-starts-to-run-again).
* **A subagent’s thread:** After any stop but the budget, the next message to that thread ends scripts. The conditions for a message that ends scripts apply here too.
* **A workflow run’s thread:** See the [rules for a run’s thread](https://platform.claude.com/docs/en/managed-agents/async-tools-features#subagents-workflow-runs-and-advisors).
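
The table and the rules for messages can be read together as one decision. The following sketch models which scripts the next message ends on the primary thread or a subagent’s thread. The `Script` class, the function, and the stop and thread labels are illustrative names, not API values. The model leaves out workflow runs and errors that come as a thread starts to run again.

```python
from dataclasses import dataclass


# Illustrative model only; these names and labels are not API values.
@dataclass
class Script:
    name: str
    waits_only_on_you: bool


def scripts_ended_by_message(
    stop: str, thread: str, already_idle: bool, scripts: list[Script]
) -> list[str]:
    """Return the names of the scripts that the next message ends."""
    if stop == "budget":
        return []  # The budget is excluded on both kinds of thread.
    # Subagent threads: any other stop. Primary thread: only the table's last row.
    message_ends = thread == "subagent" or stop == "exhausted_outside_model_request"
    if not message_ends or already_idle:
        return []
    # A script that waits only on you stays open.
    return [s.name for s in scripts if not s.waits_only_on_you]
```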

### How a thread goes idle after a stop

If no message comes, the thread goes idle once each script has ended or needs an answer. An exception is an error that comes [as a thread starts to run again](https://platform.claude.com/docs/en/managed-agents/async-tools-rules#if-an-error-comes-as-a-thread-starts-to-run-again).

If no script is open, the idle event has the stop’s own reason, such as `budget_reached` or `retries_exhausted`. After a refusal, it can have `end_turn`, and `stop_details` (Java, PHP: `stopDetails`; C#, Go: `StopDetails`) then reports the refusal only if the refusal gave a category or an explanation. If a call waits on you, the event has `requires_action` instead:

* **At the budget:** After your answer, the script continues or the [server ends it](https://platform.claude.com/docs/en/managed-agents/async-tools-features#session-budgets). `budget_reached` follows once no script is open.
* **At any other stop:** No later idle event has the stop’s own reason, and a subagent’s thread doesn’t terminate. The agent can continue after your answer or message.
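
Because `requires_action` can replace a stop’s own reason, the idle event alone might not tell you that an `exhausted` error occurred. The following sketch remembers the error and pairs it with the next idle event. The `StopLog` class is a hypothetical helper.

```python
from typing import Optional

IDLE = "session.thread_status_idle"


# Hypothetical tracker.
class StopLog:
    def __init__(self) -> None:
        self.last_error: Optional[str] = None

    def observe(self, event: dict) -> Optional[tuple]:
        """Return (stop reason, exhausted error or None) for each idle event."""
        if event["type"] == "session.error":
            error = event["error"]
            if error["retry_status"]["type"] == "exhausted":
                self.last_error = error["type"]
        elif event["type"] == IDLE:
            # Report the error once, then clear it.
            error_type, self.last_error = self.last_error, None
            return event["stop_reason"]["type"], error_type
        return None
```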

After a stop other than the budget, the server can still pause scripts because the agent has a lot of unread output. Unless a call waits on you, the primary thread then stays `running` until you send a message or an interrupt. If you send neither for a few hours, the server sends a `session.error` event and the thread goes idle with `retries_exhausted`. On a subagent’s thread, the server ends the paused scripts instead. It does the same on the primary thread after the stop at which a [message ends scripts](https://platform.claude.com/docs/en/managed-agents/async-tools-rules#if-a-turn-stops-while-scripts-are-open). For paused scripts at the budget, see [Session budgets with async tools](https://platform.claude.com/docs/en/managed-agents/async-tools-features#session-budgets).
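
To avoid a wait of a few hours on the primary thread, you can flag a thread that stays `running` without events after such a stop. The following sketch is a client-side heuristic, not an API feature. The function, its parameters, and the 10-minute default are assumptions.

```python
from typing import Optional


# Hypothetical heuristic; the 600-second default is an arbitrary assumption.
def may_be_paused(
    status: str,
    stop: Optional[str],
    waiting_calls: int,
    seconds_since_last_event: float,
    quiet_limit: float = 600.0,
) -> bool:
    """Flag a primary thread that might need a message or an interrupt."""
    if status != "running" or waiting_calls > 0:
        return False
    # Only stops other than the budget lead to this state.
    if stop is None or stop == "budget":
        return False
    return seconds_since_last_event >= quiet_limit
```

A quiet thread can also be one whose scripts are still working, and an interrupt ends them, so treat the flag as a reason to look before you act.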

Only an idle event reports a refusal, so no event reports it while a script works. If the agent reads a message before the thread goes idle, no event reports the refusal.

After a refusal, the `requires_action` idle event reports the refusal in `stop_details` (Java, PHP: `stopDetails`; C#, Go: `StopDetails`), even when the refusal gave no category or explanation. Later idle events can repeat it until the next model request, so don’t count each one as a new refusal.

### If an error comes as a thread starts to run again

On the primary thread, a [message ends scripts](https://platform.claude.com/docs/en/managed-agents/async-tools-rules#if-a-turn-stops-while-scripts-are-open) at only one kind of stop, the last in the table of stops: an `exhausted` error from outside a model request. That kind of stop can also come while the server starts to run any thread again, such as right after your answer or message. The thread then goes idle in one of these ways:

* **At `requires_action` with a call that still waits on you:** The idle event has `requires_action` again, and the scripts stay open. The message or answer that you sent stays unread until the thread gets its next input.
* **After you answer the last call that waits on you or after the server resumes its work on a `running` thread:** The idle event has `retries_exhausted`, even though scripts are open. The server ends all of them when the thread next runs, even those that wait on you.
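
The two cases can be summarized by the reason on the idle event. The following sketch is an illustrative model, and the `Outcome` fields and the function name are assumptions, not API values.

```python
from typing import NamedTuple


# Illustrative model only; these names are not API values.
class Outcome(NamedTuple):
    idle_reason: str
    scripts_end_on_next_run: bool


def outcome_of_restart_error(was_requires_action: bool, calls_still_waiting: int) -> Outcome:
    """Model how a thread goes idle when the error comes as it starts to run again."""
    if was_requires_action and calls_still_waiting > 0:
        # The scripts stay open, and your last input stays unread for now.
        return Outcome("requires_action", False)
    # Every open script ends on the next run, even one that waits on you.
    return Outcome("retries_exhausted", True)
```

In the first case, your input is unread, not discarded, so sending the same message again might deliver it twice.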

## If an error ends the scripts

Some errors aren’t stops. After errors such as these, the server ends the thread’s scripts and closes their calls:

* A `session.error` event that ends the turn because of a safety check by Anthropic
* An `exhausted` error that occurs because the thread isn’t allowed to run or to use its model
* On a subagent’s thread, an `exhausted` error that occurs because the Messages API can’t accept an image, a document, a URL, or a file

On the primary thread, an error about an image, a document, a URL, or a file is a stop. So are the [two causes of `model_request_failed_error`](https://platform.claude.com/docs/en/managed-agents/async-tools-errors#while-the-session-runs) that the errors page lists, because each is an `exhausted` error from a model request.
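
The same cause can therefore have a different effect on each kind of thread. The following sketch models only the cases in this section. The cause, thread, and result labels are illustrative names, not API values, and the function returns `unknown` for anything else because the list isn’t exhaustive.

```python
# Illustrative labels only; map real errors to them in your own code.
ENDS_ON_ANY_THREAD = {"safety_check", "not_allowed_to_run_or_use_model"}


def error_effect(cause: str, thread: str) -> str:
    """Return "ends_scripts", "stop", or "unknown" for an error."""
    if cause in ENDS_ON_ANY_THREAD:
        return "ends_scripts"
    if cause == "rejected_content":  # An image, a document, a URL, or a file.
        if thread == "subagent":
            return "ends_scripts"
        if thread == "primary":
            return "stop"
    return "unknown"
```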