---
title: Accept workload authorization grants
url: https://platform.claude.com/docs/en/managed-agents/accept-workload-authorization-grants
description: Set up an OAuth authorization server and an MCP server to give Claude Managed Agents access through workload authorization grants.
featureMetadata:
  status: beta
  betaHeader: managed-agents-2026-04-01
  zdr:
    eligibility: not-eligible
    note: Not eligible for ZDR, except for self-hosted Managed Agents under Legacy ZDR. Sessions are stateful resources; transcripts persist until you delete them.
  supportedModels:
    - claude-fable-5-2
    - claude-mythos-5-2
    - claude-fable-5-1
    - claude-mythos-5-1
    - claude-fable-5
    - claude-mythos-5
    - claude-mythos-preview
    - claude-opus-5-6
    - claude-opus-5-5
    - claude-opus-5
    - claude-sonnet-5-6
    - claude-sonnet-5-5
    - claude-sonnet-5
    - claude-haiku-5-5
    - claude-haiku-4-5-20251001
    - claude-opus-4-8
    - claude-opus-4-7
    - claude-opus-4-6
    - claude-sonnet-4-6
    - claude-opus-4-5-20251101
  supportedPlatforms:
    Claude API: beta
---

<Note>
  Workload authorization grants are in beta and available by request. [Request access](https://claude.com/form/workload-authorization-grants) to test your server.
</Note>

Configure your OAuth authorization server so that agents in [Claude Managed Agents](https://platform.claude.com/docs/en/managed-agents/overview) can obtain an access token for your MCP server with their own identity. Anthropic sends your token endpoint a [workload authorization grant](https://platform.claude.com/docs/en/managed-agents/workload-authorization-grants), a short-lived JSON Web Token (JWT) that identifies an agent and its organization. You verify the grant and return an access token.

This page is for teams that run an MCP server and its authorization server. The grant format is based on the [Workload Authorization Grant draft specification](https://datatracker.ietf.org/doc/draft-carleton-workload-authz-grant/).

These instructions cover Claude Managed Agents only. Claude Tag’s tokens have a different format and don’t pass the checks described here. To accept Claude Tag tokens, see [Connect an authorization server](https://claude.com/docs/claude-tag/admins/federated-access/authorization-server).

Two issuer URLs appear throughout. The **customer issuer** is an Anthropic URL that identifies a customer, which is the organization that runs the agents. **Your server’s issuer** is the URL that identifies your authorization server.

## Before you begin

You need the following:

* **An MCP server:** The server must implement [MCP authorization](https://modelcontextprotocol.io/specification/2025-11-25/basic/authorization), use the streamable HTTP transport, and have a public `https` URL on the default port.
* **An OAuth authorization server:** The server must accept JWT bearer token requests ([RFC 7523](https://www.rfc-editor.org/rfc/rfc7523)) without client authentication and let you inspect the JWT’s header and claims.

## Update your metadata

Anthropic discovers your token endpoint through the metadata that [MCP authorization](https://modelcontextprotocol.io/specification/2025-11-25/basic/authorization) defines. Add the following values to your authorization server metadata:

* **`grant_types_supported`:** Add `urn:ietf:params:oauth:grant-type:jwt-bearer`.
* **`authorization_grant_profiles_supported` (optional):** Add `urn:ietf:params:oauth:grant-profile:wag` to advertise support for workload authorization grants.
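
The following is a minimal sketch of this change, assuming your server builds its metadata document from a dictionary. The `add_wag_support` helper and the starting metadata values are hypothetical.

```python
import json

JWT_BEARER = "urn:ietf:params:oauth:grant-type:jwt-bearer"
WAG_PROFILE = "urn:ietf:params:oauth:grant-profile:wag"


def add_wag_support(metadata: dict, advertise_profile: bool = True) -> dict:
    """Hypothetical helper: return a copy of the metadata with both values added."""
    updated = dict(metadata)
    additions = {"grant_types_supported": JWT_BEARER}
    if advertise_profile:  # The profile value is optional.
        additions["authorization_grant_profiles_supported"] = WAG_PROFILE
    for name, value in additions.items():
        values = list(updated.get(name, []))  # Keep the values already listed.
        if value not in values:
            values.append(value)
        updated[name] = values
    return updated


# Assumed starting metadata, for illustration only.
current = {
    "issuer": "https://auth.example.com",
    "token_endpoint": "https://auth.example.com/token",
    "grant_types_supported": ["authorization_code"],
}
print(json.dumps(add_wag_support(current), indent=2))
```

RFC 8414 applies default grant types only when `grant_types_supported` is omitted. If your metadata omits the field today, list every grant type you support when you add it.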

If your protected resource metadata lists several authorization servers, Anthropic uses the first one.
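
Because the order matters, you might check it before you deploy. This sketch assumes your protected resource metadata uses the `authorization_servers` field from RFC 9728. The function name and URLs are hypothetical.

```python
def first_server_matches(resource_metadata: dict, expected_issuer: str) -> bool:
    """Hypothetical check: is the grant-accepting server listed first?"""
    servers = resource_metadata.get("authorization_servers") or []
    return bool(servers) and servers[0] == expected_issuer


# Assumed metadata with two servers, for illustration only.
resource_metadata = {
    "resource": "https://mcp.example.com/mcp",
    "authorization_servers": [
        "https://auth.example.com",
        "https://legacy-auth.example.com",
    ],
}
print(first_server_matches(resource_metadata, "https://auth.example.com"))  # True
```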

## Trust a customer issuer

Complete the following steps once for each customer:

1. Tell the customer which scopes to request. If a customer can have several accounts with you, also give them an identifier for each account, such as `acme-prod`, to set as `aud_tenant` on their credential.
2. Get the issuer URL from the customer through a channel where you can confirm their identity. Check that it starts with `https://identity.anthropic.com/issuers/`.
3. Store the full URL with that customer’s account or accounts.
4. Give the customer a way to decide what their agents are allowed to do. Let them apply one policy to all of their agents or narrow access by workspace or agent ID.
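
One way to store the result of these steps is sketched here, assuming an in-memory dictionary stands in for your database. The `Customer` record, its field names, and `register_issuer` are hypothetical.

```python
from dataclasses import dataclass
from typing import Optional

ISSUER_PREFIX = "https://identity.anthropic.com/issuers/"


@dataclass
class Customer:
    """Hypothetical record for one trusted customer issuer."""

    issuer: str
    accounts: set  # Identifiers you accept as aud_tenant.
    workspaces: Optional[set] = None  # None means any workspace.
    agent_ids: Optional[set] = None  # None means any agent.

    def allows(self, workspace: str, agent_id: str) -> bool:
        workspace_ok = self.workspaces is None or workspace in self.workspaces
        agent_ok = self.agent_ids is None or agent_id in self.agent_ids
        return workspace_ok and agent_ok


def register_issuer(store: dict, customer: Customer) -> None:
    # Require the Anthropic prefix and a non-empty ID after it.
    if not customer.issuer.startswith(ISSUER_PREFIX) or customer.issuer == ISSUER_PREFIX:
        raise ValueError("not a customer issuer URL")
    # Refuse to let a second customer claim an issuer that is already stored.
    if customer.issuer in store:
        raise ValueError("issuer already registered")
    store[customer.issuer] = customer  # Key by the full URL for exact matching.


customers = {}  # Assumed stand-in for a database table.
register_issuer(
    customers,
    Customer(
        issuer=ISSUER_PREFIX + "iss_abcdefghijklmnopqrstuv",
        accounts={"acme-prod"},
        workspaces={"wrkspc_01JwQvzr7rXLA5AGx3HKfFUJ"},
    ),
)
```

The prefix check shows only that the URL has the expected form. It doesn’t show who owns the issuer, which is why you confirm the customer’s identity in step 2.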

## Verify each grant

Anthropic sends the grant in the `assertion` parameter, without a client ID or secret. The `resource` parameter contains the `resource` value from your protected resource metadata. The `scope` parameter might be absent. The following example includes line breaks for readability:

```http
POST /token HTTP/1.1
Host: auth.example.com
Content-Type: application/x-www-form-urlencoded

grant_type=urn%3Aietf%3Aparams%3Aoauth%3Agrant-type%3Ajwt-bearer
&assertion=eyJhbGciOiJFUzI1NiIs...
&resource=https%3A%2F%2Fmcp.example.com%2Fmcp
&scope=tickets%3Aread
```
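
The following minimal sketch parses a request body like this one. It assumes each parameter, including `resource`, appears at most once. The `parse_token_request` function and its return shape are hypothetical.

```python
from urllib.parse import parse_qs

JWT_BEARER = "urn:ietf:params:oauth:grant-type:jwt-bearer"


def parse_token_request(body: str) -> dict:
    """Hypothetical parser. Raises ValueError with an OAuth error code."""
    # parse_qs percent-decodes values and drops parameters with empty values.
    params = parse_qs(body)
    if any(len(values) > 1 for values in params.values()):
        raise ValueError("invalid_request")  # Assumption: no repeated parameters.
    flat = {name: values[0] for name, values in params.items()}
    if "grant_type" not in flat:
        raise ValueError("invalid_request")
    if flat["grant_type"] != JWT_BEARER:
        raise ValueError("unsupported_grant_type")
    if "assertion" not in flat or "resource" not in flat:
        raise ValueError("invalid_request")
    scope = flat.get("scope")
    return {
        "assertion": flat["assertion"],
        "resource": flat["resource"],
        # None marks an absent scope, so the caller can apply a default.
        "scopes": scope.split() if scope else None,
    }


request = parse_token_request(
    "grant_type=urn%3Aietf%3Aparams%3Aoauth%3Agrant-type%3Ajwt-bearer"
    "&assertion=eyJhbGciOiJFUzI1NiIs..."
    "&resource=https%3A%2F%2Fmcp.example.com%2Fmcp"
    "&scope=tickets%3Aread"
)
print(request["resource"])  # https://mcp.example.com/mcp
print(request["scopes"])  # ['tickets:read']
```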

Before you issue a token, run all of the following checks on the request parameters and the [grant’s header and claims](https://platform.claude.com/docs/en/managed-agents/accept-workload-authorization-grants#grant-claims):

1. **Issuer:** Check that `iss` exactly matches a customer issuer that you stored. Consider also requiring the `tenant` claim to match that customer. Claude Managed Agents uses a unique issuer URL for each customer, but some other issuers serve many customers and distinguish them by `tenant`.
2. **Signature:** Verify the signature with the [issuer’s key identified by `kid`](https://platform.claude.com/docs/en/managed-agents/accept-workload-authorization-grants#how-to-get-the-signing-keys). The grant’s `alg` must equal that key’s `alg` (currently `ES256`). Never accept `none` or an HMAC algorithm.
3. **Type:** Check that the `typ` header is `oauth-wag+jwt`.
4. **Audience:** Check that `aud` is exactly your server’s issuer, either as a string or as the only item in an array.
5. **Time:** Check that the current time is at or after `nbf` and before `exp`. If your server also checks `iat` (the signing time), allow a few seconds of clock skew.
6. **Resource:** Check that the `resource` parameter identifies an MCP server that this customer is allowed to use.
7. **Your identifier:** If you use `aud_tenant`, reject a grant that doesn’t include it. Check that the account it identifies belongs to the customer that `iss` identifies, and issue the token for that account.
8. **Caller:** Apply the customer’s policy to the agent. If you check only the issuer, every agent in the customer’s organization can get access. You can narrow access by `workspace` or `agent_id`. Identify an agent by the combination of `iss` and `sub`, and don’t use `nickname` for authorization.
9. **Scope:** Check that the caller is allowed the scopes in the `scope` parameter, or your default scope if the parameter is absent.
10. **Replay:** Check that you haven’t already accepted a grant with this `jti`. Keep each accepted `jti` at least until the grant’s `exp`.
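
The ten checks can be sketched in order as follows. The function names, the fields of the customer record, and the `invalid_target` code (from RFC 8707) for a rejected resource are assumptions. The sketch doesn’t implement cryptography: `find_key` and `verify_signature` are hypothetical callbacks that you back with your key cache and a vetted JOSE library.

```python
import base64
import json
import time


class GrantError(Exception):
    """Hypothetical error type. The message is the OAuth error code to return."""


def require(ok, error="invalid_grant"):
    if not ok:
        raise GrantError(error)


def decode_part(part: str):
    padded = part + "=" * (-len(part) % 4)  # JWT segments omit base64 padding.
    return json.loads(base64.urlsafe_b64decode(padded))


def verify_grant(assertion, resource, scopes, *, my_issuer, customers,
                 find_key, verify_signature, seen_jti, now=None):
    """Hypothetical verifier. `customers` maps issuer URLs to assumed records."""
    now = time.time() if now is None else now
    try:
        header_part, claims_part, _ = assertion.split(".")
        header, claims = decode_part(header_part), decode_part(claims_part)
    except ValueError:
        raise GrantError("invalid_grant") from None
    require(isinstance(header, dict) and isinstance(claims, dict))

    # 1. Issuer: not yet verified, so it only selects the customer and keys.
    iss = claims.get("iss")
    require(isinstance(iss, str) and iss in customers)
    customer = customers[iss]
    require(claims.get("tenant") == customer["tenant"])

    # 2. Signature: alg must equal the key's alg, never none or HMAC.
    kid, alg = header.get("kid"), header.get("alg")
    require(isinstance(kid, str) and isinstance(alg, str))
    key = find_key(iss, kid)
    require(key is not None and alg == key.get("alg"))
    require(alg.lower() != "none" and not alg.startswith("HS"))
    require(verify_signature(assertion, key))

    # 3. Type and 4. Audience (a string or a one-item array).
    require(header.get("typ") == "oauth-wag+jwt")
    require(claims.get("aud") in (my_issuer, [my_issuer]))

    # 5. Time.
    nbf, exp = claims.get("nbf"), claims.get("exp")
    require(isinstance(nbf, (int, float)) and isinstance(exp, (int, float)))
    require(nbf <= now < exp)

    # 6. Resource.
    require(resource in customer["resources"], "invalid_target")

    # 7. Your identifier: accounts is None if you don't use aud_tenant.
    account = None
    if customer["accounts"] is not None:
        account = claims.get("aud_tenant")
        require(account in customer["accounts"])

    # 8. Caller: None means the customer didn't narrow access by that claim.
    require(isinstance(claims.get("sub"), str))
    for claim, allowed in (("workspace", customer["workspaces"]),
                           ("agent_id", customer["agent_ids"])):
        require(allowed is None or claims.get(claim) in allowed)

    # 9. Scope: fall back to the default if the parameter is absent.
    granted = customer["default_scopes"] if scopes is None else scopes
    require(set(granted) <= set(customer["scopes"]), "invalid_scope")

    # 10. Replay: record the jti last, so a rejected grant isn't marked as used.
    jti = claims.get("jti")
    require(isinstance(jti, str) and (iss, jti) not in seen_jti)
    seen_jti[(iss, jti)] = exp  # Safe to evict after exp.

    return {"caller": (iss, claims["sub"]), "account": account,
            "resource": resource, "scopes": list(granted)}
```

A plain dictionary for `seen_jti` is enough only when requests are handled one at a time in a single process. With concurrent requests or several instances, use a shared store that can check and record a `jti` in one atomic operation.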

## Respond to the token request

If every check passes, return a bearer token with its audience restricted to the `resource` value. Always include `expires_in` so that Anthropic can renew the token before it expires. Don’t issue a refresh token. To renew a token, Anthropic signs a new grant.

```json
{
  "access_token": "eyJhbGciOiJSUzI1NiIs...",
  "token_type": "Bearer",
  "expires_in": 300,
  "scope": "tickets:read"
}
```

If any check fails, return a standard OAuth error response with a code such as `invalid_grant` or `invalid_scope`.
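
The following minimal sketch builds both responses. It swaps in an opaque random token with a server-side record, which is an assumption; a signed JWT access token with the same audience also works. The function names and the record’s fields are hypothetical.

```python
import json
import secrets
import time

HEADERS = {"Content-Type": "application/json", "Cache-Control": "no-store"}
TOKEN_TTL = 300  # Seconds. Assumed value, matching the example response.


def token_response(store: dict, caller, resource: str, scopes: list):
    """Hypothetical helper: return (status, headers, body) for a success."""
    token = secrets.token_urlsafe(32)  # Assumption: opaque token, not a JWT.
    store[token] = {
        "caller": caller,
        "aud": resource,  # Restrict the audience to the requested resource.
        "scopes": scopes,
        "exp": int(time.time()) + TOKEN_TTL,
    }
    body = {
        "access_token": token,
        "token_type": "Bearer",
        "expires_in": TOKEN_TTL,  # Always present. There is no refresh_token.
        "scope": " ".join(scopes),
    }
    return 200, HEADERS, json.dumps(body)


def error_response(error: str):
    """Hypothetical helper: return (status, headers, body) for a failed check."""
    return 400, HEADERS, json.dumps({"error": error})


print(error_response("invalid_grant")[2])  # {"error": "invalid_grant"}
```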

At the MCP server, validate the access token as you would any other.

## Technical details and rules

### Grant claims

A grant expires at most 45 seconds after it’s issued. Ignore any claims you don’t recognize. The following example shows a decoded header:

```json
{
  "alg": "ES256",
  "typ": "oauth-wag+jwt",
  "kid": "key-..."
}
```

The following example shows the decoded claims:

```json
{
  "iss": "https://identity.anthropic.com/issuers/iss_abcdefghijklmnopqrstuv",
  "sub": "wimse://identity.anthropic.com/issuers/iss_abcdefghijklmnopqrstuv/agent/agent_011CYm1BLqPXpQRk5khsSXrs",
  "aud": ["https://auth.example.com"],
  "iat": 1796745600,
  "nbf": 1796745585,
  "exp": 1796745645,
  "jti": "K7QZ3M2XVBN4WJ5RT6YHCD2PLE",
  "tenant": "iss_abcdefghijklmnopqrstuv",
  "workspace": "wrkspc_01JwQvzr7rXLA5AGx3HKfFUJ",
  "agent_id": "agent_011CYm1BLqPXpQRk5khsSXrs",
  "nickname": "Ticket triage",
  "platform": "managed_agents",
  "scope": "tickets:read"
}
```

| Claim | Set by | Value |
| ----- | ----- | ----- |
| `iss` | Anthropic | The customer’s issuer URL. The ID at the end is opaque. |
| `sub` | Anthropic | An identifier for the agent, built from `tenant` and `agent_id` |
| `aud` | Your metadata | An array that contains only your server’s issuer URL, exactly as it appears in your metadata |
| `iat`, `nbf`, `exp`, `jti` | Anthropic | Issue time, not-before time, expiry time, and a unique ID |
| `tenant` | Anthropic | The ID at the end of `iss` |
| `workspace` | Anthropic | The ID of the workspace that the session runs in |
| `agent_id` | Anthropic | The ID of the agent that makes the call. For an inline agent or an outcome evaluation, this is the ID of the session’s agent. |
| `platform` | Anthropic | `managed_agents` |
| `nickname` | Customer | The agent’s name, truncated to 64 characters. It might be absent. |
| `scope` | Customer | The scope configured on the customer’s credential, if any |
| `aud_tenant` | Customer | Your identifier for the customer’s account, if the credential includes one |
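
The following sketch maps these claims to a typed record, treats the claims that the customer sets as optional, and ignores unknown claims. It assumes the grant is already verified. The `Grant` class, its helper properties, and the `future_claim` value are hypothetical.

```python
from dataclasses import dataclass, fields
from typing import Optional


@dataclass(frozen=True)
class Grant:
    """Hypothetical record for the claims of a verified grant."""

    iss: str
    sub: str
    aud: list
    iat: int
    nbf: int
    exp: int
    jti: str
    tenant: str
    workspace: str
    agent_id: str
    platform: str
    nickname: Optional[str] = None  # Display only, never for authorization.
    scope: Optional[str] = None
    aud_tenant: Optional[str] = None

    @classmethod
    def from_claims(cls, claims: dict) -> "Grant":
        known = {f.name for f in fields(cls)}
        # Drop unrecognized claims instead of rejecting the grant.
        return cls(**{k: v for k, v in claims.items() if k in known})

    @property
    def caller(self) -> tuple:
        return (self.iss, self.sub)  # The pair that identifies an agent.

    @property
    def lifetime(self) -> int:
        return self.exp - self.iat  # Seconds from issue to expiry.


grant = Grant.from_claims({
    "iss": "https://identity.anthropic.com/issuers/iss_abcdefghijklmnopqrstuv",
    "sub": "wimse://identity.anthropic.com/issuers/iss_abcdefghijklmnopqrstuv"
           "/agent/agent_011CYm1BLqPXpQRk5khsSXrs",
    "aud": ["https://auth.example.com"],
    "iat": 1796745600,
    "nbf": 1796745585,
    "exp": 1796745645,
    "jti": "K7QZ3M2XVBN4WJ5RT6YHCD2PLE",
    "tenant": "iss_abcdefghijklmnopqrstuv",
    "workspace": "wrkspc_01JwQvzr7rXLA5AGx3HKfFUJ",
    "agent_id": "agent_011CYm1BLqPXpQRk5khsSXrs",
    "platform": "managed_agents",
    "future_claim": "ignored",  # Hypothetical unknown claim.
})
print(grant.lifetime)  # 45
```

In these example values, `exp` is 45 seconds after `iat` and `nbf` is 15 seconds before it.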

### How to get the signing keys

Fetch signing keys only after `iss` matches a customer issuer that you stored. Append `/.well-known/openid-configuration` to the issuer URL and read that document. Check that its `issuer` value equals the issuer URL, then fetch the keys at its `jwks_uri`. Anthropic rotates these keys, so refresh the key set regularly and whenever a grant has a `kid` that you don’t recognize.
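
The following is a minimal sketch of a key cache that follows these rules. The `KeyCache` class, the one-hour maximum age, the ten-second minimum refresh interval, and the `https` check on `jwks_uri` are assumptions, not values that Anthropic specifies.

```python
import json
import time
from urllib.request import urlopen


def fetch_json(url: str) -> dict:
    with urlopen(url, timeout=5) as response:
        return json.load(response)


class KeyCache:
    """Hypothetical per-issuer cache of signing keys (JWKs)."""

    def __init__(self, trusted_issuers, fetch=fetch_json, clock=time.monotonic,
                 max_age=3600, min_interval=10):  # Assumed values, in seconds.
        self._trusted = trusted_issuers
        self._fetch = fetch
        self._clock = clock
        self._max_age = max_age
        self._min_interval = min_interval
        self._entries = {}  # issuer -> (fetch time, {kid: key})

    def _refresh(self, issuer: str) -> None:
        url = issuer.rstrip("/") + "/.well-known/openid-configuration"
        config = self._fetch(url)
        if config.get("issuer") != issuer:
            raise ValueError("issuer mismatch in discovery document")
        jwks_uri = config["jwks_uri"]
        if not jwks_uri.startswith("https://"):  # Assumed extra safeguard.
            raise ValueError("jwks_uri must use https")
        keys = {k["kid"]: k for k in self._fetch(jwks_uri)["keys"] if "kid" in k}
        self._entries[issuer] = (self._clock(), keys)

    def get(self, issuer: str, kid: str):
        """Return the key for kid, or None if the issuer doesn't publish it."""
        # Never make a network request for an issuer you haven't stored.
        if issuer not in self._trusted:
            raise ValueError("untrusted issuer")
        entry = self._entries.get(issuer)
        if entry is None:
            self._refresh(issuer)
        else:
            age = self._clock() - entry[0]
            unknown_kid = kid not in entry[1]
            if age >= self._max_age or (unknown_kid and age >= self._min_interval):
                self._refresh(issuer)
        return self._entries[issuer][1].get(kid)
```

The token endpoint has no client authentication, so anyone can send a grant with a made-up `kid`. The minimum interval limits how many fetches such requests can trigger. The tradeoff is that a grant signed with a new key might be rejected for up to that interval after the previous refresh.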