---
title: Workload authorization grants
url: https://platform.claude.com/docs/en/managed-agents/workload-authorization-grants
description: Let an agent call an OAuth-protected MCP server as itself, with no secret for you to store.
featureMetadata:
  topic:
    title: Managed Agents
    url: https://platform.claude.com/docs/en/managed-agents/overview
  status: beta
  betaHeader: managed-agents-2026-04-01
  zdr:
    eligibility: not-eligible
    note: Not eligible for ZDR, except for self-hosted Managed Agents under Legacy ZDR. Sessions are stateful resources; transcripts persist until you delete them.
  supportedModels:
    - claude-fable-5-2
    - claude-mythos-5-2
    - claude-fable-5-1
    - claude-mythos-5-1
    - claude-fable-5
    - claude-mythos-5
    - claude-mythos-preview
    - claude-opus-5-6
    - claude-opus-5-5
    - claude-opus-5
    - claude-sonnet-5-6
    - claude-sonnet-5-5
    - claude-sonnet-5
    - claude-haiku-5-5
    - claude-haiku-4-5-20251001
    - claude-opus-4-8
    - claude-opus-4-7
    - claude-opus-4-6
    - claude-sonnet-4-6
    - claude-opus-4-5-20251101
  supportedPlatforms:
    Claude API: beta
---

<Note>
  Workload authorization grants are in beta and available by request. [Request access](https://claude.com/form/workload-authorization-grants) for your organization.
</Note>

Workload authorization grants (WAG) are part of agent identity in Claude Managed Agents. They let an agent access an MCP server under its own identity rather than yours. There’s no token or secret for you to create, store, or rotate. WAG is based on the [Workload Authorization Grant draft specification](https://datatracker.ietf.org/doc/draft-carleton-workload-authz-grant/).

Use WAG when an agent doesn’t act on behalf of any one user, such as an agent that triages all new support tickets. If an agent acts for a specific user, for example to read their email, store that user’s token instead (see [Authenticate with vaults](https://platform.claude.com/docs/en/managed-agents/vaults)).

## How it works

You set up the credential once, and Anthropic gets an access token whenever an agent needs one:

1. **You add a `wag` credential to a vault.** The response includes an issuer URL that identifies your organization. You register that issuer with the MCP server’s authorization server.
2. **Anthropic signs a grant.** When a session calls the MCP server, Anthropic signs a grant, a short-lived JSON Web Token (JWT) that identifies the agent and your organization. For everything a grant includes, see [Grant claims](https://platform.claude.com/docs/en/managed-agents/accept-workload-authorization-grants#grant-claims).
3. **Anthropic exchanges the grant for an access token.** It sends the grant to the MCP server’s authorization server and receives an access token in return. It then calls the MCP server with that token.
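
Anthropic runs this exchange for you, so you don’t write this code. The following sketch only illustrates the two requests in step 3. The grant is sent as a standard OAuth JWT bearer assertion (RFC 7523), and the token response has the usual `access_token` field. Check [Accept workload authorization grants](https://platform.claude.com/docs/en/managed-agents/accept-workload-authorization-grants) for the exact parameters. The function names are hypothetical.

```python
from typing import Optional
from urllib.parse import urlencode

# The grant is presented as an RFC 7523 JWT bearer assertion.
JWT_BEARER = "urn:ietf:params:oauth:grant-type:jwt-bearer"


def token_request_body(grant: str, scope: Optional[str] = None) -> str:
    """Hypothetical helper: form body for the authorization server's token endpoint."""
    fields = {"grant_type": JWT_BEARER, "assertion": grant}
    if scope:
        # Without a scope, the server applies its default or refuses the request.
        fields["scope"] = scope
    return urlencode(fields)


def mcp_headers(token_response: dict) -> dict:
    """Hypothetical helper: the MCP call carries the access token, not the grant."""
    return {"Authorization": f"Bearer {token_response['access_token']}"}
```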

## Before you begin

You need the following:

* **Access for your organization:** [Request access](https://claude.com/form/workload-authorization-grants) if you haven’t already.
* **An MCP server that supports WAG:** Check the server’s documentation to confirm support. If you run the server yourself, see [Accept workload authorization grants](https://platform.claude.com/docs/en/managed-agents/accept-workload-authorization-grants).
* **An agent that uses the server:** See [Declare MCP servers on the agent](https://platform.claude.com/docs/en/managed-agents/mcp-connector#declare-mcp-servers-on-the-agent).
* **Permission to create vaults and credentials in the workspace where your agents run:** The `developer` organization role has this permission in the Default Workspace, and the [Workspace Developer role](https://platform.claude.com/docs/en/manage-claude/workspaces#workspace-roles-and-permissions) has it in other workspaces. Authenticate with [CLI sign-in](https://platform.claude.com/docs/en/cli-sdks-libraries/cli/authentication), [Workload Identity Federation](https://platform.claude.com/docs/en/manage-claude/workload-identity-federation), or a [Developer API key](https://platform.claude.com/docs/en/manage-claude/api-keys). Admin API keys aren’t supported.

## Set up the credential

<Steps>
  <Step title="Create a vault">
    [Create a vault](https://platform.claude.com/docs/en/managed-agents/vaults#create-a-vault) for your `wag` credentials. A `wag` credential specifies which server to call, not which agent is calling. Agents that share the vault don’t share an identity: each agent’s grant carries its own agent ID, and each agent gets its own access token.

    <CodeGroup>
      <CodeGroupItem>
        This example uses a token from [CLI sign-in](https://platform.claude.com/docs/en/cli-sdks-libraries/cli/authentication). On a server or in CI, use a token from [Workload Identity Federation](https://platform.claude.com/docs/en/manage-claude/workload-identity-federation) instead. You can also pass a Developer API key in this header.

        ```bash cURL
        curl --fail-with-body -sS https://api.anthropic.com/v1/vaults \
          -H "Authorization: Bearer $(ant auth print-credentials --access-token)" \
          -H "anthropic-version: 2026-10-21" \
          -H "anthropic-beta: managed-agents-2026-04-01" \
          -H "content-type: application/json" \
          -d '{"display_name": "Service accounts"}'
        ```
      </CodeGroupItem>

      <CodeGroupItem>
        ```bash CLI
        ant apply vaults/service_accounts.yaml
        ```

        <File filename="vaults/service_accounts.yaml">
          ```yaml
          # yaml-language-server: $schema=https://platform.claude.com/schemas/ant/beta/vault.json
          display_name: Service accounts
          ```
        </File>

        [`ant apply`](https://platform.claude.com/docs/en/cli-sdks-libraries/cli/apply) creates the vault from `vaults/service_accounts.yaml`, prints its ID, and records it in `claude-lock.json`.
      </CodeGroupItem>

      ```python Python
      from anthropic import Anthropic

      client = Anthropic()
      vault = client.beta.vaults.create(display_name="Service accounts")
      print(vault.id)
      ```

      ```typescript TypeScript
      import Anthropic from "@anthropic-ai/sdk";

      const client = new Anthropic();
      const vault = await client.beta.vaults.create({ display_name: "Service accounts" });
      console.log(vault.id);
      ```

      ```csharp C#
      // Assumes `client` is an initialized Anthropic SDK client.
      var vault = await client.Beta.Vaults.Create(new() { DisplayName = "Service accounts" });
      Console.WriteLine(vault.ID);
      ```

      ```go Go
      client := anthropic.NewClient()
      ctx := context.Background()

      vault, err := client.Beta.Vaults.New(ctx, anthropic.BetaVaultNewParams{
      	DisplayName: "Service accounts",
      })
      if err != nil {
      	panic(err)
      }
      fmt.Println(vault.ID)
      ```

      ```java Java
      // Assumes `client` is an initialized Anthropic SDK client.
      var vault = client.beta().vaults().create(VaultCreateParams.builder()
          .displayName("Service accounts")
          .build());
      IO.println(vault.id());
      ```

      ```php PHP
      // Assumes $client is an initialized Anthropic SDK client.
      $vault = $client->beta->vaults->create(displayName: 'Service accounts');
      echo $vault->id . "\n";
      ```

      ```ruby Ruby
      require "anthropic"

      client = Anthropic::Client.new
      vault = client.beta.vaults.create(display_name: "Service accounts")
      puts vault.id
      ```

      ```rust Rust
      // Assumes `client` is an initialized Anthropic SDK client.
      let params = VaultCreateParams::new("Service accounts");
      let vault = client.beta().vaults().create(params).await?;
      println!("{}", vault.id);
      ```

      ```hcl Terraform
      resource "anthropic_beta_vault" "service_accounts" {
        display_name = "Service accounts"
      }
      ```
    </CodeGroup>

    Copy the vault’s ID from the output. You use it in the next step.
  </Step>

  <Step title="Add the credential to the vault">
    Create a credential with `type` set to `wag` and the following fields. The MCP server’s documentation tells you which optional fields to set. These fields are immutable, so to change one, [replace the credential](https://platform.claude.com/docs/en/managed-agents/workload-authorization-grants#if-you-need-to-change-a-credential).

    * **`mcp_server_url` (java: `mcpServerUrl`; php: `mcpServerURL`; csharp: `McpServerUrl`; go: `MCPServerURL`):** The server’s `https` URL, as declared on the agent.
    * **`scope` (csharp, go: `Scope`) (optional):** The OAuth scopes to request, separated by spaces. The authorization server determines which scopes to grant. If you omit this field, the authorization server applies its default scope or refuses the request.
    * **`aud_tenant` (java, php: `audTenant`; csharp, go: `AudTenant`) (optional):** The identifier of your account on the authorization server, such as `acme-prod`. Set it if the server requires one, typically when you have [several accounts on one server](https://platform.claude.com/docs/en/managed-agents/workload-authorization-grants#if-you-have-several-accounts-on-one-server).

    Before you run the example, replace the following values:

    * **`vlt_011CZkZDLs7fYzm1hXNPeRjv`:** The ID of the vault you created.
    * **`https://mcp.example.com/mcp`:** Your MCP server’s URL.
    * **`tickets:read`:** The scopes to request. If you don’t need any, remove the field.

    <CodeGroup>
      <CodeGroupItem>
        This example uses a token from [CLI sign-in](https://platform.claude.com/docs/en/cli-sdks-libraries/cli/authentication), but any of the [supported credentials](https://platform.claude.com/docs/en/managed-agents/workload-authorization-grants#before-you-begin) works in this header.

        ```bash cURL
        curl --fail-with-body -sS \
          https://api.anthropic.com/v1/vaults/vlt_011CZkZDLs7fYzm1hXNPeRjv/credentials \
          -H "Authorization: Bearer $(ant auth print-credentials --access-token)" \
          -H "anthropic-version: 2026-10-21" \
          -H "anthropic-beta: managed-agents-2026-04-01" \
          -H "content-type: application/json" \
          -d '{
            "display_name": "Tickets",
            "auth": {
              "type": "wag",
              "mcp_server_url": "https://mcp.example.com/mcp",
              "scope": "tickets:read"
            }
          }'
        ```
      </CodeGroupItem>

      <CodeGroupItem>
        Pass `auth` with the `--auth` flag rather than through standard input. Some `ant` releases silently drop `scope` when it’s passed through standard input.

        ```bash CLI
        ant beta:vaults:credentials create \
          --vault-id vlt_011CZkZDLs7fYzm1hXNPeRjv \
          --display-name Tickets \
          --auth '{type: wag, mcp_server_url: "https://mcp.example.com/mcp", scope: "tickets:read"}'
        ```
      </CodeGroupItem>
    </CodeGroup>
  </Step>

  <Step title="Copy your issuer URL">
    Copy the `issuer` URL from the `auth` object in the response. It identifies your organization in every grant. The URL is an identifier, so it doesn’t open in a browser. All of your `wag` credentials share the same issuer.

    ```json
    {
      "type": "wag",
      "mcp_server_url": "https://mcp.example.com/mcp",
      "aud_tenant": null,
      "scope": "tickets:read",
      "issuer": "https://identity.anthropic.com/issuers/iss_abcdefghijklmnopqrstuv"
    }
    ```
  </Step>

  <Step title="Register the issuer with the authorization server">
    Where you register your issuer depends on the MCP server. In the server’s documentation or admin settings, look for how to accept workload authorization grants. Register your full issuer URL there and give your agents access. If you run the server yourself, see [Trust a customer issuer](https://platform.claude.com/docs/en/managed-agents/accept-workload-authorization-grants#trust-a-customer-issuer).

    To give your agents access, you might also need the following:

    * **Agent IDs:** Include every agent that calls the server in a [multiagent session](https://platform.claude.com/docs/en/managed-agents/multiagent-orchestration#connect-agents-to-mcp-servers). An [inline agent](https://platform.claude.com/docs/en/managed-agents/multiagent-orchestration#predefined-and-inline-agents) uses the identity of the session’s agent.
    * **A workspace ID:** Use the ID of the [workspace where the sessions run](https://platform.claude.com/docs/en/manage-claude/workspaces). It covers every current and future agent in that workspace.
  </Step>

  <Step title="Start a session with the vault">
    [Reference the vault at session creation](https://platform.claude.com/docs/en/managed-agents/vaults#reference-the-vault-at-session-creation), as you would any other vault.
  </Step>
</Steps>
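
If you script the setup, the first three steps can be chained as in the following minimal sketch. The endpoints, headers, and request bodies come from the cURL examples. The helper names and the `send` parameter are hypothetical, and the sketch assumes the vault’s ID is returned in the response’s `id` field.

```python
import json
import urllib.request
from typing import Optional, Tuple

API = "https://api.anthropic.com"


def post(path: str, body: dict, token: str) -> dict:
    """Hypothetical helper: POST JSON with the headers from the cURL examples."""
    request = urllib.request.Request(
        API + path,
        data=json.dumps(body).encode(),
        headers={
            "Authorization": f"Bearer {token}",
            "anthropic-version": "2026-10-21",
            "anthropic-beta": "managed-agents-2026-04-01",
            "content-type": "application/json",
        },
        method="POST",
    )
    with urllib.request.urlopen(request) as response:
        return json.load(response)


def set_up_wag(
    token: str, server_url: str, scope: Optional[str] = None, send=post
) -> Tuple[str, str]:
    """Hypothetical helper: returns the vault ID and the issuer URL."""
    # Step 1: create the vault. Assumption: its ID is in the "id" field.
    vault = send("/v1/vaults", {"display_name": "Service accounts"}, token)

    # Step 2: add the wag credential, leaving out scope if none is needed.
    auth = {"type": "wag", "mcp_server_url": server_url}
    if scope:
        auth["scope"] = scope
    credential = send(
        f"/v1/vaults/{vault['id']}/credentials",
        {"display_name": "Tickets", "auth": auth},
        token,
    )

    # Step 3: read the issuer from the response's auth object.
    return vault["id"], credential["auth"]["issuer"]
```

For example, call `set_up_wag(token, "https://mcp.example.com/mcp", "tickets:read")`, register the returned issuer with the authorization server, and reference the returned vault ID when you create a session.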

## Check the result

Creating a credential doesn’t contact the server, so run a session to test the setup:

1. Send the session a message that requires one of the server’s tools. If the call requires approval, [confirm the tool call](https://platform.claude.com/docs/en/managed-agents/events-and-streaming#confirm-a-tool-call).
2. In the [session’s events](https://platform.claude.com/docs/en/managed-agents/events-and-streaming#list-past-events), look for an `agent.mcp_tool_result` event with the tool’s output. If you see an error instead, see [If a call fails](https://platform.claude.com/docs/en/managed-agents/workload-authorization-grants#if-a-call-fails).
3. If the MCP server provides logs or a dashboard, check that the call appears under the agent you expect.
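
To automate step 2, you might scan the events you listed with a check like the following sketch. It assumes each event is parsed JSON whose name is in a `type` field. The function name and return values are hypothetical.

```python
from typing import Iterable


def check_setup(events: Iterable[dict]) -> str:
    """Hypothetical helper: summarize the MCP tool results in a session's events."""
    # Assumption: the event name is in the "type" field.
    results = [e for e in events if e.get("type") == "agent.mcp_tool_result"]
    if not results:
        # No tool ran, so look for a session.error event or a pending approval.
        return "no tool result"
    if any(not result.get("is_error") for result in results):
        # At least one call returned the tool's output.
        return "ok"
    return "all tool calls failed"
```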

The [validation endpoint for OAuth credentials](https://platform.claude.com/docs/en/managed-agents/vaults#diagnose-an-o-auth-refresh-failure) doesn’t support `wag` credentials.

## Technical details, rules, and special cases

### How tokens are shared and renewed

Anthropic requests an access token the first time a call needs one. It requests a new one when the token nears expiry or the server returns a 401 response. Each agent gets its own access token for each credential, and all of that agent’s sessions that use the credential share the token. An inline agent or an [outcome evaluation](https://platform.claude.com/docs/en/managed-agents/define-outcomes) uses the token of the session’s agent.
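
One way to picture these rules is a cache keyed by agent and credential. The following sketch is a model of the behavior, not Anthropic’s implementation. The class and its parameters are hypothetical.

```python
import time


class TokenCache:
    """Hypothetical model: one access token for each (agent, credential) pair."""

    def __init__(self, exchange, margin_seconds, clock=time.time):
        # exchange(agent_id, credential_id) returns (token, lifetime_in_seconds).
        self._exchange = exchange
        self._margin = margin_seconds
        self._clock = clock
        self._tokens = {}

    def get(self, agent_id, credential_id):
        # The session isn't part of the key, so an agent's sessions share a token.
        key = (agent_id, credential_id)
        entry = self._tokens.get(key)
        if entry is None or entry[1] - self._clock() <= self._margin:
            # First use, or the token is near expiry: request a new one.
            token, lifetime = self._exchange(agent_id, credential_id)
            entry = (token, self._clock() + lifetime)
            self._tokens[key] = entry
        return entry[0]

    def on_unauthorized(self, agent_id, credential_id):
        # After a 401, drop the token so the next get() requests a new one.
        self._tokens.pop((agent_id, credential_id), None)
```

In this model, an inline agent or an outcome evaluation passes the ID of the session’s agent, so it gets the same cached token.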

### If a call fails

If Anthropic can’t get a valid token, or the MCP server rejects the token, the session reports an error:

* **While connecting to the server:** The session emits a [`session.error` event](https://platform.claude.com/docs/en/managed-agents/mcp-connector#handle-connection-and-authentication-failures), and the turn continues without the server’s tools. The error type is `mcp_authentication_failed_error` for a refused grant or token, and `mcp_connection_failed_error` when the token endpoint is unavailable.
* **During a tool call:** The session emits an `agent.mcp_tool_result` event with `is_error` (java, php: `isError`; csharp, go: `IsError`) set to `true`.
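
The following sketch shows how you might tell these cases apart when you read a session’s events. It assumes the event name is in a `type` field and the error type is in `error.type`, so confirm the shape against the events you receive. The function name and messages are hypothetical.

```python
from typing import Optional

CONNECTION_ERRORS = {
    "mcp_authentication_failed_error": "grant or token refused",
    "mcp_connection_failed_error": "token endpoint might be unavailable",
}


def describe_failure(event: dict) -> Optional[str]:
    """Hypothetical helper: describe an MCP failure, or return None for other events."""
    if event.get("type") == "session.error":
        # Assumption: the error type is nested under "error".
        return CONNECTION_ERRORS.get(event.get("error", {}).get("type"))
    if event.get("type") == "agent.mcp_tool_result" and event.get("is_error"):
        # The flag alone doesn't give the cause, so read the result's content.
        return "tool call failed"
    return None
```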

To try again, send the session another message. After the authorization server refuses a grant, Anthropic backs off before it sends another one, even for new sessions. To request a new token immediately, [replace the credential](https://platform.claude.com/docs/en/managed-agents/workload-authorization-grants#if-you-need-to-change-a-credential).

Anthropic limits how many grants it signs for your organization each minute. If you exceed the limit, calls that need a new token fail until the next minute.

### If you have several accounts on one server

The name `aud_tenant` is short for “audience tenant.” The audience is the authorization server that receives the grant, and the tenant is your account on that server.

One authorization server often serves many accounts, and your issuer is the same for all of your accounts. For example, you might have two accounts with an issue tracker, `acme-prod` and `acme-sandbox`, behind the same MCP server URL. Create one credential for each account, in separate vaults, and set `aud_tenant` (java, php: `audTenant`; csharp, go: `AudTenant`) to that account’s identifier. The authorization server can then issue the token for the correct account. A session uses one credential for each server URL, so reference only the vault for the account you want.
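
The following sketch builds the two request bodies for this example. The URL is the placeholder from the setup steps, and the helper name and display names are hypothetical. The `auth` objects differ only in `aud_tenant`.

```python
SERVER_URL = "https://mcp.example.com/mcp"  # Placeholder: both accounts use this URL.


def tenant_credential(tenant: str) -> dict:
    """Hypothetical helper: request body for one account's wag credential."""
    return {
        "display_name": f"Issue tracker ({tenant})",  # Hypothetical display name.
        "auth": {
            "type": "wag",
            "mcp_server_url": SERVER_URL,
            "aud_tenant": tenant,  # Tells the authorization server which account to use.
        },
    }


# Send each body to a different vault, then reference only one vault per session.
bodies = {tenant: tenant_credential(tenant) for tenant in ("acme-prod", "acme-sandbox")}
```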

### If you use an identity provider

Using an identity provider to control which agents get access is in beta. For integration details, mention your provider when you request access.

### If you need to change a credential

You can update `display_name` (java, php: `displayName`; csharp, go: `DisplayName`) and `metadata` (csharp, go: `Metadata`), but not the fields in `auth` (csharp, go: `Auth`). To change one of those fields, record the credential’s current values, archive or delete the credential, and create a new one. Record the values first, because an archived `wag` credential has no value for `scope` (csharp, go: `Scope`), `aud_tenant` (java, php: `audTenant`; csharp, go: `AudTenant`), or `issuer` (csharp, go: `Issuer`).
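
A minimal sketch of the recording step follows. It builds the new credential’s request body from the current one, and assumes you pass the credential as parsed JSON with the field names used on this page and that `metadata` is accepted at creation. The helper name is hypothetical.

```python
AUTH_FIELDS = ("type", "mcp_server_url", "scope", "aud_tenant")


def replacement_body(credential: dict, **auth_changes) -> dict:
    """Hypothetical helper: call it before you archive or delete the credential."""
    # issuer is left out because it comes from the response, not the request.
    auth = {field: credential["auth"].get(field) for field in AUTH_FIELDS}
    auth.update(auth_changes)
    body = {
        "display_name": credential["display_name"],
        # Drop unset fields. Passing scope=None removes the scope.
        "auth": {field: value for field, value in auth.items() if value is not None},
    }
    if credential.get("metadata"):
        # Assumption: metadata can be set when you create the credential.
        body["metadata"] = credential["metadata"]
    return body
```

For example, `replacement_body(credential, aud_tenant="acme-prod")` keeps the URL and scope and sets the tenant.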

### If another credential matches the same server

A `wag` credential follows the same rules as other MCP credentials. See [Add a credential](https://platform.claude.com/docs/en/managed-agents/vaults#add-a-credential) for duplicates in one vault, and [Reference the vault at session creation](https://platform.claude.com/docs/en/managed-agents/vaults#reference-the-vault-at-session-creation) for matches in several vaults.

### Field limits

| Field | Maximum | Format |
| ----- | ----- | ----- |
| `mcp_server_url` (java: `mcpServerUrl`; php: `mcpServerURL`; csharp: `McpServerUrl`; go: `MCPServerURL`) | 2,047 characters | Default port, public ASCII hostname with no trailing dot, no username or password |
| `scope` (csharp, go: `Scope`) | 512 characters, 16 values | OAuth scope values, excluding scopes that Anthropic reserves |
| `aud_tenant` (java, php: `audTenant`; csharp, go: `AudTenant`) | 256 characters | Printable ASCII with no spaces |

The MCP server URL can’t point to an [MCP tunnel](https://platform.claude.com/docs/en/agents-and-tools/mcp-tunnels/overview).
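
You can catch most of these limits before you send the request. The following sketch assumes that “default port” allows either no port or `443`, and that scope values follow the RFC 6749 character set. It can’t check whether a hostname is public, whether a scope is reserved, or whether the URL points to a tunnel. The function name is hypothetical.

```python
import re
from typing import List
from urllib.parse import urlsplit

# Assumption: scope values use the RFC 6749 scope-token character set.
SCOPE_VALUE = re.compile(r"[\x21\x23-\x5b\x5d-\x7e]+")
TENANT = re.compile(r"[\x21-\x7e]{1,256}")  # Printable ASCII, no spaces.


def invalid_fields(auth: dict) -> List[str]:
    """Hypothetical helper: names of the fields that break a documented limit."""
    invalid = []

    url = auth["mcp_server_url"]
    parts = urlsplit(url)
    host = parts.hostname or ""
    try:
        default_port = parts.port in (None, 443)  # Assumption: an explicit 443 is allowed.
    except ValueError:
        default_port = False  # The port isn't a valid number.
    if (
        len(url) > 2047
        or parts.scheme != "https"
        or not default_port
        or not host
        or not host.isascii()
        or host.endswith(".")
        or "@" in parts.netloc  # A username or password is present.
    ):
        invalid.append("mcp_server_url")

    scope = auth.get("scope")
    if scope is not None:
        values = scope.split(" ")
        well_formed = all(SCOPE_VALUE.fullmatch(value) for value in values)
        if len(scope) > 512 or len(values) > 16 or not well_formed:
            invalid.append("scope")

    tenant = auth.get("aud_tenant")
    if tenant is not None and not TENANT.fullmatch(tenant):
        invalid.append("aud_tenant")

    return invalid
```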

## Availability

Workload authorization grants are in beta on every model.

### API support

#### Claude API

| API | Status | Models |
| ----- | ----- | ----- |
| [Managed Agents](https://platform.claude.com/docs/en/managed-agents/overview) | Beta | [All models](https://platform.claude.com/docs/en/models/overview) |

### Required beta headers

[Beta headers overview](https://platform.claude.com/docs/en/api/beta-headers)

Beta headers allow you to access experimental features and new model capabilities before they become part of the standard API.

* `managed-agents-2026-04-01`

### Data handling

[Data handling overview](https://platform.claude.com/docs/en/manage-claude/api-and-data-retention#feature-eligibility)

| Item | Zero data retention | HIPAA |
| ----- | ----- | ----- |
| Status | Not eligible | Not eligible |
| Details | Not eligible for ZDR, except for self-hosted Managed Agents under Legacy ZDR. Sessions are stateful resources; transcripts persist until you delete them. [Learn more](https://platform.claude.com/docs/en/managed-agents/self-hosted-data-and-access#how-long-data-is-kept) | Not eligible for HIPAA. Applies to all Managed Agents sub-features. |

Applicable endpoints:

* `/v1/agents`
* `/v1/sessions`
* `/v1/environments`

## Next steps

<CardGroup cols={2}>
  <Card title="Permission policies" icon="check" href="https://platform.claude.com/docs/en/managed-agents/permission-policies">
    Control when the agent can run the server’s tools.
  </Card>
</CardGroup>
