---
title: Accessing GitHub
url: https://platform.claude.com/docs/en/managed-agents/github
description: Connect your agent to GitHub repositories for cloning, reading, and creating pull requests.
featureMetadata:
  topic:
    title: Managed Agents
    url: https://platform.claude.com/docs/en/managed-agents/overview
  status: beta
  betaHeader: managed-agents-2026-04-01
  zdr:
    eligibility: not-eligible
    note: Not eligible for ZDR, except for self-hosted Managed Agents under Legacy ZDR. Sessions are stateful resources; transcripts persist until you delete them.
  supportedModels:
    - claude-fable-5-2
    - claude-mythos-5-2
    - claude-fable-5-1
    - claude-mythos-5-1
    - claude-fable-5
    - claude-mythos-5
    - claude-mythos-preview
    - claude-opus-5-6
    - claude-opus-5-5
    - claude-opus-5
    - claude-sonnet-5-6
    - claude-sonnet-5-5
    - claude-sonnet-5
    - claude-haiku-5-5
    - claude-haiku-4-5-20251001
    - claude-opus-4-8
    - claude-opus-4-7
    - claude-opus-4-6
    - claude-sonnet-4-6
    - claude-opus-4-5-20251101
  supportedPlatforms:
    Claude API: beta
    Claude Platform on AWS: beta
    Claude Models on Google Cloud (Anthropic managed): beta
---

You can mount a GitHub repository in your session sandbox and connect to the GitHub MCP server to create pull requests.

GitHub repositories are cached, so future sessions that use the same repository start faster.

## GitHub MCP and session resources

First, create an agent that declares the GitHub MCP server. The agent definition holds the server URL but no authentication token:

<CodeGroup defaultLanguage="CLI">
  ```bash cURL
  curl -fsS https://api.anthropic.com/v1/agents \
    -H "x-api-key: $ANTHROPIC_API_KEY" \
    -H "anthropic-version: 2026-10-21" \
    -H "anthropic-beta: managed-agents-2026-04-01" \
    -H "content-type: application/json" \
    -d '{
      "name": "Code Reviewer",
      "model": "claude-opus-5-6",
      "system": "You are a code review assistant with access to GitHub.",
      "mcp_servers": [
        {
          "type": "url",
          "name": "github",
          "url": "https://api.githubcopilot.com/mcp/"
        }
      ],
      "tools": [
        {
          "type": "agent_toolset_20260401",
          "configs": [
            {"name": "web_search", "enabled": false},
            {"name": "web_fetch", "enabled": false}
          ]
        },
        {
          "type": "mcp_toolset",
          "mcp_server_name": "github"
        }
      ]
    }'
  ```

  <CodeGroupItem>
    ```bash CLI
    ant apply code-reviewer.md
    ```

    <File filename="code-reviewer.md">
      ```markdown
      ---
      name: Code Reviewer
      model: claude-opus-5-6
      mcp_servers:
        - type: url
          name: github
          url: https://api.githubcopilot.com/mcp/
      tools:
        - type: agent_toolset_20260401
          configs:
            - name: web_search
              enabled: false
            - name: web_fetch
              enabled: false
        - type: mcp_toolset
          mcp_server_name: github
      ---

      You are a code review assistant with access to GitHub.
      ```
    </File>
  </CodeGroupItem>

  ```python Python
  agent = client.beta.agents.create(
      name="Code Reviewer",
      model="claude-opus-5-6",
      system="You are a code review assistant with access to GitHub.",
      mcp_servers=[
          {
              "type": "url",
              "name": "github",
              "url": "https://api.githubcopilot.com/mcp/",
          },
      ],
      tools=[
          {
              "type": "agent_toolset_20260401",
              "configs": [
                  {"name": "web_search", "enabled": False},
                  {"name": "web_fetch", "enabled": False},
              ],
          },
          {
              "type": "mcp_toolset",
              "mcp_server_name": "github",
          },
      ],
  )
  ```

  ```typescript TypeScript
  const agent = await client.beta.agents.create({
    name: "Code Reviewer",
    model: "claude-opus-5-6",
    system: "You are a code review assistant with access to GitHub.",
    mcp_servers: [
      {
        type: "url",
        name: "github",
        url: "https://api.githubcopilot.com/mcp/"
      }
    ],
    tools: [
      {
        type: "agent_toolset_20260401",
        configs: [
          { name: "web_search", enabled: false },
          { name: "web_fetch", enabled: false }
        ]
      },
      {
        type: "mcp_toolset",
        mcp_server_name: "github"
      }
    ]
  });
  ```

  ```csharp C#
  var agent = await client.Beta.Agents.Create(new()
  {
      Name = "Code Reviewer",
      Model = BetaManagedAgentsModel.ClaudeOpus5_6,
      System = "You are a code review assistant with access to GitHub.",
      McpServers =
      [
          new() { Name = "github", Url = "https://api.githubcopilot.com/mcp/" },
      ],
      Tools =
      [
          new BetaManagedAgentsAgentToolset20260401Params
          {
              Configs =
              [
                  new BetaManagedAgentsWebSearchToolConfigParams { Enabled = false },
                  new BetaManagedAgentsWebFetchToolConfigParams { Enabled = false },
              ],
          },
          new BetaManagedAgentsMcpToolsetParams { McpServerName = "github" },
      ],
  });
  ```

  ```go Go
  agent, err := client.Beta.Agents.New(ctx, anthropic.BetaAgentNewParams{
  	Name: "Code Reviewer",
  	Model: anthropic.BetaManagedAgentsModelConfigParams{
  		ID: anthropic.BetaManagedAgentsModelClaudeOpus5_6,
  	},
  	System: anthropic.String("You are a code review assistant with access to GitHub."),
  	MCPServers: []anthropic.BetaManagedAgentsURLMCPServerParams{
  		{
  			Name: "github",
  			URL:  "https://api.githubcopilot.com/mcp/",
  		},
  	},
  	Tools: []anthropic.BetaAgentNewParamsToolUnion{
  		{
  			OfAgentToolset20260401: &anthropic.BetaManagedAgentsAgentToolset20260401Params{
  				Configs: []anthropic.BetaManagedAgentsAgentToolConfigParamsUnion{
  					{OfWebSearch: &anthropic.BetaManagedAgentsWebSearchToolConfigParams{
  						Enabled: anthropic.Bool(false),
  					}},
  					{OfWebFetch: &anthropic.BetaManagedAgentsWebFetchToolConfigParams{
  						Enabled: anthropic.Bool(false),
  					}},
  				},
  			},
  		},
  		{
  			OfMCPToolset: &anthropic.BetaManagedAgentsMCPToolsetParams{
  				MCPServerName: "github",
  			},
  		},
  	},
  })
  if err != nil {
  	panic(err)
  }
  ```

  ```java Java
  var agent = client.beta().agents().create(AgentCreateParams.builder()
      .name("Code Reviewer")
      .model(BetaManagedAgentsModel.CLAUDE_OPUS_5_6)
      .system("You are a code review assistant with access to GitHub.")
      .addMcpServer(BetaManagedAgentsUrlMcpServerParams.builder()
          .name("github")
          .url("https://api.githubcopilot.com/mcp/")
          .build())
      .addTool(BetaManagedAgentsAgentToolset20260401Params.builder()
          .addConfig(BetaManagedAgentsWebSearchToolConfigParams.builder()
              .enabled(false)
              .build())
          .addConfig(BetaManagedAgentsWebFetchToolConfigParams.builder()
              .enabled(false)
              .build())
          .build())
      .addTool(BetaManagedAgentsMcpToolsetParams.builder()
          .mcpServerName("github")
          .build())
      .build());
  ```

  ```php PHP
  use Anthropic\Beta\Agents\BetaManagedAgentsAgentToolset20260401Params;
  use Anthropic\Beta\Agents\BetaManagedAgentsModel;
  use Anthropic\Beta\Agents\BetaManagedAgentsWebFetchToolConfigParams;
  use Anthropic\Beta\Agents\BetaManagedAgentsWebSearchToolConfigParams;

  $agent = $client->beta->agents->create(
      name: 'Code Reviewer',
      model: BetaManagedAgentsModel::CLAUDE_OPUS_5_6,
      system: 'You are a code review assistant with access to GitHub.',
      mcpServers: [
          [
              'type' => 'url',
              'name' => 'github',
              'url' => 'https://api.githubcopilot.com/mcp/',
          ],
      ],
      tools: [
          BetaManagedAgentsAgentToolset20260401Params::with(
              configs: [
                  BetaManagedAgentsWebSearchToolConfigParams::with(enabled: false),
                  BetaManagedAgentsWebFetchToolConfigParams::with(enabled: false),
              ],
          ),
          [
              'type' => 'mcp_toolset',
              'mcpServerName' => 'github',
          ],
      ],
  );
  ```

  ```ruby Ruby
  agent = client.beta.agents.create(
    name: "Code Reviewer",
    model: Anthropic::Beta::BetaManagedAgentsModel::CLAUDE_OPUS_5_6,
    system_: "You are a code review assistant with access to GitHub.",
    mcp_servers: [
      {
        type: "url",
        name: "github",
        url: "https://api.githubcopilot.com/mcp/"
      }
    ],
    tools: [
      {
        type: "agent_toolset_20260401",
        configs: [
          {name: "web_search", enabled: false},
          {name: "web_fetch", enabled: false}
        ]
      },
      {
        type: "mcp_toolset",
        mcp_server_name: "github"
      }
    ]
  )
  ```

  ```rust Rust
  let server = BetaManagedAgentsUrlMcpServerParams::builder()
      .name("github")
      .url("https://api.githubcopilot.com/mcp/")
      .build();
  let toolset = BetaManagedAgentsAgentToolset20260401Params::new()
      .add_config(BetaManagedAgentsWebSearchToolConfigParams::new().enabled(false))
      .add_config(BetaManagedAgentsWebFetchToolConfigParams::new().enabled(false));

  let params = AgentCreateParams::builder()
      .name("Code Reviewer")
      .model(BetaManagedAgentsModel::ClaudeOpus5_6)
      .system("You are a code review assistant with access to GitHub.")
      .add_mcp_server(server)
      .add_tool(toolset)
      .add_tool(BetaManagedAgentsMcpToolsetParams::new("github"))
      .build();
  let agent = client.beta().agents().create(params).await?;
  ```

  ```hcl Terraform
  resource "anthropic_beta_agent" "code_reviewer" {
    name  = "Code Reviewer"
    model = { id = "claude-opus-5-6" }
    mcp_servers = [
      { url = { name = "github", url = "https://api.githubcopilot.com/mcp/" } },
    ]
    tools = [
      {
        agent_toolset_20260401 = {
          configs = [
            { web_search = { enabled = false } },
            { web_fetch = { enabled = false } },
          ]
        }
      },
      {
        mcp_toolset = {
          mcp_server_name = "github"
        }
      },
    ]
    system = "You are a code review assistant with access to GitHub."
  }
  ```
</CodeGroup>
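
The `mcp_toolset` entry refers to the server by name, so its `mcp_server_name` has to match the `name` of an entry in `mcp_servers`. The following is a minimal sketch of a local check for typos in that pairing. `unresolved_mcp_toolsets` is a hypothetical helper, not part of the SDK, and it assumes the same dictionary shapes as the Python request.

```python
def unresolved_mcp_toolsets(mcp_servers: list, tools: list) -> list:
    """Hypothetical helper: return toolset server names with no matching declaration."""
    declared = {server["name"] for server in mcp_servers}
    return [
        tool["mcp_server_name"]
        for tool in tools
        # Only mcp_toolset entries point at a server; other tool types are skipped.
        if tool["type"] == "mcp_toolset" and tool["mcp_server_name"] not in declared
    ]


mcp_servers = [
    {"type": "url", "name": "github", "url": "https://api.githubcopilot.com/mcp/"},
]
tools = [
    {"type": "agent_toolset_20260401"},
    {"type": "mcp_toolset", "mcp_server_name": "github"},
]

print(unresolved_mcp_toolsets(mcp_servers, tools))  # []
```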

Then create a session that mounts the GitHub repository. With a `limited` [environment](https://platform.claude.com/docs/en/managed-agents/environments#networking), session creation fails with a 400 error when the agent declares an MCP server whose host is not in `allowed_hosts` (java, php: `allowedHosts`; csharp, go: `AllowedHosts`). For this agent, that host is `api.githubcopilot.com`. To turn the check off, set `allow_mcp_servers` (java: `allowMcpServers`; php: `allowMCPServers`; csharp: `AllowMcpServers`; go: `AllowMCPServers`) to `true` in the environment’s networking configuration.

<CodeGroup>
  ```bash cURL
  curl -fsS https://api.anthropic.com/v1/sessions \
    -H "x-api-key: $ANTHROPIC_API_KEY" \
    -H "anthropic-version: 2026-10-21" \
    -H "anthropic-beta: managed-agents-2026-04-01" \
    -H "content-type: application/json" \
    -d @- <<JSON
  {
    "agent": "$agent_id",
    "environment_id": "$environment_id",
    "resources": [
      {
        "type": "github_repository",
        "url": "https://github.com/org/repo",
        "mount_path": "/workspace/repo",
        "authorization_token": "ghp_your_github_token"
      }
    ]
  }
  JSON
  ```

  ```bash CLI
  ant beta:sessions create \
    --agent "$AGENT_ID" \
    --environment-id "$ENVIRONMENT_ID" <<'EOF'
  resources:
    - type: github_repository
      url: https://github.com/org/repo
      mount_path: /workspace/repo
      authorization_token: ghp_your_github_token
  EOF
  ```

  ```python Python
  session = client.beta.sessions.create(
      agent=agent.id,
      environment_id=environment.id,
      resources=[
          {
              "type": "github_repository",
              "url": "https://github.com/org/repo",
              "mount_path": "/workspace/repo",
              "authorization_token": "ghp_your_github_token",
          },
      ],
  )
  ```

  ```typescript TypeScript
  const session = await client.beta.sessions.create({
    agent: agent.id,
    environment_id: environment.id,
    resources: [
      {
        type: "github_repository",
        url: "https://github.com/org/repo",
        mount_path: "/workspace/repo",
        authorization_token: "ghp_your_github_token"
      }
    ]
  });
  ```

  ```csharp C#
  var session = await client.Beta.Sessions.Create(new()
  {
      Agent = agent.ID,
      EnvironmentID = environment.ID,
      Resources =
      [
          new BetaManagedAgentsGitHubRepositoryResourceParams
          {
              Url = "https://github.com/org/repo",
              MountPath = "/workspace/repo",
              AuthorizationToken = "ghp_your_github_token",
          },
      ],
  });
  ```

  ```go Go
  session, err := client.Beta.Sessions.New(ctx, anthropic.BetaSessionNewParams{
  	Agent:         anthropic.BetaSessionNewParamsAgentUnion{OfString: anthropic.String(agent.ID)},
  	EnvironmentID: environment.ID,
  	Resources: []anthropic.BetaSessionNewParamsResourceUnion{
  		{
  			OfGitHubRepository: &anthropic.BetaManagedAgentsGitHubRepositoryResourceParams{
  				URL:                "https://github.com/org/repo",
  				MountPath:          anthropic.String("/workspace/repo"),
  				AuthorizationToken: "ghp_your_github_token",
  			},
  		},
  	},
  })
  if err != nil {
  	panic(err)
  }
  ```

  ```java Java
  var session = client.beta().sessions().create(SessionCreateParams.builder()
      .agent(agent.id())
      .environmentId(environment.id())
      .addResource(BetaManagedAgentsGitHubRepositoryResourceParams.builder()
          .url("https://github.com/org/repo")
          .mountPath("/workspace/repo")
          .authorizationToken("ghp_your_github_token")
          .build())
      .build());
  ```

  ```php PHP
  $session = $client->beta->sessions->create(
      agent: $agent->id,
      environmentID: $environment->id,
      resources: [
          [
              'type' => 'github_repository',
              'url' => 'https://github.com/org/repo',
              'mountPath' => '/workspace/repo',
              'authorizationToken' => 'ghp_your_github_token',
          ],
      ],
  );
  ```

  ```ruby Ruby
  session = client.beta.sessions.create(
    agent: agent.id,
    environment_id: environment.id,
    resources: [
      {
        type: "github_repository",
        url: "https://github.com/org/repo",
        mount_path: "/workspace/repo",
        authorization_token: "ghp_your_github_token"
      }
    ]
  )
  ```

  ```rust Rust
  let repo = BetaManagedAgentsGitHubRepositoryResourceParams::new("https://github.com/org/repo")
      .mount_path("/workspace/repo")
      .authorization_token("ghp_your_github_token");
  let params = SessionCreateParams::builder()
      .agent(&agent.id)
      .environment_id(&environment.id)
      .add_resource(repo)
      .build();
  let session = client.beta().sessions().create(params).await?;
  ```
</CodeGroup>
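
The `limited` networking rule can be modeled locally to predict whether session creation would return a 400 error. This is a minimal sketch: `blocked_mcp_hosts` is a hypothetical helper. The networking mode is stored under the `type` key. In `allowed_hosts`, a bare hostname matches that exact host, and `*.example.com` matches every subdomain of `example.com`, but not `example.com` itself.

```python
from urllib.parse import urlparse


def host_matches(host: str, pattern: str) -> bool:
    # "*.example.com" matches subdomains only; a bare hostname matches exactly.
    if pattern.startswith("*."):
        return host.endswith(pattern[1:])
    return host == pattern


def blocked_mcp_hosts(networking: dict, mcp_servers: list) -> list:
    """Hypothetical helper: return MCP hosts that a limited environment would reject."""
    # The mode lives under "type". allow_mcp_servers skips the check.
    if networking.get("type") != "limited" or networking.get("allow_mcp_servers"):
        return []
    allowed = networking.get("allowed_hosts", [])
    hosts = [urlparse(server["url"]).hostname for server in mcp_servers]
    return [
        host
        for host in hosts
        if not any(host_matches(host, pattern) for pattern in allowed)
    ]


servers = [{"name": "github", "url": "https://api.githubcopilot.com/mcp/"}]

strict = {"type": "limited", "allowed_hosts": ["github.com"]}
print(blocked_mcp_hosts(strict, servers))  # ['api.githubcopilot.com']

relaxed = {"type": "limited", "allowed_hosts": [], "allow_mcp_servers": True}
print(blocked_mcp_hosts(relaxed, servers))  # []
```

Listing the host in `allowed_hosts` keeps the check in place for any other MCP server the agent declares, while `allow_mcp_servers` disables it for all of them.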

A `github_repository` resource accepts the following fields:

| Field | Description |
| ----- | ----- |
| `type` (csharp, go: `Type`) | Required. Must be `"github_repository"`. |
| `url` (csharp: `Url`; go: `URL`) | Required. The repository’s HTTPS URL in the form `https://github.com/<owner>/<repo>`, without a `.git` suffix. Other forms, including SSH URLs, are rejected with an `invalid_request_error`. |
| `authorization_token` (java, php: `authorizationToken`; csharp, go: `AuthorizationToken`) | Optional. The GitHub token used to clone the repository and to push to it. The token is not echoed in API responses. Without a token, a private repository fails to clone after the session is created. A public repository clones without a token, and the agent can commit in its clone, but `git push` fails. See [Token permissions](https://platform.claude.com/docs/en/managed-agents/github#token-permissions). |
| `mount_path` (java, php: `mountPath`; csharp, go: `MountPath`) | Optional. The directory under `/workspace` to clone the repository into. Defaults to `/workspace/<repo-name>`. |
| `checkout` (csharp, go: `Checkout`) | Optional. A branch (`{"type": "branch", "name": "main"}`) or commit (`{"type": "commit", "sha": "..."}`) to check out. Defaults to the repository’s default branch. |
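
The field rules in the table can be applied before you send the request, so a malformed URL fails locally instead of returning an `invalid_request_error`. The following is a minimal sketch; `github_resource` is a hypothetical helper, and its regular expression is an approximation of the accepted URL form rather than the API's own validation.

```python
import re
from typing import Optional

# Approximation of https://github.com/<owner>/<repo>; not the API's own pattern.
REPO_URL = re.compile(r"https://github\.com/([^/?#]+)/([^/?#]+)")


def github_resource(
    url: str,
    token: Optional[str] = None,
    branch: Optional[str] = None,
    commit: Optional[str] = None,
) -> dict:
    """Hypothetical helper: build a github_repository resource entry."""
    match = REPO_URL.fullmatch(url)
    if match is None or url.endswith(".git"):
        raise ValueError(f"unsupported repository URL: {url}")
    if branch and commit:
        raise ValueError("checkout takes a branch or a commit, not both")

    resource = {
        "type": "github_repository",
        "url": url,
        # Spell out the documented default so the path is visible to the caller.
        "mount_path": f"/workspace/{match.group(2)}",
    }
    if token:
        resource["authorization_token"] = token
    if branch:
        resource["checkout"] = {"type": "branch", "name": branch}
    elif commit:
        resource["checkout"] = {"type": "commit", "sha": commit}
    return resource


resource = github_resource("https://github.com/org/repo", branch="main")
print(resource["mount_path"])  # /workspace/repo
```

Checking out a commit instead of a branch pins every session to the same repository state.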

Mounting a repository also loads any skills stored in its root `.claude/skills` directory. Skills are discovered once for each session, from the repository state checked out at session start. See [Load skills from a GitHub repository](https://platform.claude.com/docs/en/managed-agents/skills#load-skills-from-a-github-repository).
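
To preview which skills a checkout might contribute, you can scan a local clone of the same branch or commit. This is a minimal sketch that assumes each skill is a subdirectory of `.claude/skills` containing a `SKILL.md` file; `list_repo_skills` and the `code-style` skill name are hypothetical.

```python
import tempfile
from pathlib import Path


def list_repo_skills(clone_dir: str) -> list:
    """Hypothetical helper: list skill directory names in a local clone."""
    skills_dir = Path(clone_dir) / ".claude" / "skills"
    if not skills_dir.is_dir():
        return []
    # Assumption: one subdirectory per skill, each holding a SKILL.md file.
    return sorted(path.parent.name for path in skills_dir.glob("*/SKILL.md"))


# Build a throwaway clone layout with one hypothetical skill.
with tempfile.TemporaryDirectory() as clone:
    skill = Path(clone) / ".claude" / "skills" / "code-style"
    skill.mkdir(parents=True)
    (skill / "SKILL.md").write_text("# Code style\n")
    found = list_repo_skills(clone)

print(found)  # ['code-style']
```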

## Token permissions

Grant the GitHub token only the permissions the agent needs. The following table lists the scopes that a classic personal access token requires for each action:

| Action | Required scopes |
| ----- | ----- |
| Clone private repos | `repo` |
| Create PRs | `repo` |
| Read issues | `repo` (private) or `public_repo` |
| Create issues | `repo` (private) or `public_repo` |

<Warning>
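  Prefer fine-grained personal access tokens, which you can limit to specific repositories and which use per-repository permissions (such as Contents, Pull requests, and Issues) instead of the scopes in the table. Avoid tokens with broad access to your GitHub account.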
</Warning>
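
For a classic token, GitHub reports the granted scopes in the `X-OAuth-Scopes` response header, so you can compare them with the table before mounting a repository. The following is a minimal sketch that encodes the table as written; the helper names and action labels are hypothetical, and the check does not apply to fine-grained tokens.

```python
import urllib.request

ISSUE_ACTIONS = {"read_issues", "create_issues"}  # Hypothetical action labels
REPO_ACTIONS = {"clone_private", "create_pr"}  # Hypothetical action labels


def parse_scopes(header: str) -> set:
    """Split a comma-separated X-OAuth-Scopes value into a set of scope names."""
    return {scope.strip() for scope in header.split(",") if scope.strip()}


def fetch_scopes(token: str) -> set:
    """Ask GitHub which scopes a classic token holds (makes a network call)."""
    request = urllib.request.Request(
        "https://api.github.com/user",
        headers={"Authorization": f"Bearer {token}"},
    )
    with urllib.request.urlopen(request) as response:
        return parse_scopes(response.headers.get("X-OAuth-Scopes", ""))


def allows(scopes: set, action: str, private: bool) -> bool:
    """Check granted scopes against the required scopes in the table."""
    if action in ISSUE_ACTIONS and not private:
        return bool(scopes & {"repo", "public_repo"})
    if action in ISSUE_ACTIONS or action in REPO_ACTIONS:
        return "repo" in scopes
    raise ValueError(f"unknown action: {action}")


granted = parse_scopes("public_repo, read:org")
print(allows(granted, "create_issues", private=False))  # True
print(allows(granted, "clone_private", private=True))  # False
```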

## Multiple repositories

Mount multiple repositories by adding entries to the `resources` (csharp, go: `Resources`) array:

<CodeGroup>
  ```bash cURL
  curl -fsS https://api.anthropic.com/v1/sessions \
    -H "x-api-key: $ANTHROPIC_API_KEY" \
    -H "anthropic-version: 2026-10-21" \
    -H "anthropic-beta: managed-agents-2026-04-01" \
    -H "content-type: application/json" \
    -d @- <<JSON
  {
    "agent": "$agent_id",
    "environment_id": "$environment_id",
    "resources": [
      {
        "type": "github_repository",
        "url": "https://github.com/org/frontend",
        "mount_path": "/workspace/frontend",
        "authorization_token": "ghp_your_github_token"
      },
      {
        "type": "github_repository",
        "url": "https://github.com/org/backend",
        "mount_path": "/workspace/backend",
        "authorization_token": "ghp_your_github_token"
      }
    ]
  }
  JSON
  ```

  ```bash CLI
  ant beta:sessions create \
    --agent "$AGENT_ID" \
    --environment-id "$ENVIRONMENT_ID" <<'EOF'
  resources:
    - type: github_repository
      url: https://github.com/org/frontend
      mount_path: /workspace/frontend
      authorization_token: ghp_your_github_token
    - type: github_repository
      url: https://github.com/org/backend
      mount_path: /workspace/backend
      authorization_token: ghp_your_github_token
  EOF
  ```

  ```python Python
  resources = [
      {
          "type": "github_repository",
          "url": "https://github.com/org/frontend",
          "mount_path": "/workspace/frontend",
          "authorization_token": "ghp_your_github_token",
      },
      {
          "type": "github_repository",
          "url": "https://github.com/org/backend",
          "mount_path": "/workspace/backend",
          "authorization_token": "ghp_your_github_token",
      },
  ]
  ```

  ```typescript TypeScript
  const resources = [
    {
      type: "github_repository",
      url: "https://github.com/org/frontend",
      mount_path: "/workspace/frontend",
      authorization_token: "ghp_your_github_token"
    },
    {
      type: "github_repository",
      url: "https://github.com/org/backend",
      mount_path: "/workspace/backend",
      authorization_token: "ghp_your_github_token"
    }
  ];
  ```

  ```csharp C#
  BetaManagedAgentsGitHubRepositoryResourceParams[] resources =
  [
      new()
      {
          Url = "https://github.com/org/frontend",
          MountPath = "/workspace/frontend",
          AuthorizationToken = "ghp_your_github_token",
      },
      new()
      {
          Url = "https://github.com/org/backend",
          MountPath = "/workspace/backend",
          AuthorizationToken = "ghp_your_github_token",
      },
  ];
  ```

  ```go Go
  resources := []anthropic.BetaSessionNewParamsResourceUnion{
  	{
  		OfGitHubRepository: &anthropic.BetaManagedAgentsGitHubRepositoryResourceParams{
  			URL:                "https://github.com/org/frontend",
  			MountPath:          anthropic.String("/workspace/frontend"),
  			AuthorizationToken: "ghp_your_github_token",
  		},
  	},
  	{
  		OfGitHubRepository: &anthropic.BetaManagedAgentsGitHubRepositoryResourceParams{
  			URL:                "https://github.com/org/backend",
  			MountPath:          anthropic.String("/workspace/backend"),
  			AuthorizationToken: "ghp_your_github_token",
  		},
  	},
  }
  ```

  ```java Java
  var resources = List.of(
      BetaManagedAgentsGitHubRepositoryResourceParams.builder()
          .url("https://github.com/org/frontend")
          .mountPath("/workspace/frontend")
          .authorizationToken("ghp_your_github_token")
          .build(),
      BetaManagedAgentsGitHubRepositoryResourceParams.builder()
          .url("https://github.com/org/backend")
          .mountPath("/workspace/backend")
          .authorizationToken("ghp_your_github_token")
          .build());
  ```

  ```php PHP
  $resources = [
      [
          'type' => 'github_repository',
          'url' => 'https://github.com/org/frontend',
          'mountPath' => '/workspace/frontend',
          'authorizationToken' => 'ghp_your_github_token',
      ],
      [
          'type' => 'github_repository',
          'url' => 'https://github.com/org/backend',
          'mountPath' => '/workspace/backend',
          'authorizationToken' => 'ghp_your_github_token',
      ],
  ];
  ```

  ```ruby Ruby
  resources = [
    {
      type: "github_repository",
      url: "https://github.com/org/frontend",
      mount_path: "/workspace/frontend",
      authorization_token: "ghp_your_github_token"
    },
    {
      type: "github_repository",
      url: "https://github.com/org/backend",
      mount_path: "/workspace/backend",
      authorization_token: "ghp_your_github_token"
    }
  ]
  ```

  ```rust Rust
  let resources = [
      BetaManagedAgentsGitHubRepositoryResourceParams::new("https://github.com/org/frontend")
          .mount_path("/workspace/frontend")
          .authorization_token("ghp_your_github_token"),
      BetaManagedAgentsGitHubRepositoryResourceParams::new("https://github.com/org/backend")
          .mount_path("/workspace/backend")
          .authorization_token("ghp_your_github_token"),
  ];
  ```
</CodeGroup>
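
Because `mount_path` defaults to `/workspace/<repo-name>`, two repositories with the same name under different owners would share a default path. The following minimal sketch builds the `resources` array and gives each repository its own directory. `repo_resources`, the owner-prefix naming scheme, and the `GITHUB_TOKEN` variable are assumptions made for illustration.

```python
import os


def repo_resources(urls: list, token: str) -> list:
    """Hypothetical helper: build one resource per URL with a unique mount path."""
    resources = []
    used_paths = set()
    for url in urls:
        owner, name = url.split("/")[-2:]
        mount_path = f"/workspace/{name}"
        if mount_path in used_paths:
            # Assumption: prefix the owner to separate same-named repositories.
            mount_path = f"/workspace/{owner}-{name}"
        if mount_path in used_paths:
            raise ValueError(f"duplicate mount path: {mount_path}")
        used_paths.add(mount_path)
        resources.append(
            {
                "type": "github_repository",
                "url": url,
                "mount_path": mount_path,
                "authorization_token": token,
            }
        )
    return resources


# GITHUB_TOKEN is a hypothetical variable; the fallback is a placeholder.
token = os.environ.get("GITHUB_TOKEN", "ghp_your_github_token")
resources = repo_resources(
    ["https://github.com/org/frontend", "https://github.com/other/frontend"],
    token,
)
print([entry["mount_path"] for entry in resources])
# ['/workspace/frontend', '/workspace/other-frontend']
```

Reading the token from the environment also keeps it out of source control.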

## Managing repositories on a running session

After you create a session, you can list its repository resources and rotate their authorization tokens. Updates target a resource by its `id` (csharp, go: `ID`), which is returned when you create the session. You can also retrieve it with `GET /v1/sessions/{session_id}/resources` (python, typescript, ruby: `client.beta.sessions.resources.list()`; go, csharp: `client.Beta.Sessions.Resources.List()`; java, rust: `client.beta().sessions().resources().list()`; php: `$client->beta->sessions->resources->list()`; cli: `ant beta:sessions:resources list`).

Repositories are attached for the lifetime of the session; to change which repositories are mounted, create a new session. Most of the following SDK examples take the first resource in the list; if the session has more than one resource, filter on `type` as the TypeScript example does.

<CodeGroup>
  ```bash cURL
  # List resources on the session
  curl -fsS "https://api.anthropic.com/v1/sessions/$session_id/resources" \
    -H "x-api-key: $ANTHROPIC_API_KEY" \
    -H "anthropic-version: 2026-10-21" \
    -H "anthropic-beta: managed-agents-2026-04-01" \
    -H "content-type: application/json"

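  # Rotate the authorization token (assumes the same headers as the list request)
  curl -fsS \
    "https://api.anthropic.com/v1/sessions/$session_id/resources/$repo_resource_id" \
    -H "x-api-key: $ANTHROPIC_API_KEY" \
    -H "anthropic-version: 2026-10-21" \
    -H "anthropic-beta: managed-agents-2026-04-01" \
    -H "content-type: application/json" \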
    -d @- <<'JSON'
  {
    "authorization_token": "ghp_your_new_github_token"
  }
  JSON
  ```

  ```bash CLI
  # List resources on the session
  ant beta:sessions:resources list --session-id "$SESSION_ID"

  # Rotate the authorization token on a specific resource
  ant beta:sessions:resources update \
    --session-id "$SESSION_ID" \
    --resource-id "$RESOURCE_ID" \
    --authorization-token "ghp_your_new_github_token"
  ```

  ```python Python
  # List resources on the session
  listed = client.beta.sessions.resources.list(session.id)
  repo_resource_id = listed.data[0].id
  print(repo_resource_id)  # "sesrsc_01ABC..."

  # Rotate the authorization token
  client.beta.sessions.resources.update(
      repo_resource_id,
      session_id=session.id,
      authorization_token="ghp_your_new_github_token",
  )
  ```

  ```typescript TypeScript
  // List resources on the session
  const listed = await client.beta.sessions.resources.list(session.id);
  const repoResource = listed.data.find((entry) => entry.type === "github_repository");
  if (!repoResource) {
    throw new Error("No GitHub repository resource on the session");
  }
  const repoResourceId = repoResource.id;
  console.log(repoResourceId); // "sesrsc_01ABC..."

  // Rotate the authorization token
  await client.beta.sessions.resources.update(repoResourceId, {
    session_id: session.id,
    authorization_token: "ghp_your_new_github_token"
  });
  ```

  ```csharp C#
  // List resources on the session
  var listed = await client.Beta.Sessions.Resources.List(session.ID);
  var repoResourceId = (await listed.Paginate().FirstAsync()).ID;
  Console.WriteLine(repoResourceId); // "sesrsc_01ABC..."

  // Rotate the authorization token
  await client.Beta.Sessions.Resources.Update(repoResourceId, new()
  {
      SessionID = session.ID,
      AuthorizationToken = "ghp_your_new_github_token",
  });
  ```

  ```go Go
  // List resources on the session
  listed, err := client.Beta.Sessions.Resources.List(ctx, session.ID, anthropic.BetaSessionResourceListParams{})
  if err != nil {
  	panic(err)
  }
  repoResourceID := listed.Data[0].ID
  fmt.Println(repoResourceID) // "sesrsc_01ABC..."

  // Rotate the authorization token
  _, err = client.Beta.Sessions.Resources.Update(ctx, repoResourceID, anthropic.BetaSessionResourceUpdateParams{
  	SessionID:          session.ID,
  	AuthorizationToken: "ghp_your_new_github_token",
  })
  if err != nil {
  	panic(err)
  }
  ```

  ```java Java
  // List resources on the session
  var listed = client.beta().sessions().resources().list(session.id());
  var repoResourceId = listed.data().getFirst().asGitHubRepository().id();
  IO.println(repoResourceId);  // "sesrsc_01ABC..."

  // Rotate the authorization token
  client.beta().sessions().resources().update(repoResourceId, ResourceUpdateParams.builder()
      .sessionId(session.id())
      .authorizationToken("ghp_your_new_github_token")
      .build());
  ```

  ```php PHP
  // List resources on the session
  $listed = $client->beta->sessions->resources->list($session->id);
  $repoResourceId = $listed->data[0]->id;
  echo $repoResourceId, PHP_EOL; // "sesrsc_01ABC..."

  // Rotate the authorization token
  $client->beta->sessions->resources->update(
      $repoResourceId,
      sessionID: $session->id,
      authorizationToken: 'ghp_your_new_github_token',
  );
  ```

  ```ruby Ruby
  # List resources on the session
  listed = client.beta.sessions.resources.list(session.id)
  repo_resource_id = listed.data.first.id
  puts repo_resource_id # "sesrsc_01ABC..."

  # Rotate the authorization token
  client.beta.sessions.resources.update(
    repo_resource_id,
    session_id: session.id,
    authorization_token: "ghp_your_new_github_token"
  )
  ```

  ```rust Rust
  let resources = client.beta().sessions().resources();

  // List resources on the session
  let listed = resources.list(&session.id).await?;
  let repo_resource_id = listed.data[0].id().context("the resource has no ID")?;
  println!("{repo_resource_id}"); // "sesrsc_01ABC..."

  // Rotate the authorization token
  let params = ResourceUpdateParams::builder()
      .session_id(&session.id)
      .resource_id(repo_resource_id)
      .authorization_token("ghp_your_new_github_token")
      .build();
  resources.update(params).await?;
  ```
</CodeGroup>
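
When a session mounts several repositories that share one token, each repository resource needs its own update call. The following minimal sketch combines the `list` and `update` calls from the Python example. `rotate_repo_tokens` is a hypothetical helper, and it assumes every resource fits in the first page of `listed.data`.

```python
def rotate_repo_tokens(client, session_id: str, new_token: str) -> list:
    """Hypothetical helper: set a new token on every repository in a session."""
    listed = client.beta.sessions.resources.list(session_id)
    rotated = []
    # Assumption: a single page of results covers all resources.
    for resource in listed.data:
        if resource.type != "github_repository":
            continue  # Skip resources that are not repositories.
        client.beta.sessions.resources.update(
            resource.id,
            session_id=session_id,
            authorization_token=new_token,
        )
        rotated.append(resource.id)
    return rotated
```

Call it as `rotate_repo_tokens(client, session.id, "ghp_your_new_github_token")`, and revoke the old token on GitHub only after the call returns.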

## Creating pull requests

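With the GitHub MCP server, the agent can create branches, commit and push changes, and open pull requests. The following message asks the agent to fix an error and push the fix to a new branch: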

<CodeGroup>
  ```bash cURL
  curl -fsS "https://api.anthropic.com/v1/sessions/$session_id/events" \
    -H "x-api-key: $ANTHROPIC_API_KEY" \
    -H "anthropic-version: 2026-10-21" \
    -H "anthropic-beta: managed-agents-2026-04-01" \
    -H "content-type: application/json" \
    -d '{
      "events": [
        {
          "type": "user.message",
          "content": [
            {
              "type": "text",
              "text": "Fix the type error in src/utils.ts, commit it to a new branch, and push it."
            }
          ]
        }
      ]
    }'
  ```

  ```bash CLI
  ant beta:sessions:events send --session-id "$SESSION_ID" <<'EOF'
  events:
    - type: user.message
      content:
        - type: text
          text: Fix the type error in src/utils.ts, commit it to a new branch, and push it.
  EOF
  ```

  ```python Python
  client.beta.sessions.events.send(
      session.id,
      events=[
          {
              "type": "user.message",
              "content": [
                  {
                      "type": "text",
                      "text": "Fix the type error in src/utils.ts, commit it to a new branch, and push it.",
                  },
              ],
          },
      ],
  )
  ```

  ```typescript TypeScript
  await client.beta.sessions.events.send(session.id, {
    events: [
      {
        type: "user.message",
        content: [
          {
            type: "text",
            text: "Fix the type error in src/utils.ts, commit it to a new branch, and push it."
          }
        ]
      }
    ]
  });
  ```

  ```csharp C#
  await client.Beta.Sessions.Events.Send(session.ID, new()
  {
      Events =
      [
          new BetaManagedAgentsUserMessageEventParams
          {
              Content =
              [
                  new BetaManagedAgentsTextBlock
                  {
                      Text = "Fix the type error in src/utils.ts, commit it to a new branch, and push it.",
                  },
              ],
          },
      ],
  });
  ```

  ```go Go
  _, err = client.Beta.Sessions.Events.Send(ctx, session.ID, anthropic.BetaSessionEventSendParams{
  	Events: []anthropic.BetaManagedAgentsEventParamsUnion{
  		{
  			OfUserMessage: &anthropic.BetaManagedAgentsUserMessageEventParams{
  				Content: []anthropic.BetaManagedAgentsUserMessageEventParamsContentUnion{
  					{
  						OfText: &anthropic.BetaManagedAgentsTextBlockParam{
  							Text: "Fix the type error in src/utils.ts, commit it to a new branch, and push it.",
  						},
  					},
  				},
  			},
  		},
  	},
  })
  if err != nil {
  	panic(err)
  }
  ```

  ```java Java
  client.beta().sessions().events().send(session.id(), EventSendParams.builder()
      .addEvent(BetaManagedAgentsUserMessageEventParams.builder()
          .addContent(BetaManagedAgentsTextBlock.builder()
              .text("Fix the type error in src/utils.ts, commit it to a new branch, and push it.")
              .build())
          .build())
      .build());
  ```

  ```php PHP
  $client->beta->sessions->events->send(
      $session->id,
      events: [
          [
              'type' => 'user.message',
              'content' => [
                  [
                      'type' => 'text',
                      'text' => 'Fix the type error in src/utils.ts, commit it to a new branch, and push it.',
                  ],
              ],
          ],
      ],
  );
  ```

  ```ruby Ruby
  client.beta.sessions.events.send_(
    session.id,
    events: [
      {
        type: "user.message",
        content: [
          {
            type: "text",
            text: "Fix the type error in src/utils.ts, commit it to a new branch, and push it."
          }
        ]
      }
    ]
  )
  ```

  ```rust Rust
  let task = "Fix the type error in src/utils.ts, commit it to a new branch, and push it.";
  let params = EventSendParams::builder()
      .session_id(&session.id)
      .add_event(BetaManagedAgentsEventParams::user_message(task))
      .build();
  client.beta().sessions().events().send(params).await?;
  ```
</CodeGroup>
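
The message in these examples stops at the push. To get a pull request, ask for one explicitly and name the base branch. The following is a minimal sketch: `pull_request_event` and the branch names are hypothetical, and it assumes the GitHub MCP server is already authenticated for the session, since the agent definition carries no token.

```python
def pull_request_event(task: str, branch: str, base: str = "main") -> dict:
    """Hypothetical helper: build a user.message event that requests a pull request."""
    text = (
        f"{task} Commit the change to a new branch named {branch}, push it, "
        f"and open a pull request against {base}."
    )
    return {"type": "user.message", "content": [{"type": "text", "text": text}]}


# The branch name is an example value; "main" assumes the repository's base branch.
event = pull_request_event("Fix the type error in src/utils.ts.", "fix-utils-types")
print(event["content"][0]["text"])
```

Send the event with `client.beta.sessions.events.send(session.id, events=[event])`.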

## Next steps

<CardGroup cols={2}>
  <Card title="Session event stream" icon="lightning" href="https://platform.claude.com/docs/en/managed-agents/events-and-streaming">
    Stream events and steer the agent while it opens the pull request
  </Card>

  <Card title="MCP connector" icon="link" href="https://platform.claude.com/docs/en/managed-agents/mcp-connector">
    Connect more MCP servers to give the agent additional tools
  </Card>

  <Card title="Adding files" icon="file" href="https://platform.claude.com/docs/en/managed-agents/files">
    Mount files in the sandbox alongside your repositories
  </Card>
</CardGroup>

## Availability

GitHub access is in beta on every model.

### API support

#### Claude API, [Claude Platform on AWS](https://platform.claude.com/docs/en/build-with-claude/claude-platform-on-aws), [Claude Models on Google Cloud (Anthropic managed)](https://platform.claude.com/docs/en/build-with-claude/claude-models-on-google-cloud/anthropic-managed)

| API | Status | Models |
| ----- | ----- | ----- |
| [Managed Agents](https://platform.claude.com/docs/en/managed-agents/overview) | Beta | [All models](https://platform.claude.com/docs/en/models/overview) |

### Required beta headers

[Beta headers overview](https://platform.claude.com/docs/en/api/beta-headers)

Beta headers allow you to access experimental features and new model capabilities before they become part of the standard API.

* `managed-agents-2026-04-01`

### Data handling

[Data handling overview](https://platform.claude.com/docs/en/manage-claude/api-and-data-retention#feature-eligibility)

| Item | Zero data retention | HIPAA |
| ----- | ----- | ----- |
| Status | Not eligible | Not eligible |
| Details | Not eligible for ZDR, except for self-hosted Managed Agents under Legacy ZDR. Sessions are stateful resources; transcripts persist until you delete them. [Learn more](https://platform.claude.com/docs/en/managed-agents/self-hosted-data-and-access#how-long-data-is-kept) | Not eligible for HIPAA. Applies to all Managed Agents sub-features. |

Applicable endpoints:

* `/v1/agents`
* `/v1/sessions`
* `/v1/environments`