---
title: Adding files
url: https://platform.claude.com/docs/en/managed-agents/files
description: Upload files and mount them in your sandbox for reading and processing.
featureMetadata:
  topic:
    title: Managed Agents
    url: https://platform.claude.com/docs/en/managed-agents/overview
  status: beta
  betaHeader: managed-agents-2026-04-01
  zdr:
    eligibility: not-eligible
    note: Not eligible for ZDR, except for self-hosted Managed Agents under Legacy ZDR. Sessions are stateful resources; transcripts persist until you delete them.
  supportedModels:
    - claude-fable-5-2
    - claude-mythos-5-2
    - claude-fable-5-1
    - claude-mythos-5-1
    - claude-fable-5
    - claude-mythos-5
    - claude-mythos-preview
    - claude-opus-5-6
    - claude-opus-5-5
    - claude-opus-5
    - claude-sonnet-5-6
    - claude-sonnet-5-5
    - claude-sonnet-5
    - claude-haiku-5-5
    - claude-haiku-4-5-20251001
    - claude-opus-4-8
    - claude-opus-4-7
    - claude-opus-4-6
    - claude-sonnet-4-6
    - claude-opus-4-5-20251101
  supportedPlatforms:
    Claude API: beta
    Amazon Bedrock: beta
    Claude Platform on AWS: beta
    Claude Models on Google Cloud (Anthropic managed): beta
---

You can provide files to your agent by uploading them through the Files API and mounting them in the session’s sandbox.

On Amazon Bedrock, sessions receive files without going through the Files API. For details, see [Claude Managed Agents for Amazon Bedrock](https://platform.claude.com/docs/en/managed-agents/amazon-bedrock#what-differs-from-the-other-guides).

## Uploading files

First, upload a file using the [Files API](https://platform.claude.com/docs/en/build-with-claude/files):

<CodeGroup>
  ```bash cURL
  curl --fail-with-body -sS https://api.anthropic.com/v1/files \
    -H "x-api-key: $ANTHROPIC_API_KEY" \
    -H "anthropic-version: 2026-10-21" \
    -F file=@data.csv
  ```

  ```bash CLI
  ant files upload --file data.csv
  ```

  ```python Python
  from pathlib import Path

  file = client.files.upload(file=Path("data.csv"))
  print(f"File ID: {file.id}")
  ```

  ```typescript TypeScript
  import { readFile } from "node:fs/promises";
  import { toFile } from "@anthropic-ai/sdk";

  const file = await client.files.upload({
    file: await toFile(readFile("data.csv"), "data.csv", { type: "text/csv" })
  });
  console.log(`File ID: ${file.id}`);
  ```

  ```csharp C#
  await using var stream = File.OpenRead(csvPath);
  var file = await client.Files.Upload(new() { File = stream });
  Console.WriteLine($"File ID: {file.ID}");
  ```

  ```go Go
  csvFile, err := os.Open("data.csv")
  if err != nil {
  	panic(err)
  }
  defer csvFile.Close()

  file, err := client.Files.Upload(ctx, anthropic.FileUploadParams{
  	File: csvFile,
  })
  if err != nil {
  	panic(err)
  }
  fmt.Printf("File ID: %s\n", file.ID)
  ```

  ```java Java
  var file = client.files().upload(
      FileUploadParams.builder()
          .file(dataCsv)
          .build()
  );
  IO.println("File ID: " + file.id());
  ```

  ```php PHP
  $file = $client->files->upload(
      file: FileParam::fromResource(fopen($csvPath, 'r'), filename: 'data.csv', contentType: 'text/csv'),
  );
  echo "File ID: {$file->id}\n";
  ```

  ```ruby Ruby
  file = client.files.upload(file: Pathname(csv_path))
  puts "File ID: #{file.id}"
  ```

  ```rust Rust
  let upload = Upload::from_path("data.csv").await?;
  let file = client.files().upload(upload).await?;
  println!("File ID: {}", file.id);
  ```
</CodeGroup>

## Mounting files in a session

Mount uploaded files into the sandbox by adding them to the `resources` (csharp, go: `Resources`) array when you create a session.

<Tip>
  The `mount_path` (java, php: `mountPath`; csharp, go: `MountPath`) field is optional. Either way, give the uploaded file a descriptive name so the agent can identify it.
</Tip>

<CodeGroup>
  ```bash cURL
  curl --fail-with-body -sS https://api.anthropic.com/v1/sessions \
    -H "x-api-key: $ANTHROPIC_API_KEY" \
    -H "anthropic-version: 2026-10-21" \
    -H "anthropic-beta: managed-agents-2026-04-01" \
    -H "content-type: application/json" \
    -d '{
      "agent": "'"$AGENT_ID"'",
      "environment_id": "'"$ENVIRONMENT_ID"'",
      "resources": [
        {
          "type": "file",
          "file_id": "'"$FILE_ID"'",
          "mount_path": "/data.csv"
        }
      ]
    }'
  ```

  ```bash CLI
  ant beta:sessions create \
    --agent "$AGENT_ID" \
    --environment-id "$ENVIRONMENT_ID" <<EOF
  resources:
    - type: file
      file_id: $FILE_ID
      mount_path: /data.csv
  EOF
  ```

  ```python Python
  session = client.beta.sessions.create(
      agent=agent.id,
      environment_id=environment.id,
      resources=[
          {
              "type": "file",
              "file_id": file.id,
              "mount_path": "/data.csv",
          },
      ],
  )
  ```

  ```typescript TypeScript
  const session = await client.beta.sessions.create({
    agent: agent.id,
    environment_id: environment.id,
    resources: [
      {
        type: "file",
        file_id: file.id,
        mount_path: "/data.csv"
      }
    ]
  });
  ```

  ```csharp C#
  var session = await client.Beta.Sessions.Create(new()
  {
      Agent = agent.ID,
      EnvironmentID = environment.ID,
      Resources =
      [
          new BetaManagedAgentsFileResourceParams
          {
              FileID = file.ID,
              MountPath = "/data.csv",
          },
      ],
  });
  ```

  ```go Go
  session, err := client.Beta.Sessions.New(ctx, anthropic.BetaSessionNewParams{
  	Agent: anthropic.BetaSessionNewParamsAgentUnion{
  		OfString: anthropic.String(agent.ID),
  	},
  	EnvironmentID: environment.ID,
  	Resources: []anthropic.BetaSessionNewParamsResourceUnion{{
  		OfFile: &anthropic.BetaManagedAgentsFileResourceParams{
  			FileID:    file.ID,
  			MountPath: anthropic.String("/data.csv"),
  		},
  	}},
  })
  if err != nil {
  	panic(err)
  }
  ```

  ```java Java
  var session = client.beta().sessions().create(
      SessionCreateParams.builder()
          .agent(agent.id())
          .environmentId(environment.id())
          .addResource(
              BetaManagedAgentsFileResourceParams.builder()
                  .fileId(file.id())
                  .mountPath("/data.csv")
                  .build()
          )
          .build()
  );
  ```

  ```php PHP
  $session = $client->beta->sessions->create(
      agent: $agent->id,
      environmentID: $environment->id,
      resources: [
          BetaManagedAgentsFileResourceParams::with(
              fileID: $file->id,
              mountPath: '/data.csv',
          ),
      ],
  );
  ```

  ```ruby Ruby
  session = client.beta.sessions.create(
    agent: agent.id,
    environment_id: environment.id,
    resources: [
      {
        type: "file",
        file_id: file.id,
        mount_path: "/data.csv"
      }
    ]
  )
  ```

  ```rust Rust
  let params = SessionCreateParams::builder()
      .agent(&agent.id)
      .environment_id(&environment.id)
      .add_resource(BetaManagedAgentsFileResourceParams::new(&file.id).mount_path("/data.csv"))
      .build();
  let session = client.beta().sessions().create(params).await?;
  ```
</CodeGroup>

With the preceding `mount_path` (java, php: `mountPath`; csharp, go: `MountPath`), the agent reads the file at `/mnt/session/uploads/data.csv` (see [File paths](https://platform.claude.com/docs/en/managed-agents/files#file-paths)).

Mounting a file creates a new `file_id` (java: `fileId`; php: `fileID`; csharp, go: `FileID`) that references the session’s copy of the file. These session copies do not count against your [storage limits](https://platform.claude.com/docs/en/build-with-claude/files).
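
The upload and mount steps can be chained in one helper. The following is a minimal sketch, assuming `client` is an initialized Python SDK client. The helper name `create_session_with_file` and its parameters are hypothetical; the two SDK calls are the ones shown on this page.

```python
from pathlib import Path
from typing import Any


# Hypothetical helper, not part of the SDK.
def create_session_with_file(
    client: Any, agent_id: str, environment_id: str, local_path: str
) -> Any:
    """Upload a local file and create a session with that file mounted."""
    path = Path(local_path)

    # Upload through the Files API to obtain a file ID.
    uploaded = client.files.upload(file=path)

    # Reuse the local file name as the mount path, so "reports/q3.csv"
    # is requested with a mount_path of "/q3.csv".
    return client.beta.sessions.create(
        agent=agent_id,
        environment_id=environment_id,
        resources=[
            {
                "type": "file",
                "file_id": uploaded.id,
                "mount_path": f"/{path.name}",
            },
        ],
    )
```

Deriving `mount_path` from the local file name keeps the name in the sandbox as descriptive as the one on disk.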

## Multiple files

Mount multiple files by adding entries to the `resources` (csharp, go: `Resources`) array:

<CodeGroup>
  ```bash cURL
  curl -fsSL https://api.anthropic.com/v1/sessions \
    -H "x-api-key: $ANTHROPIC_API_KEY" \
    -H "anthropic-version: 2026-10-21" \
    -H "anthropic-beta: managed-agents-2026-04-01" \
    -H "content-type: application/json" \
    -d '{
      "agent": "agent_01J8XkN5uT3vHpLqRfWdY2",
      "environment_id": "env_01K2mPsT7hNwR4jXuLvCqD8",
      "resources": [
        {
          "type": "file",
          "file_id": "file_011CNha8iCJcU1wXNR6q4V8w",
          "mount_path": "/data.csv"
        },
        {
          "type": "file",
          "file_id": "file_011CPMxVD3fHLUhvTqtsQA5w",
          "mount_path": "/config.json"
        },
        {
          "type": "file",
          "file_id": "file_011CRb3kQ7tWx9ZsLmDe2Vh4",
          "mount_path": "/src/main.py"
        }
      ]
    }'
  ```

  ```bash CLI
  ant beta:sessions create \
    --agent agent_01J8XkN5uT3vHpLqRfWdY2 \
    --environment-id env_01K2mPsT7hNwR4jXuLvCqD8 <<YAML
  resources:
    - type: file
      file_id: file_011CNha8iCJcU1wXNR6q4V8w
      mount_path: /data.csv
    - type: file
      file_id: file_011CPMxVD3fHLUhvTqtsQA5w
      mount_path: /config.json
    - type: file
      file_id: file_011CRb3kQ7tWx9ZsLmDe2Vh4
      mount_path: /src/main.py
  YAML
  ```

  ```python Python
  resources = [
      {"type": "file", "file_id": "file_abc123", "mount_path": "/data.csv"},
      {"type": "file", "file_id": "file_def456", "mount_path": "/config.json"},
      {"type": "file", "file_id": "file_ghi789", "mount_path": "/src/main.py"},
  ]
  ```

  ```typescript TypeScript
  resources: [
    { type: "file", file_id: "file_abc123", mount_path: "/data.csv" },
    { type: "file", file_id: "file_def456", mount_path: "/config.json" },
    { type: "file", file_id: "file_ghi789", mount_path: "/src/main.py" }
  ]
  ```

  ```csharp C#
  using Anthropic.Models.Beta.Sessions;

  var resources = new[]
  {
      new BetaManagedAgentsFileResourceParams { FileID = "file_abc123", MountPath = "/data.csv" },
      new BetaManagedAgentsFileResourceParams { FileID = "file_def456", MountPath = "/config.json" },
      new BetaManagedAgentsFileResourceParams { FileID = "file_ghi789", MountPath = "/src/main.py" },
  };
  ```

  ```go Go
  resources := []anthropic.BetaSessionNewParamsResourceUnion{
  	{OfFile: &anthropic.BetaManagedAgentsFileResourceParams{Type: "file", FileID: "file_abc123", MountPath: anthropic.String("/data.csv")}},
  	{OfFile: &anthropic.BetaManagedAgentsFileResourceParams{Type: "file", FileID: "file_def456", MountPath: anthropic.String("/config.json")}},
  	{OfFile: &anthropic.BetaManagedAgentsFileResourceParams{Type: "file", FileID: "file_ghi789", MountPath: anthropic.String("/src/main.py")}},
  }
  ```

  ```java Java
  import com.anthropic.models.beta.sessions.*;
  import java.util.List;

  var resources = List.of(
      BetaManagedAgentsFileResourceParams.builder()
          .fileId("file_abc123")
          .mountPath("/data.csv")
          .build(),
      BetaManagedAgentsFileResourceParams.builder()
          .fileId("file_def456")
          .mountPath("/config.json")
          .build(),
      BetaManagedAgentsFileResourceParams.builder()
          .fileId("file_ghi789")
          .mountPath("/src/main.py")
          .build()
  );
  ```

  ```php PHP
  $resources = [
      ['type' => 'file', 'fileID' => 'file_abc123', 'mountPath' => '/data.csv'],
      ['type' => 'file', 'fileID' => 'file_def456', 'mountPath' => '/config.json'],
      ['type' => 'file', 'fileID' => 'file_ghi789', 'mountPath' => '/src/main.py'],
  ];
  ```

  ```ruby Ruby
  resources = [
    {type: "file", file_id: "file_abc123", mount_path: "/data.csv"},
    {type: "file", file_id: "file_def456", mount_path: "/config.json"},
    {type: "file", file_id: "file_ghi789", mount_path: "/src/main.py"}
  ]
  ```

  ```rust Rust
  use anthropic::types::beta::sessions::BetaManagedAgentsFileResourceParams;

  let resources = [
      BetaManagedAgentsFileResourceParams::new("file_abc123").mount_path("/data.csv"),
      BetaManagedAgentsFileResourceParams::new("file_def456").mount_path("/config.json"),
      BetaManagedAgentsFileResourceParams::new("file_ghi789").mount_path("/src/main.py"),
  ];
  ```
</CodeGroup>

Each session supports a maximum of 500 files.
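
When you mount many files, it can help to generate the array and check the limit before sending the request. This is a minimal sketch: `build_file_resources` and `MAX_FILES_PER_SESSION` are hypothetical names, and the file IDs are the placeholders used above.

```python
# Hypothetical constant that mirrors the documented per-session limit.
MAX_FILES_PER_SESSION = 500


# Hypothetical helper, not part of the SDK.
def build_file_resources(mounts: dict[str, str]) -> list[dict[str, str]]:
    """Turn a {mount_path: file_id} mapping into a `resources` list."""
    # Fail locally instead of sending a request that exceeds the limit.
    if len(mounts) > MAX_FILES_PER_SESSION:
        raise ValueError(
            f"{len(mounts)} files exceeds the limit of {MAX_FILES_PER_SESSION}"
        )
    return [
        {"type": "file", "file_id": file_id, "mount_path": mount_path}
        for mount_path, file_id in mounts.items()
    ]


resources = build_file_resources(
    {"/data.csv": "file_abc123", "/src/main.py": "file_ghi789"}
)
```

Keying the mapping by mount path means two files cannot be assigned the same path string by accident.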

## Managing files on a running session

After a session is created, you can add files to it or remove files from it with the session resources API. Adding or listing a resource returns its `id` (csharp, go: `ID`), which you use to delete it. To add a file:

<CodeGroup>
  ```bash cURL
  curl --fail-with-body -sS "https://api.anthropic.com/v1/sessions/$SESSION_ID/resources" \
    -H "x-api-key: $ANTHROPIC_API_KEY" \
    -H "anthropic-version: 2026-10-21" \
    -H "anthropic-beta: managed-agents-2026-04-01" \
    -H "content-type: application/json" \
    -d '{
      "type": "file",
      "file_id": "'"$FILE_ID"'"
    }'
  ```

  ```bash CLI
  ant beta:sessions:resources add \
    --session-id "$SESSION_ID" \
    --type file \
    --file-id "$FILE_ID"
  ```

  ```python Python
  resource = client.beta.sessions.resources.add(
      session.id,
      type="file",
      file_id=file.id,
  )
  print(resource.id)  # "sesrsc_01ABC..."
  ```

  ```typescript TypeScript
  const resource = await client.beta.sessions.resources.add(session.id, {
    type: "file",
    file_id: file.id
  });
  if (resource.type !== "file") {
    throw new Error(`Unexpected resource type: ${resource.type}`);
  }
  console.log(resource.id); // "sesrsc_01ABC..."
  ```

  ```csharp C#
  var resource = await client.Beta.Sessions.Resources.Add(session.ID, new()
  {
      FileID = file.ID,
  });
  Console.WriteLine(resource.ID);  // "sesrsc_01ABC..."
  ```

  ```go Go
  resource, err := client.Beta.Sessions.Resources.Add(ctx, session.ID, anthropic.BetaSessionResourceAddParams{
  	BetaManagedAgentsFileResourceParams: anthropic.BetaManagedAgentsFileResourceParams{
  		FileID: file.ID,
  	},
  })
  if err != nil {
  	panic(err)
  }
  fmt.Println(resource.ID) // "sesrsc_01ABC..."
  ```

  ```java Java
  var resource = client.beta().sessions().resources().add(
      session.id(),
      ResourceAddParams.builder()
          .betaManagedAgentsFileResourceParams(
              BetaManagedAgentsFileResourceParams.builder()
                  .fileId(file.id())
                  .build()
          )
          .build()
  );
  IO.println(resource.id()); // "sesrsc_01ABC..."
  ```

  ```php PHP
  $resource = $client->beta->sessions->resources->add(
      $session->id,
      fileID: $file->id,
  );
  echo "{$resource->id}\n";  // "sesrsc_01ABC..."
  ```

  ```ruby Ruby
  resource = client.beta.sessions.resources.add(
    session.id,
    type: "file",
    file_id: file.id
  )
  puts resource.id # "sesrsc_01ABC..."
  ```

  ```rust Rust
  let params = ResourceAddParams::builder()
      .session_id(&session.id)
      .body(ResourceAddBody::file(&file.id))
      .build();
  let resource = client.beta().sessions().resources().add(params).await?;
  println!("{}", resource.id); // "sesrsc_01ABC..."
  ```
</CodeGroup>
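
Deletes take the resource ID (`sesrsc_...`) rather than the file ID, so it can be useful to record the pairing as you add files. A minimal sketch, assuming `client` is an initialized Python SDK client; the helper name `add_files` is hypothetical.

```python
from typing import Any, Iterable


# Hypothetical helper, not part of the SDK.
def add_files(client: Any, session_id: str, file_ids: Iterable[str]) -> dict[str, str]:
    """Add each file to a running session and map file ID to resource ID."""
    resource_ids: dict[str, str] = {}
    for file_id in file_ids:
        resource = client.beta.sessions.resources.add(
            session_id,
            type="file",
            file_id=file_id,
        )
        # Keep the resource ID, since it is the value a later delete needs.
        resource_ids[file_id] = resource.id
    return resource_ids
```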

List all resources on a session with `GET /v1/sessions/{session_id}/resources` (python, typescript, ruby: `client.beta.sessions.resources.list()`; go, csharp: `client.Beta.Sessions.Resources.List()`; java, rust: `client.beta().sessions().resources().list()`; php: `$client->beta->sessions->resources->list()`; cli: `ant beta:sessions:resources list`). To remove a file, call `DELETE /v1/sessions/{session_id}/resources/{resource_id}` (python, typescript, ruby: `client.beta.sessions.resources.delete()`; go, csharp: `client.Beta.Sessions.Resources.Delete()`; java, rust: `client.beta().sessions().resources().delete()`; php: `$client->beta->sessions->resources->delete()`; cli: `ant beta:sessions:resources delete`) with the resource ID:

<CodeGroup>
  ```bash cURL
  curl --fail-with-body -sS "https://api.anthropic.com/v1/sessions/$SESSION_ID/resources" \
    -H "x-api-key: $ANTHROPIC_API_KEY" \
    -H "anthropic-version: 2026-10-21" \
    -H "anthropic-beta: managed-agents-2026-04-01"

  curl --fail-with-body -sS -X DELETE "https://api.anthropic.com/v1/sessions/$SESSION_ID/resources/$RESOURCE_ID" \
    -H "x-api-key: $ANTHROPIC_API_KEY" \
    -H "anthropic-version: 2026-10-21" \
    -H "anthropic-beta: managed-agents-2026-04-01"
  ```

  ```bash CLI
  ant beta:sessions:resources list --session-id "$SESSION_ID"

  ant beta:sessions:resources delete \
    --session-id "$SESSION_ID" \
    --resource-id "$RESOURCE_ID"
  ```

  ```python Python
  listed = client.beta.sessions.resources.list(session.id)
  for entry in listed.data:
      if entry.type != "memory_store":
          print(entry.id, entry.type)

  client.beta.sessions.resources.delete(resource.id, session_id=session.id)
  ```

  ```typescript TypeScript
  const listed = await client.beta.sessions.resources.list(session.id);
  for (const entry of listed.data) {
    if (entry.type !== "memory_store") {
      console.log(entry.id, entry.type);
    }
  }

  await client.beta.sessions.resources.delete(resource.id, {
    session_id: session.id
  });
  ```

  ```csharp C#
  var listed = await client.Beta.Sessions.Resources.List(session.ID);
  await foreach (var entry in listed.Paginate())
  {
      Console.WriteLine($"{entry.ID} {entry.Type.Raw()}");
  }

  await client.Beta.Sessions.Resources.Delete(resource.ID, new() { SessionID = session.ID });
  ```

  ```go Go
  listed, err := client.Beta.Sessions.Resources.List(ctx, session.ID, anthropic.BetaSessionResourceListParams{})
  if err != nil {
  	panic(err)
  }
  for _, entry := range listed.Data {
  	fmt.Println(entry.ID, entry.Type)
  }

  if _, err := client.Beta.Sessions.Resources.Delete(ctx, resource.ID, anthropic.BetaSessionResourceDeleteParams{
  	SessionID: session.ID,
  }); err != nil {
  	panic(err)
  }
  ```

  ```java Java
  var listed = client.beta().sessions().resources().list(session.id());
  for (var entry : listed.data()) {
      switch (entry.type().value()) {
          case FILE -> {
              var fileResource = entry.asFile();
              IO.println(fileResource.id() + " " + fileResource._type());
          }
          case GITHUB_REPOSITORY -> {
              var repoResource = entry.asGitHubRepository();
              IO.println(repoResource.id() + " " + repoResource._type());
          }
      }
  }

  client.beta().sessions().resources().delete(
      resource.id(),
      ResourceDeleteParams.builder()
          .sessionId(session.id())
          .build()
  );
  ```

  ```php PHP
  $listed = $client->beta->sessions->resources->list($session->id);
  foreach ($listed->data as $entry) {
      echo "{$entry->id} {$entry->type}\n";
  }

  $client->beta->sessions->resources->delete($resource->id, sessionID: $session->id);
  ```

  ```ruby Ruby
  listed = client.beta.sessions.resources.list(session.id)
  listed.data.each { puts "#{it.id} #{it.type}" }

  client.beta.sessions.resources.delete(resource.id, session_id: session.id)
  ```

  ```rust Rust
  let resources = client.beta().sessions().resources();
  let listed = resources.list(&session.id).await?;
  for entry in listed.data {
      println!("{} {}", entry.id().unwrap_or_default(), entry.kind());
  }

  let params = ResourceDeleteParams::builder()
      .session_id(&session.id)
      .resource_id(&resource.id)
      .build();
  resources.delete(params).await?;
  ```
</CodeGroup>
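
The list can contain resources other than files, such as GitHub repositories, so filter by type before deleting in bulk. The following sketch combines the list and delete calls. It assumes `client` is an initialized Python SDK client and that every resource fits in the first page of results; `remove_file_resources` is a hypothetical name.

```python
from typing import Any


# Hypothetical helper, not part of the SDK.
def remove_file_resources(client: Any, session_id: str) -> list[str]:
    """Delete the file resources on a session and return their resource IDs."""
    listed = client.beta.sessions.resources.list(session_id)

    # Assumption: `listed.data` (one page of results) holds every resource.
    # Only file resources are selected; other resource types are left in place.
    resource_ids = [entry.id for entry in listed.data if entry.type == "file"]

    for resource_id in resource_ids:
        client.beta.sessions.resources.delete(resource_id, session_id=session_id)
    return resource_ids
```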

## Listing and downloading session files

Use the [Files API](https://platform.claude.com/docs/en/build-with-claude/files) to list files scoped to a session and download them. Files the agent writes to `/mnt/session/outputs/` appear in the list shortly after the agent finishes writing them, sometimes a few seconds after the session goes idle. If an output file you expect is missing, list again after a short delay; once it appears in the list, its upload is complete.
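
One way to handle that delay is a bounded polling loop. This is a minimal sketch, assuming `client` is an initialized Python SDK client and that the listed `filename` matches the name the agent wrote. The helper name `wait_for_session_file` is hypothetical, and the attempt count and delay are illustrative values, not recommendations.

```python
import time
from typing import Any


# Hypothetical helper, not part of the SDK. Default values are illustrative.
def wait_for_session_file(
    client: Any,
    session_id: str,
    filename: str,
    attempts: int = 5,
    delay_seconds: float = 2.0,
) -> Any:
    """List session files repeatedly until `filename` appears."""
    for attempt in range(attempts):
        files = client.beta.files.list(
            scope_id=session_id,
            betas=["managed-agents-2026-04-01"],
        )
        for file in files:
            # Assumption: the listed filename equals the name the agent wrote.
            if file.filename == filename:
                return file
        # Sleep between attempts, but not after the last one.
        if attempt < attempts - 1:
            time.sleep(delay_seconds)
    raise TimeoutError(f"{filename} did not appear after {attempts} attempts")
```

Because a listed file has finished uploading, you can download the returned file right away.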

Filtering by `scope_id` (java: `scopeId`; php: `scopeID`; csharp, go: `ScopeID`) requires the `managed-agents-2026-04-01` beta header, so the list examples call `GET /v1/files` (python, typescript, ruby: `client.beta.files.list()`; go, csharp: `client.Beta.Files.List()`; java, rust: `client.beta().files().list()`; php: `$client->beta->files->list()`; cli: `ant beta:files list`) and pass that header explicitly.

<CodeGroup>
  ```bash cURL
  # List files associated with a session
  curl -fsSL "https://api.anthropic.com/v1/files?scope_id=sesn_abc123" \
    -H "x-api-key: $ANTHROPIC_API_KEY" \
    -H "anthropic-version: 2026-10-21" \
    -H "anthropic-beta: managed-agents-2026-04-01"

  # Download a file
  curl -fsSL "https://api.anthropic.com/v1/files/$FILE_ID/content" \
    -H "x-api-key: $ANTHROPIC_API_KEY" \
    -H "anthropic-version: 2026-10-21" \
    -o output.txt
  ```

  ```bash CLI
  # List files associated with a session
  ant beta:files list --scope-id sesn_abc123 --beta managed-agents-2026-04-01

  # Download a file
  ant files download --file-id "$FILE_ID" --output output.txt
  ```

  ```python Python
  # List files associated with a session
  files = client.beta.files.list(
      scope_id="sesn_abc123",
      betas=["managed-agents-2026-04-01"],
  )
  for file in files:
      print(file.id, file.filename)

  # Download a file
  content = client.files.download(files.data[0].id)
  content.write_to_file("output.txt")
  ```

  ```typescript TypeScript
  import { writeFile } from "node:fs/promises";

  // List files associated with a session
  const files = await client.beta.files.list({
    scope_id: "sesn_abc123",
    betas: ["managed-agents-2026-04-01"]
  });
  for (const file of files.data) {
    console.log(file.id, file.filename);
  }

  // Download a file
  const content = await client.files.download(files.data[0].id);
  await writeFile("output.txt", new Uint8Array(await content.arrayBuffer()));
  ```

  ```csharp C#
  // List files associated with a session
  var files = await client.Beta.Files.List(new()
  {
      ScopeID = "sesn_abc123",
      Betas = ["managed-agents-2026-04-01"],
  });

  // Download a file
  using var content = await client.Files.Download(files.Items[0].ID);
  await using var output = File.Create("output.txt");
  await (await content.ReadAsStream()).CopyToAsync(output);
  ```

  ```go Go
  // List files associated with a session
  files, err := client.Beta.Files.List(ctx, anthropic.BetaFileListParams{
  	ScopeID: anthropic.String("sesn_abc123"),
  	Betas:   []anthropic.AnthropicBeta{"managed-agents-2026-04-01"},
  })
  if err != nil {
  	panic(err)
  }

  // Download a file
  resp, err := client.Files.Download(ctx, files.Data[0].ID, anthropic.FileDownloadParams{})
  if err != nil {
  	panic(err)
  }
  defer resp.Body.Close()
  out, err := os.Create("output.txt")
  if err != nil {
  	panic(err)
  }
  defer out.Close()
  if _, err := io.Copy(out, resp.Body); err != nil {
  	panic(err)
  }
  ```

  ```java Java
  // List files associated with a session
  var files = client.beta().files().list(FileListParams.builder()
      .scopeId("sesn_abc123")
      .addBeta(AnthropicBeta.of("managed-agents-2026-04-01"))
      .build());

  // Download a file
  try (HttpResponse response = client.files().download(files.data().get(0).id())) {
      try (InputStream body = response.body()) {
          Files.copy(body, Path.of("output.txt"), StandardCopyOption.REPLACE_EXISTING);
      }
  }
  ```

  ```php PHP
  // List files associated with a session
  $files = $client->beta->files->list(
      scopeID: 'sesn_abc123',
      betas: ['managed-agents-2026-04-01'],
  );
  foreach ($files->getItems() as $file) {
      echo "{$file->id} {$file->filename}\n";
  }

  // Download a file
  $content = $client->files->download($files->getItems()[0]->id);
  file_put_contents('output.txt', $content);
  ```

  ```ruby Ruby
  # List files associated with a session
  files = client.beta.files.list(
    scope_id: "sesn_abc123",
    betas: ["managed-agents-2026-04-01"]
  )

  # Download a file
  content = client.files.download(files.data[0].id)
  File.binwrite("output.txt", content.read)
  ```

  ```rust Rust
  // List files associated with a session
  let params = FileListParams::new()
      .scope_id("sesn_abc123")
      .add_beta(AnthropicBeta::ManagedAgents2026_04_01);
  let files = client.beta().files().list(params).await?;
  for file in &files.data {
      println!("{} {}", file.id, file.filename);
  }

  // Download a file
  if let Some(file) = files.data.first() {
      let content = client.files().download(&file.id).await?;
      content.save_to("output.txt").await?;
  }
  ```
</CodeGroup>
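
The preceding examples download a single file. To fetch everything in the list, you could loop over it as in this sketch. It assumes `client` is an initialized Python SDK client and checks each listed file's `downloadable` field before downloading; `download_session_files` and the local naming scheme are hypothetical.

```python
from pathlib import Path
from typing import Any


# Hypothetical helper, not part of the SDK.
def download_session_files(client: Any, session_id: str, dest_dir: Path) -> list[Path]:
    """Download the files scoped to a session and return their local paths."""
    dest_dir.mkdir(parents=True, exist_ok=True)
    saved: list[Path] = []

    files = client.beta.files.list(
        scope_id=session_id,
        betas=["managed-agents-2026-04-01"],
    )
    for file in files:
        # Skip files that aren't downloadable.
        if not file.downloadable:
            continue
        # Keep only the base name and prefix the file ID to avoid collisions.
        target = dest_dir / f"{file.id}_{Path(file.filename).name}"
        client.files.download(file.id).write_to_file(target)
        saved.append(target)
    return saved
```

An empty list produces an empty result rather than an index error.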

## Supported file types

The agent can work with any file type, including:

* Source code (`.py`, `.js`, `.ts`, `.go`, `.rs`, and others)
* Data files (`.csv`, `.json`, `.xml`, `.yaml`)
* Documents (`.txt`, `.md`)
* Archives (`.zip`, `.tar.gz`), which the agent can extract using bash
* Binary files, which the agent can process with appropriate tools
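
As an illustration of archive handling, the following sketch extracts an archive into a separate working directory. It uses Python’s `shutil.unpack_archive` in place of bash commands and assumes that Python is available in the sandbox and that the archive is trusted. The name `extract_upload` is hypothetical.

```python
import shutil
from pathlib import Path


# Hypothetical helper. Assumption: the archive comes from a trusted source.
def extract_upload(archive: Path, work_dir: Path) -> list[str]:
    """Extract `archive` into `work_dir` and list the files in that directory."""
    work_dir.mkdir(parents=True, exist_ok=True)

    # The archive format is inferred from the extension (.zip, .tar.gz, ...).
    shutil.unpack_archive(archive, work_dir)

    # Return sorted paths relative to the working directory.
    return sorted(
        path.relative_to(work_dir).as_posix()
        for path in work_dir.rglob("*")
        if path.is_file()
    )
```

Because the format is inferred from the extension, a `mount_path` that keeps the extension (for example, `/project.zip`) suits this approach better than a file mounted under its bare ID.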

## File paths

<Note>
  Files mounted in the sandbox are read-only copies. The agent can read them but cannot modify the original uploaded file. To work with modified versions, the agent writes to new paths within the sandbox.
</Note>
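
In practice, that means reading from the mounted path and writing the result elsewhere. The following sketch shows the pattern as code that might run inside the sandbox, assuming Python is available there. The function name and the cleanup step (dropping blank CSV rows) are hypothetical.

```python
import csv
from pathlib import Path


# Hypothetical example task: drop blank rows from a CSV file.
def write_without_blank_rows(source: Path, target: Path) -> int:
    """Read `source`, write its non-blank rows to `target`, return the row count."""
    # The source is opened for reading only, so it is never modified.
    with source.open(newline="") as src:
        rows = [row for row in csv.reader(src) if any(cell.strip() for cell in row)]

    # The modified version goes to a new path.
    target.parent.mkdir(parents=True, exist_ok=True)
    with target.open("w", newline="") as dst:
        csv.writer(dst).writerows(rows)
    return len(rows)
```

For example, `source` could be `/mnt/session/uploads/data.csv` and `target` a new path under `/mnt/session/outputs/`.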

* The path you specify is rooted under the session’s uploads directory: a `mount_path` (java, php: `mountPath`; csharp, go: `MountPath`) of `/data.csv` places the file at `/mnt/session/uploads/data.csv` in the sandbox.
* If you omit `mount_path` (java, php: `mountPath`; csharp, go: `MountPath`), the file is placed at `/mnt/session/uploads/<file_id>`.
* Parent directories are created automatically.
* Paths should be absolute (starting with `/`).
* Files the agent writes to `/mnt/session/outputs/` become available through the Files API, scoped to the session; see [Listing and downloading session files](https://platform.claude.com/docs/en/managed-agents/files#listing-and-downloading-session-files).
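
The placement rules above can be sketched as a small function, which may be handy when you tell the agent where to find a file. It models the documented behavior on the client side and is not the service’s implementation. The name `sandbox_path` is hypothetical, and rejecting relative paths is a local choice in this sketch.

```python
from pathlib import PurePosixPath
from typing import Optional

UPLOADS_DIR = PurePosixPath("/mnt/session/uploads")


# Hypothetical helper that models the documented placement rules.
def sandbox_path(file_id: str, mount_path: Optional[str] = None) -> str:
    """Return the path where a mounted file is expected in the sandbox."""
    # Without a mount_path, the file is named after its ID.
    if mount_path is None:
        return str(UPLOADS_DIR / file_id)
    # Local choice: enforce the "paths should be absolute" guidance.
    if not mount_path.startswith("/"):
        raise ValueError("mount_path should be absolute (start with '/')")
    # Strip the leading slash so the path is rooted under the uploads directory.
    return str(UPLOADS_DIR / mount_path.lstrip("/"))


print(sandbox_path("file_ghi789", "/src/main.py"))  # /mnt/session/uploads/src/main.py
print(sandbox_path("file_abc123"))  # /mnt/session/uploads/file_abc123
```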
