---
title: Dreams
url: https://platform.claude.com/docs/en/managed-agents/dreams
description: Let Claude review past sessions to curate an agent's memory and surface new insights.
featureMetadata:
  status: research-preview
  betaHeader: managed-agents-2026-04-01, dreaming-2026-04-21
  zdr:
    eligibility: not-eligible
    note: Not eligible for ZDR, except for self-hosted Managed Agents under Legacy ZDR. Sessions are stateful resources; transcripts persist until you delete them.
  supportedModels:
    - claude-fable-5-2
    - claude-fable-5-1
    - claude-fable-5
    - claude-opus-5-6
    - claude-opus-5-5
    - claude-opus-5
    - claude-sonnet-5-6
    - claude-sonnet-5-5
    - claude-sonnet-5
    - claude-haiku-5-5
    - claude-opus-4-8
    - claude-opus-4-7
    - claude-sonnet-4-6
  supportedPlatforms:
    Claude API: research-preview
---

<Note>
  Dreams are in research preview.

  * [Request access](https://claude.com/form/claude-managed-agents)
</Note>

<Tip>
  Want more control over dreaming? The [Dreaming with a dynamic workflow](https://platform.claude.com/cookbook/managed-agents-cma-dreaming-with-a-dynamic-workflow) recipe in the Claude Cookbook shows how to build your own dream with prompts and models you choose. You decide when it runs, which transcripts it reads, and what it does with them.
</Tip>

Agents write to their [memory stores](https://platform.claude.com/docs/en/managed-agents/memory) as they work, but these writes are local and incremental: over many sessions a memory store accumulates duplicates, contradictions, and stale entries.

**Dreams** let Claude clean that up. A dream reads an existing memory store alongside past session transcripts, then produces a new, reorganized memory store: duplicates merged, stale or contradicted entries replaced with the latest value, and new insights surfaced.

The input store is never modified, so you can review the output and discard it if you don’t like the result.

## How it works

A **dream** is an asynchronous job that takes:

* a pre-existing **memory store:** the store Claude verifies, deduplicates, and reorganizes, and
* 1 to 100 **sessions:** past transcripts Claude mines for patterns and insights to fold into the output.

The dream writes its results to a new **output memory store**, separate from the input. The output store ID appears in the dream’s `outputs` (csharp, go: `Outputs`) array shortly after the dream starts `running`, once the workflow has cloned the input store. Until then, a `running` dream can briefly report an empty `outputs` (csharp, go: `Outputs`) array.
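
Because `outputs` can be empty for a short window, code that reads it early should treat a missing entry as “not ready yet” rather than as an error. The following is a minimal sketch that works on the dream’s JSON as a plain dictionary; the helper name and the sample IDs are hypothetical.

```python
from typing import Optional


def find_output_store_id(dream: dict) -> Optional[str]:
    """Hypothetical helper: return the output store ID, or None if not listed yet."""
    for entry in dream.get("outputs", []):
        if entry["type"] == "memory_store":
            return entry["memory_store_id"]
    return None


# Hypothetical snapshots of one dream, before and after the input store is cloned
just_started = {"status": "running", "outputs": []}
cloned = {
    "status": "running",
    "outputs": [{"type": "memory_store", "memory_store_id": "memstore_example"}],
}

print(find_output_store_id(just_started))  # None
print(find_output_store_id(cloned))  # memstore_example
```

An ID in `outputs` only means the store exists; it is fully populated once `status` is `completed`.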

## Create a dream

<CodeGroup>
  ```bash cURL
  curl -s https://api.anthropic.com/v1/dreams \
    -H "x-api-key: $ANTHROPIC_API_KEY" \
    -H "anthropic-version: 2026-10-21" \
    -H "anthropic-beta: managed-agents-2026-04-01,dreaming-2026-04-21" \
    -H "content-type: application/json" \
    -d '{
      "inputs": [
        { "type": "memory_store", "memory_store_id": "'"$store_id"'" },
        { "type": "sessions", "session_ids": ["'"$session_a"'", "'"$session_b"'"] }
      ],
      "model": "claude-opus-5-6",
      "instructions": "Focus on coding-style preferences; ignore one-off debugging notes."
    }'
  ```

  ```bash CLI
  ant beta:dreams create <<YAML
  inputs:
    - type: memory_store
      memory_store_id: $store_id
    - type: sessions
      session_ids: [$session_a, $session_b]
  model: claude-opus-5-6
  instructions: Focus on coding-style preferences; ignore one-off debugging notes.
  YAML
  ```

  ```python Python
  import anthropic

  client = anthropic.Anthropic()  # Reads ANTHROPIC_API_KEY from the environment

  dream = client.beta.dreams.create(
      inputs=[
          {"type": "memory_store", "memory_store_id": store_id},
          {"type": "sessions", "session_ids": [session_a, session_b]},
      ],
      model="claude-opus-5-6",
      instructions="Focus on coding-style preferences; ignore one-off debugging notes.",
  )
  print(dream.id)  # drm_01...
  ```

  ```typescript TypeScript
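  import Anthropic from "@anthropic-ai/sdk";

  const client = new Anthropic(); // Reads ANTHROPIC_API_KEY from the environment

  let dream = await client.beta.dreams.create({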
    inputs: [
      { type: "memory_store", memory_store_id: storeId },
      { type: "sessions", session_ids: [sessionA, sessionB] }
    ],
    model: "claude-opus-5-6",
    instructions: "Focus on coding-style preferences; ignore one-off debugging notes."
  });
  console.log(dream.id); // drm_01...
  ```

  ```csharp C#
  var dream = await client.Beta.Dreams.Create(new()
  {
      Inputs =
      [
          new BetaDreamMemoryStoreInput { MemoryStoreID = storeID },
          new BetaDreamSessionsInput { SessionIds = [sessionA, sessionB] },
      ],
      Model = "claude-opus-5-6",
      Instructions = "Focus on coding-style preferences; ignore one-off debugging notes.",
  });
  Console.WriteLine(dream.ID);  // drm_01...
  ```

  ```go Go
  dream, err := client.Beta.Dreams.New(ctx, anthropic.BetaDreamNewParams{
  	Inputs: []anthropic.BetaDreamInputUnionParam{
  		anthropic.BetaDreamInputParamOfMemoryStore(storeID),
  		anthropic.BetaDreamInputParamOfSessions([]string{sessionA, sessionB}),
  	},
  	Model: anthropic.BetaDreamNewParamsModelUnion{
  		OfString: anthropic.String("claude-opus-5-6"),
  	},
  	Instructions: anthropic.String("Focus on coding-style preferences; ignore one-off debugging notes."),
  })
  if err != nil {
  	panic(err)
  }
  fmt.Println(dream.ID) // drm_01...
  ```

  ```java Java
  var dream = client.beta().dreams().create(
      DreamCreateParams.builder()
          .addMemoryStoreInput(storeId)
          .addSessionsInput(List.of(sessionA, sessionB))
          .model("claude-opus-5-6")
          .instructions("Focus on coding-style preferences; ignore one-off debugging notes.")
          .build()
  );
  IO.println(dream.id());  // drm_01...
  ```

  ```php PHP
  $dream = $client->beta->dreams->create(
      inputs: [
          ['type' => 'memory_store', 'memory_store_id' => $storeId],
          ['type' => 'sessions', 'session_ids' => [$sessionA, $sessionB]],
      ],
      model: 'claude-opus-5-6',
      instructions: 'Focus on coding-style preferences; ignore one-off debugging notes.',
  );
  echo "{$dream->id}\n"; // drm_01...
  ```

  ```ruby Ruby
  dream = client.beta.dreams.create(
    inputs: [
      {type: "memory_store", memory_store_id: store_id},
      {type: "sessions", session_ids: [session_a, session_b]}
    ],
    model: "claude-opus-5-6",
    instructions: "Focus on coding-style preferences; ignore one-off debugging notes."
  )
  puts dream.id # drm_01...
  ```

  ```rust Rust
  let params = DreamCreateParams::builder()
      .add_input(BetaDreamInput::memory_store(store_id))
      .add_input(BetaDreamInput::sessions([session_a, session_b]))
      .model("claude-opus-5-6")
      .instructions("Focus on coding-style preferences; ignore one-off debugging notes.")
      .build();
  let mut dream = client.beta().dreams().create(params).await?;
  println!("{}", dream.id); // drm_01...
  ```
</CodeGroup>

A dream takes two inputs: the existing memory store and an array of session IDs. The model you choose runs the dreaming pipeline; only [select models](https://platform.claude.com/docs/en/managed-agents/dreams#feature-availability) are supported. To guide what the dream synthesizes, pass the optional `instructions` (csharp, go: `Instructions`) field. See [Steer with instructions](https://platform.claude.com/docs/en/managed-agents/dreams#steer-with-instructions).

The response is the full `dream` resource with `status: "pending"`:

```json
{
  "type": "dream",
  "id": "drm_01AbCDefGhIjKlMnOpQrStUv",
  "status": "pending",
  "inputs": [
    { "type": "memory_store", "memory_store_id": "memstore_01Hx..." },
    { "type": "sessions", "session_ids": ["sesn_01...", "sesn_02..."] }
  ],
  "outputs": [],
  "model": { "id": "claude-opus-5-6" },
  "instructions": "Focus on coding-style preferences; ignore one-off debugging notes.",
  "session_id": null,
  "created_at": "2026-04-29T17:04:10Z",
  "ended_at": null,
  "archived_at": null,
  "usage": {
    "input_tokens": 0,
    "output_tokens": 0,
    "cache_read_input_tokens": 0,
    "cache_creation_input_tokens": 0
  },
  "error": null
}
```

<Tip>
  If you have session transcripts but no existing store, [create an empty memory store](https://platform.claude.com/docs/en/managed-agents/memory#create-a-memory-store) first and pass it as the `memory_store` input.
</Tip>
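
If you collect session IDs programmatically, it can help to check the 1 to 100 session bound before sending the request. This is a minimal sketch that builds the same request body as the examples on this page; the helper name, the sample IDs, and the client-side deduplication are assumptions, not API behavior.

```python
from typing import Iterable, Optional

MAX_SESSIONS = 100  # A dream accepts 1 to 100 sessions


def build_dream_params(
    store_id: str,
    session_ids: Iterable[str],
    model: str,
    instructions: Optional[str] = None,
) -> dict:
    """Hypothetical helper: validate inputs and build a create-dream body."""
    # Assumption: drop repeated IDs locally, keeping first-seen order
    unique_ids = list(dict.fromkeys(session_ids))
    if not 1 <= len(unique_ids) <= MAX_SESSIONS:
        raise ValueError(f"expected 1 to {MAX_SESSIONS} sessions, got {len(unique_ids)}")

    params = {
        "inputs": [
            {"type": "memory_store", "memory_store_id": store_id},
            {"type": "sessions", "session_ids": unique_ids},
        ],
        "model": model,
    }
    if instructions:  # Optional field: omit it when empty
        params["instructions"] = instructions
    return params


# Hypothetical IDs
params = build_dream_params("memstore_a", ["sesn_1", "sesn_2", "sesn_1"], "claude-opus-5-6")
print(params["inputs"][1]["session_ids"])  # ['sesn_1', 'sesn_2']
```

The result can be unpacked into the SDK call as `client.beta.dreams.create(**params)`.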

### Steer with instructions

The optional `instructions` (csharp, go: `Instructions`) field steers what the dreaming pipeline synthesizes. It applies throughout the pipeline, shaping what Claude reads closely, what it merges or drops, and how it structures the output store.

Use `instructions` (csharp, go: `Instructions`) for high-level synthesis guidance such as focus areas (“focus on coding-style preferences”), content to preserve unchanged, or output conventions you want applied across the store. The pipeline is a synthesis pass over the inputs, not an editor applied to the text of the store, so imperative directives that target specific lines (“change sentence X to Y,” “fix the count in section Z”) generally produce no change. To make targeted edits to individual memories, use the [Memory Stores API](https://platform.claude.com/docs/en/managed-agents/memory#view-and-edit-memories) on the output store directly.
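
One way to keep instructions at the right level is to assemble them from the three kinds of guidance named above. The sketch below assumes a hypothetical helper and made-up wording; the field itself is a free-form string with no required structure.

```python
from typing import Sequence


def compose_instructions(
    focus: Sequence[str] = (),
    preserve: Sequence[str] = (),
    conventions: Sequence[str] = (),
) -> str:
    """Hypothetical helper: join store-wide guidance into one instructions string."""
    parts = []
    if focus:
        parts.append("Focus on " + ", ".join(focus) + ".")
    if preserve:
        parts.append("Preserve unchanged: " + ", ".join(preserve) + ".")
    parts.extend(conventions)  # Each convention is already a full sentence
    return " ".join(parts)


# Example wording only; none of these phrases is special to the API
instructions = compose_instructions(
    focus=["coding-style preferences"],
    preserve=["the on-call contact list"],
    conventions=["Keep one topic per memory."],
)
print(instructions)
```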

## Track progress

Dreams run asynchronously and typically take from minutes to a few hours, depending on the number of input transcripts. Poll the dream by ID to check its status:

<CodeGroup>
  ```bash cURL
  curl -s "https://api.anthropic.com/v1/dreams/$dream_id" \
    -H "x-api-key: $ANTHROPIC_API_KEY" \
    -H "anthropic-version: 2026-10-21" \
    -H "anthropic-beta: managed-agents-2026-04-01,dreaming-2026-04-21"
  ```

  ```bash CLI
  ant beta:dreams retrieve --dream-id "$dream_id"
  ```

  ```python Python
  import time

  while dream.status in ("pending", "running"):
      time.sleep(10)
      dream = client.beta.dreams.retrieve(dream.id)
      print(f"status={dream.status} input_tokens={dream.usage.input_tokens}")
  ```

  ```typescript TypeScript
  while (dream.status === "pending" || dream.status === "running") {
    await new Promise((resolve) => setTimeout(resolve, 10_000));
    dream = await client.beta.dreams.retrieve(dream.id);
    console.log(`status=${dream.status} input_tokens=${dream.usage.input_tokens}`);
  }
  ```

  ```csharp C#
  while (dream.Status.Value() is BetaDreamStatus.Pending or BetaDreamStatus.Running)
  {
      await Task.Delay(TimeSpan.FromSeconds(10));
      dream = await client.Beta.Dreams.Retrieve(dream.ID);
      Console.WriteLine($"status={dream.Status.Raw()} input_tokens={dream.Usage.InputTokens}");
  }
  ```

  ```go Go
  for dream.Status == anthropic.BetaDreamStatusPending || dream.Status == anthropic.BetaDreamStatusRunning {
  	time.Sleep(10 * time.Second)
  	dream, err = client.Beta.Dreams.Get(ctx, dream.ID, anthropic.BetaDreamGetParams{})
  	if err != nil {
  		panic(err)
  	}
  	fmt.Printf("status=%s input_tokens=%d\n", dream.Status, dream.Usage.InputTokens)
  }
  ```

  ```java Java
  while (dream.status().equals(BetaDreamStatus.PENDING)
          || dream.status().equals(BetaDreamStatus.RUNNING)) {
      Thread.sleep(10_000);
      dream = client.beta().dreams().retrieve(dream.id());
      IO.println("status=" + dream.status() + " input_tokens=" + dream.usage().inputTokens());
  }
  ```

  ```php PHP
  while (in_array($dream->status, [BetaDreamStatus::PENDING->value, BetaDreamStatus::RUNNING->value], true)) {
      sleep(10);
      $dream = $client->beta->dreams->retrieve($dream->id);
      echo "status={$dream->status} input_tokens={$dream->usage->inputTokens}\n";
  }
  ```

  ```ruby Ruby
  while %i[pending running].include?(dream.status)
    sleep 10
    dream = client.beta.dreams.retrieve(dream.id)
    puts "status=#{dream.status} input_tokens=#{dream.usage.input_tokens}"
  end
  ```

  ```rust Rust
  use std::time::Duration;

  while let BetaDreamStatus::Pending | BetaDreamStatus::Running = dream.status {
      tokio::time::sleep(Duration::from_secs(10)).await;
      dream = client.beta().dreams().retrieve(&dream.id).await?;
      println!(
          "status={} input_tokens={}",
          dream.status, dream.usage.input_tokens
      );
  }
  ```
</CodeGroup>

### Lifecycle

| `status` (csharp, go: `Status`) | Meaning |
| ----- | ----- |
| `pending` | The dream was created and is queued. |
| `running` | The pipeline is processing. `usage` (csharp, go: `Usage`) updates as work progresses. |
| `completed` | The dream finished successfully. `outputs` (csharp, go: `Outputs`) references the new memory store. |
| `failed` | The dream ended with an error. The output memory store keeps whatever was written before the failure. |
| `canceled` | The dream was canceled. The output memory store is left as-is. |
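
The last three statuses are terminal, so a polling loop can stop on any of them. The following sketch adds a client-side deadline so the loop can’t wait forever. The helper name, the six-hour default, and the `retrieve` callable (a stand-in that returns the dream’s JSON as a dictionary) are assumptions for illustration.

```python
import time
from typing import Callable

TERMINAL = {"completed", "failed", "canceled"}


def wait_for_dream(
    retrieve: Callable[[str], dict],
    dream_id: str,
    interval_s: float = 10.0,
    timeout_s: float = 6 * 3600,  # Assumption: arbitrary local deadline
) -> dict:
    """Hypothetical helper: poll until the dream reaches a terminal status."""
    deadline = time.monotonic() + timeout_s
    while True:
        dream = retrieve(dream_id)
        if dream["status"] in TERMINAL:
            return dream
        if time.monotonic() >= deadline:
            raise TimeoutError(f"{dream_id} is still {dream['status']}")
        time.sleep(interval_s)


# Stand-in for the API that replays a hypothetical status sequence
statuses = iter(["pending", "running", "completed"])
final = wait_for_dream(lambda _id: {"status": next(statuses)}, "drm_example", interval_s=0)
print(final["status"])  # completed
```

A local timeout only stops the wait. The dream keeps running until it finishes or you cancel it.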

### Watch the pipeline run

Once a dream is `running`, its `session_id` (java: `sessionId`; php: `sessionID`; csharp, go: `SessionID`) field points at the underlying [session](https://platform.claude.com/docs/en/managed-agents/sessions) running the pipeline. You can stream that session’s [events](https://platform.claude.com/docs/en/managed-agents/events-and-streaming) to observe what the dream is reading and writing in real time. The session is archived (not deleted) when the dream reaches a terminal state, so the transcript remains available afterward.
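
Because `session_id` is `null` in the create response, you need to wait for it before you can stream events. This minimal sketch assumes a hypothetical helper and a `retrieve` stand-in that returns the dream’s JSON; it also assumes a dream that ends before it starts running might never get a session.

```python
import time
from typing import Callable, Optional

TERMINAL = {"completed", "failed", "canceled"}


def wait_for_session_id(
    retrieve: Callable[[str], dict], dream_id: str, interval_s: float = 5.0
) -> Optional[str]:
    """Hypothetical helper: return the pipeline's session ID once it is set."""
    while True:
        dream = retrieve(dream_id)
        if dream["session_id"] is not None:
            return dream["session_id"]
        if dream["status"] in TERMINAL:
            return None  # Assumption: the dream ended without a session
        time.sleep(interval_s)


# Hypothetical snapshots: queued first, then running with a session
snapshots = iter([
    {"status": "pending", "session_id": None},
    {"status": "running", "session_id": "sesn_example"},
])
session_id = wait_for_session_id(lambda _id: next(snapshots), "drm_example", interval_s=0)
print(session_id)  # sesn_example
```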

## Use the output

When `status` (csharp, go: `Status`) reaches `completed`, the `memory_store` entry in `outputs` (csharp, go: `Outputs`) references a fully populated store. It’s an ordinary memory store in your workspace. Review it with the [Memory Stores API](https://platform.claude.com/docs/en/managed-agents/memory#view-and-edit-memories) or in the Claude Console, then either:

* **Use it:** attach it to future sessions as a `memory_store` resource in place of (or alongside) the input memory store, or
* **Discard it:** [delete the memory store](https://platform.claude.com/docs/en/api/beta/memory_stores/delete) or [archive the memory store](https://platform.claude.com/docs/en/api/beta/memory_stores/archive).

<CodeGroup>
  ```bash cURL
  # Retrieve the completed dream, then set output_store_id to the memory_store_id in its outputs
  curl -s https://api.anthropic.com/v1/sessions \
    -H "x-api-key: $ANTHROPIC_API_KEY" \
    -H "anthropic-version: 2026-10-21" \
    -H "anthropic-beta: managed-agents-2026-04-01" \
    -H "content-type: application/json" \
    -d '{
      "agent": "'"$agent_id"'",
      "environment_id": "'"$environment_id"'",
      "resources": [
        { "type": "memory_store", "memory_store_id": "'"$output_store_id"'" }
      ]
    }'
  ```

  ```bash CLI
  # Retrieve the completed dream, then set output_store_id to the memory_store_id in its outputs
  ant beta:sessions create <<YAML
  agent: $agent_id
  environment_id: $environment_id
  resources:
    - type: memory_store
      memory_store_id: $output_store_id
  YAML
  ```

  ```python Python
  # Once the dream is completed, the output holds the rebuilt memory store
  output_store_id = next(
      output.memory_store_id for output in dream.outputs if output.type == "memory_store"
  )

  session = client.beta.sessions.create(
      agent=agent_id,
      environment_id=environment_id,
      resources=[
          {"type": "memory_store", "memory_store_id": output_store_id},
      ],
  )
  ```

  ```typescript TypeScript
  // After the dream ends, the output holds the rebuilt memory store
  const output = dream.outputs.find((entry) => entry.type === "memory_store");
  const outputStoreId = output!.memory_store_id;

  await client.beta.sessions.create({
    agent: agentId,
    environment_id: environmentId,
    resources: [{ type: "memory_store", memory_store_id: outputStoreId }]
  });
  ```

  ```csharp C#
  var output = dream.Outputs.FirstOrDefault(entry => entry.Type.GetString() == "memory_store");
  if (output is { MemoryStoreID: var outputStoreID })
  {
      await client.Beta.Sessions.Create(new()
      {
          Agent = agentID,
          EnvironmentID = environmentID,
          Resources =
          [
              new BetaManagedAgentsMemoryStoreResourceParam { MemoryStoreID = outputStoreID },
          ],
      });
  }
  ```

  ```go Go
  for _, output := range dream.Outputs {
  	if output.Type != "memory_store" {
  		continue
  	}
  	outputStoreID := output.MemoryStoreID

  	session, err := client.Beta.Sessions.New(ctx, anthropic.BetaSessionNewParams{
  		Agent: anthropic.BetaSessionNewParamsAgentUnion{
  			OfString: anthropic.String(agentID),
  		},
  		EnvironmentID: environmentID,
  		Resources: []anthropic.BetaSessionNewParamsResourceUnion{{
  			OfMemoryStore: &anthropic.BetaManagedAgentsMemoryStoreResourceParam{
  				MemoryStoreID: outputStoreID,
  			},
  		}},
  	})
  	if err != nil {
  		panic(err)
  	}
  	fmt.Println(session.ID)
  	break
  }
  ```

  ```java Java
  var output = dream.outputs().stream()
      .filter(entry -> entry._type().equals(JsonValue.from("memory_store")))
      .findFirst();
  if (output.isPresent()) {
      var outputStoreId = output.get().memoryStoreId();

      var session = client.beta().sessions().create(
          SessionCreateParams.builder()
              .agent(agentId)
              .environmentId(environmentId)
              .addMemoryStoreResource(outputStoreId)
              .build()
      );
  }
  ```

  ```php PHP
  $matches = array_filter($dream->outputs, fn($output) => $output->type === 'memory_store');
  $output = $matches ? reset($matches) : null;
  if ($output !== null) {
      $session = $client->beta->sessions->create(
          agent: $agentId,
          environmentID: $environmentId,
          resources: [
              ['type' => 'memory_store', 'memory_store_id' => $output->memoryStoreID],
          ],
      );
  }
  ```

  ```ruby Ruby
  output = dream.outputs.find { it.type == :memory_store }
  if output
    client.beta.sessions.create(
      agent: agent_id,
      environment_id: environment_id,
      resources: [
        {type: "memory_store", memory_store_id: output.memory_store_id}
      ]
    )
  end
  ```

  ```rust Rust
  // Once the dream is completed, the output holds the rebuilt memory store
  let output_store_id = dream
      .outputs
      .iter()
      .find_map(|output| match output {
          BetaDreamOutput::MemoryStore(store) => Some(&store.memory_store_id),
          _ => None,
      })
      .expect("the dream has a memory store");

  let resource = BetaManagedAgentsSessionResourceParams::memory_store(output_store_id);
  let params = SessionCreateParams::builder()
      .agent(agent_id)
      .environment_id(environment_id)
      .add_resource(resource)
      .build();
  let session = client.beta().sessions().create(params).await?;
  ```
</CodeGroup>

The dream itself never deletes or modifies its inputs. If a dream ends as `failed` or `canceled`, the output store persists with partial contents so you can inspect what was produced before it stopped. Clean it up through the Memory Stores API if you don’t need it.

<Warning>
  While a dream is `pending` or `running`, the API rejects attempts to archive the dream itself with a 400, but that guard does not extend to its stores. Archiving or deleting an *input* memory store mid-run causes the dream to fail with `input_memory_store_unavailable`, and deleting an input session causes it to fail with `input_session_unavailable`.
</Warning>
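
Cleanup jobs can avoid those failures by checking whether an active dream still depends on a store or session before removing it. The sketch below reads the `inputs` shape shown in the create response; the helper name and sample dreams are hypothetical.

```python
from typing import Iterable

ACTIVE = {"pending", "running"}


def active_dreams_using(resource_id: str, dreams: Iterable[dict]) -> list:
    """Hypothetical helper: IDs of active dreams that take resource_id as input."""
    blocking = []
    for dream in dreams:
        if dream["status"] not in ACTIVE:
            continue  # Skip completed, failed, and canceled dreams
        for item in dream["inputs"]:
            ids = [item.get("memory_store_id"), *item.get("session_ids", [])]
            if resource_id in ids:
                blocking.append(dream["id"])
                break
    return blocking


# Hypothetical dreams that share the same inputs
inputs = [
    {"type": "memory_store", "memory_store_id": "memstore_a"},
    {"type": "sessions", "session_ids": ["sesn_1"]},
]
dreams = [
    {"id": "drm_1", "status": "running", "inputs": inputs},
    {"id": "drm_2", "status": "completed", "inputs": inputs},
]
print(active_dreams_using("memstore_a", dreams))  # ['drm_1']
```

The check is best-effort: another process can create a dream between the check and the delete.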

## Cancel a dream

Canceling moves a `pending` or `running` dream to `canceled` immediately. Canceling an already-`canceled` dream is an idempotent no-op; canceling a `completed` or `failed` dream returns 400.

<Note>
  After cancellation, the dream’s `usage` (csharp, go: `Usage`) fields might continue to update for a few seconds while in-flight work winds down. Poll the dream until `usage` (csharp, go: `Usage`) stabilizes if you need the final count.
</Note>

<CodeGroup>
  ```bash cURL
  curl -s -X POST "https://api.anthropic.com/v1/dreams/$dream_id/cancel" \
    -H "x-api-key: $ANTHROPIC_API_KEY" \
    -H "anthropic-version: 2026-10-21" \
    -H "anthropic-beta: managed-agents-2026-04-01,dreaming-2026-04-21"
  ```

  ```bash CLI
  ant beta:dreams cancel --dream-id "$dream_id"
  ```

  ```python Python
  client.beta.dreams.cancel(dream.id)
  ```

  ```typescript TypeScript
  await client.beta.dreams.cancel(dream.id);
  ```

  ```csharp C#
  await client.Beta.Dreams.Cancel(dream.ID);
  ```

  ```go Go
  dream, err = client.Beta.Dreams.Cancel(ctx, dream.ID, anthropic.BetaDreamCancelParams{})
  if err != nil {
  	panic(err)
  }
  ```

  ```java Java
  client.beta().dreams().cancel(dream.id());
  ```

  ```php PHP
  $client->beta->dreams->cancel($dream->id);
  ```

  ```ruby Ruby
  client.beta.dreams.cancel(dream.id)
  ```

  ```rust Rust
  client.beta().dreams().cancel(&dream.id).await?;
  ```
</CodeGroup>
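
To get the final token count after canceling, one approach is to poll until `usage` stops changing. The API doesn’t define “stable,” so this sketch assumes that a value repeated on two further reads is final; the helper name, thresholds, token counts, and `retrieve` stand-in are all hypothetical.

```python
import time
from typing import Callable


def settled_usage(
    retrieve: Callable[[str], dict],
    dream_id: str,
    interval_s: float = 2.0,
    repeats_needed: int = 2,  # Assumption: two repeats in a row means settled
    max_polls: int = 30,
) -> dict:
    """Hypothetical helper: return usage once consecutive reads agree."""
    previous, repeats = None, 0
    for _ in range(max_polls):
        usage = retrieve(dream_id)["usage"]
        repeats = repeats + 1 if usage == previous else 0
        if repeats >= repeats_needed:
            return usage
        previous = usage
        time.sleep(interval_s)
    raise TimeoutError("usage did not stabilize")


# Made-up counts that climb briefly after cancellation, then hold
counts = iter([100, 140, 150, 150, 150])
usage = settled_usage(
    lambda _id: {"usage": {"input_tokens": next(counts)}}, "drm_example", interval_s=0
)
print(usage)  # {'input_tokens': 150}
```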

## Archive a dream

Archiving sets `archived_at` (java, php: `archivedAt`; csharp, go: `ArchivedAt`) on a dream that has reached a terminal state (`completed`, `failed`, or `canceled`) and leaves `status` (csharp, go: `Status`) unchanged. Archived dreams are excluded from default list responses but remain readable by ID. Archiving an already-archived dream is an idempotent no-op. Archiving a `pending` or `running` dream returns 400, so cancel it first. Archiving cannot be undone.

<CodeGroup>
  ```bash cURL
  curl -s -X POST "https://api.anthropic.com/v1/dreams/$dream_id/archive" \
    -H "x-api-key: $ANTHROPIC_API_KEY" \
    -H "anthropic-version: 2026-10-21" \
    -H "anthropic-beta: managed-agents-2026-04-01,dreaming-2026-04-21"
  ```

  ```bash CLI
  ant beta:dreams archive --dream-id "$dream_id"
  ```

  ```python Python
  client.beta.dreams.archive(dream.id)
  ```

  ```typescript TypeScript
  await client.beta.dreams.archive(dream.id);
  ```

  ```csharp C#
  await client.Beta.Dreams.Archive(dream.ID);
  ```

  ```go Go
  dream, err = client.Beta.Dreams.Archive(ctx, dream.ID, anthropic.BetaDreamArchiveParams{})
  if err != nil {
  	panic(err)
  }
  ```

  ```java Java
  client.beta().dreams().archive(dream.id());
  ```

  ```php PHP
  $client->beta->dreams->archive($dream->id);
  ```

  ```ruby Ruby
  client.beta.dreams.archive(dream.id)
  ```

  ```rust Rust
  client.beta().dreams().archive(&dream.id).await?;
  ```
</CodeGroup>

Archiving a dream does not touch its output memory store; manage that separately through the [Memory Stores API](https://platform.claude.com/docs/en/managed-agents/memory#view-and-edit-memories).
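
To archive a dream whatever its status, cancel it first if it is still active. This is a minimal sketch of that ordering; the helper name is hypothetical, and `cancel` and `archive` are stand-ins for the SDK calls shown on this page.

```python
from typing import Callable


def retire_dream(
    dream: dict, cancel: Callable[[str], object], archive: Callable[[str], object]
) -> None:
    """Hypothetical helper: cancel an active dream if needed, then archive it."""
    if dream["archived_at"] is not None:
        return  # Already archived; another call would be a no-op
    if dream["status"] in ("pending", "running"):
        cancel(dream["id"])  # Archiving an active dream returns 400
    archive(dream["id"])


# Record calls instead of contacting the API
calls = []
retire_dream(
    {"id": "drm_example", "status": "running", "archived_at": None},
    cancel=lambda dream_id: calls.append(("cancel", dream_id)),
    archive=lambda dream_id: calls.append(("archive", dream_id)),
)
print(calls)  # [('cancel', 'drm_example'), ('archive', 'drm_example')]
```

If the dream completes between your read and the cancel call, the cancel returns 400; retrieve the dream again and retry.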

## List dreams

Listing returns the non-archived dreams in the workspace, newest first. To paginate, use `limit` (csharp, go: `Limit`), which defaults to 20 and has a maximum of 100, together with the `page` (csharp, go: `Page`) cursor. Set `include_archived` (java, php: `includeArchived`; csharp, go: `IncludeArchived`) to `true` to include archived dreams.

<CodeGroup>
  ```bash cURL
  curl -s "https://api.anthropic.com/v1/dreams?limit=20" \
    -H "x-api-key: $ANTHROPIC_API_KEY" \
    -H "anthropic-version: 2026-10-21" \
    -H "anthropic-beta: managed-agents-2026-04-01,dreaming-2026-04-21"
  ```

  ```bash CLI
  ant beta:dreams list --limit 20
  ```

  ```python Python
  for listed_dream in client.beta.dreams.list(limit=20):
      print(listed_dream.id, listed_dream.status)
  ```

  ```typescript TypeScript
  for await (const listedDream of client.beta.dreams.list({ limit: 20 })) {
    console.log(listedDream.id, listedDream.status);
  }
  ```

  ```csharp C#
  var page = await client.Beta.Dreams.List(new() { Limit = 20 });
  await foreach (var listed in page.Paginate())
  {
      Console.WriteLine($"{listed.ID} {listed.Status.Raw()}");
  }
  ```

  ```go Go
  dreams := client.Beta.Dreams.ListAutoPaging(ctx, anthropic.BetaDreamListParams{
  	Limit: anthropic.Int(20),
  })
  for dreams.Next() {
  	listed := dreams.Current()
  	fmt.Println(listed.ID, listed.Status)
  }
  if err := dreams.Err(); err != nil {
  	panic(err)
  }
  ```

  ```java Java
  for (var listedDream : client.beta().dreams().list(
      DreamListParams.builder()
          .limit(20)
          .build()
  ).autoPager()) {
      IO.println(listedDream.id() + " " + listedDream.status());
  }
  ```

  ```php PHP
  foreach ($client->beta->dreams->list(limit: 20)->pagingEachItem() as $dream) {
      echo "{$dream->id} {$dream->status}\n";
  }
  ```

  ```ruby Ruby
  client.beta.dreams.list(limit: 20).auto_paging_each do
    puts "#{it.id} #{it.status}"
  end
  ```

  ```rust Rust
  let params = DreamListParams::new().limit(20);
  let mut dreams = client.beta().dreams().list(params).auto_pager();
  while let Some(dream) = dreams.try_next().await? {
      println!("{} {}", dream.id, dream.status);
  }
  ```
</CodeGroup>
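
If you call the endpoint directly instead of through an SDK, you build the query string yourself. The sketch below assumes `page` and `include_archived` are query parameters like `limit` in the cURL example, and that the smallest valid `limit` is 1; the helper name is hypothetical.

```python
from typing import Optional
from urllib.parse import urlencode

BASE_URL = "https://api.anthropic.com/v1/dreams"


def list_dreams_url(
    limit: int = 20, page: Optional[str] = None, include_archived: bool = False
) -> str:
    """Hypothetical helper: build a list-dreams URL."""
    if not 1 <= limit <= 100:  # Max is 100; the lower bound of 1 is an assumption
        raise ValueError("limit must be between 1 and 100")
    query = {"limit": limit}
    if page is not None:
        query["page"] = page  # Opaque cursor; pass it through unchanged
    if include_archived:
        query["include_archived"] = "true"
    return f"{BASE_URL}?{urlencode(query)}"


print(list_dreams_url(limit=50, include_archived=True))
# https://api.anthropic.com/v1/dreams?limit=50&include_archived=true
```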

## Errors

When a dream fails, `error.type` identifies the cause. The following list is not exhaustive.

| `error.type` | When |
| ----- | ----- |
| `timeout` | The pipeline exceeded its runtime budget. |
| `internal_error` | Unclassified pipeline failure. |
| `memory_store_org_limit_exceeded` | Your organization hit its memory-store cap while the pipeline was provisioning working storage. |
| `input_memory_store_too_large` | The input memory store exceeds the pipeline’s size limit. |
| `input_memory_store_unavailable` | The input memory store was archived or deleted after the dream was created. |
| `input_session_unavailable` | An input session was deleted after the dream was created. |
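
Since the list can grow, error handling should include a fallback for unknown types. The following sketch maps each type to a suggested next step; the helper name and the suggestions themselves are assumptions inferred from the table, not documented remedies.

```python
from typing import Optional

# Assumption: these next steps are suggestions, not official guidance
NEXT_STEPS = {
    "timeout": "retry with fewer sessions",
    "internal_error": "retry later",
    "memory_store_org_limit_exceeded": "free up memory stores, then retry",
    "input_memory_store_too_large": "shrink the input store, then retry",
    "input_memory_store_unavailable": "retry with an available input store",
    "input_session_unavailable": "retry without the deleted session",
}


def next_step(dream: dict) -> Optional[str]:
    """Hypothetical helper: suggest a follow-up, or None if there is no error."""
    error = dream.get("error")
    if error is None:
        return None
    # Fall back to manual review for types not listed above
    return NEXT_STEPS.get(error["type"], "inspect the error and session transcript")


print(next_step({"status": "failed", "error": {"type": "timeout"}}))  # retry with fewer sessions
```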

## Billing

Dreams are billed at standard API token rates for the model you select; `usage` (csharp, go: `Usage`) on the resource reports the exact totals. Cost scales roughly linearly with the number and length of input sessions. Start with a small batch of sessions and scale up once you’re satisfied with the curation quality.
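
Because cost scales roughly linearly, a small pilot gives a rough forecast for a larger run. This sketch scales a pilot’s `usage` by the ratio of session counts, assuming the new sessions are about as long as the pilot’s; the helper name and token counts are made up.

```python
def project_usage(pilot_usage: dict, pilot_sessions: int, target_sessions: int) -> dict:
    """Hypothetical helper: linearly extrapolate token counts from a pilot dream."""
    if pilot_sessions <= 0:
        raise ValueError("pilot_sessions must be positive")
    # Assumption: sessions are of similar length and scaling is strictly linear
    scale = target_sessions / pilot_sessions
    return {field: round(count * scale) for field, count in pilot_usage.items()}


# Made-up usage from a 5-session pilot, projected to 50 sessions
pilot = {"input_tokens": 200_000, "output_tokens": 12_000}
forecast = project_usage(pilot, pilot_sessions=5, target_sessions=50)
print(forecast)  # {'input_tokens': 2000000, 'output_tokens': 120000}
```

Multiply each projected count by your model’s rate for that token type to estimate cost, and treat the result as a ballpark figure.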

## Limits

Default rate limits apply to dream creation while this feature is in research preview. [Contact support](https://support.claude.com) if you need higher limits.

## Availability

Dreams are in research preview on select models.

### API support

#### Claude API

| API | Status | Models |
| ----- | ----- | ----- |
| [Managed Agents](https://platform.claude.com/docs/en/managed-agents/overview) | Research preview | [Claude Fable 5.2](https://platform.claude.com/docs/en/models/fable-5-2/overview), [Claude Fable 5.1](https://platform.claude.com/docs/en/models/fable-5-1/overview), [Claude Fable 5](https://platform.claude.com/docs/en/models/fable-5/overview), [Claude Opus 5.6](https://platform.claude.com/docs/en/models/opus-5-6/overview), [Claude Opus 5.5](https://platform.claude.com/docs/en/models/opus-5-5/overview), [Claude Opus 5](https://platform.claude.com/docs/en/models/opus-5/overview), [Claude Opus 4.8](https://platform.claude.com/docs/en/models/opus-4-8/overview), [Claude Opus 4.7](https://platform.claude.com/docs/en/models/opus-4-7/overview), [Claude Sonnet 5.6](https://platform.claude.com/docs/en/models/sonnet-5-6/overview), [Claude Sonnet 5.5](https://platform.claude.com/docs/en/models/sonnet-5-5/overview), [Claude Sonnet 5](https://platform.claude.com/docs/en/models/sonnet-5/overview), [Claude Sonnet 4.6](https://platform.claude.com/docs/en/models/sonnet-4-6/overview), [Claude Haiku 5.5](https://platform.claude.com/docs/en/models/haiku-5-5/overview) |

### Required beta headers

[Beta headers overview](https://platform.claude.com/docs/en/api/beta-headers)

Beta headers allow you to access experimental features and new model capabilities before they become part of the standard API.

* `managed-agents-2026-04-01`
* `dreaming-2026-04-21`

Dream endpoints require the `dreaming-2026-04-21` beta header. The `managed-agents-2026-04-01` header on its own doesn’t grant access to dreams. Session calls use `managed-agents-2026-04-01`, and memory store calls use `agent-memory-2026-07-22`. The SDK sets the right header on each call.
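
If you send raw HTTP requests, you choose the header per resource yourself. This minimal sketch uses the header values from this page; the helper name and the resource keys are hypothetical.

```python
# Hypothetical resource keys mapped to the beta header values on this page
BETA_HEADERS = {
    "dreams": "managed-agents-2026-04-01,dreaming-2026-04-21",
    "sessions": "managed-agents-2026-04-01",
    "memory_stores": "agent-memory-2026-07-22",
}


def request_headers(resource: str, api_key: str) -> dict:
    """Hypothetical helper: build headers for a raw request to one resource."""
    return {
        "x-api-key": api_key,
        "anthropic-version": "2026-10-21",
        "anthropic-beta": BETA_HEADERS[resource],  # KeyError on an unknown resource
    }


headers = request_headers("dreams", "placeholder-key")  # Placeholder, not a real key
print(headers["anthropic-beta"])  # managed-agents-2026-04-01,dreaming-2026-04-21
```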

### Data handling

[Data handling overview](https://platform.claude.com/docs/en/manage-claude/api-and-data-retention#feature-eligibility)

| Item | Zero data retention | HIPAA |
| ----- | ----- | ----- |
| Status | Not eligible | Not eligible |
| Details | Not eligible for ZDR, except for self-hosted Managed Agents under Legacy ZDR. Sessions are stateful resources; transcripts persist until you delete them. [Learn more](https://platform.claude.com/docs/en/managed-agents/self-hosted-data-and-access#how-long-data-is-kept) | Not eligible for HIPAA. Applies to all Managed Agents sub-features. |

Applicable endpoints:

* `/v1/agents`
* `/v1/sessions`
* `/v1/environments`