---
title: Using agent memory
url: https://platform.claude.com/docs/en/managed-agents/memory
description: Give your agents persistent memory that survives across sessions using memory stores.
featureMetadata:
  status: beta
  zdr:
    eligibility: not-eligible
    note: Not eligible for ZDR, except for self-hosted Managed Agents under Legacy ZDR. Sessions are stateful resources; transcripts persist until you delete them.
  supportedModels:
    - claude-fable-5-2
    - claude-mythos-5-2
    - claude-fable-5-1
    - claude-mythos-5-1
    - claude-fable-5
    - claude-mythos-5
    - claude-mythos-preview
    - claude-opus-5-6
    - claude-opus-5-5
    - claude-opus-5
    - claude-sonnet-5-6
    - claude-sonnet-5-5
    - claude-sonnet-5
    - claude-haiku-5-5
    - claude-haiku-4-5-20251001
    - claude-opus-4-8
    - claude-opus-4-7
    - claude-opus-4-6
    - claude-sonnet-4-6
    - claude-opus-4-5-20251101
  supportedPlatforms:
    Claude API:
      availability: beta
      note: Sending `managed-agents-2026-04-01` together with `agent-memory-2026-07-22` on a memory store call returns a 400 error.
    Amazon Bedrock:
      availability: beta
      note: On Amazon Bedrock, memory store requests use the `managed-agents-2026-04-01` beta header, not `agent-memory-2026-07-22`. The agent reaches a store through memory tools that the service runs, not through a directory mounted in the sandbox. To set this up, follow AWS's documentation.
    Claude Platform on AWS:
      availability: beta
      note: On Claude Platform on AWS, sessions on self-hosted environments can't attach memory stores. Sending `managed-agents-2026-04-01` together with `agent-memory-2026-07-22` on a memory store call returns a 400 error.
    Claude Models on Google Cloud (Anthropic managed):
      availability: beta
      note: On Claude Models on Google Cloud (Anthropic managed), memory stores aren't supported for sessions on self-hosted environments. Sending `managed-agents-2026-04-01` together with `agent-memory-2026-07-22` on a memory store call returns a 400 error.
---

Each Managed Agents session starts with a fresh context by default. When a session ends, any state the agent built up is gone. Memory stores let the agent carry information across sessions: user preferences, project conventions, prior mistakes, and domain context.

<Note>
  Don’t combine `agent-memory-2026-07-22` with `managed-agents-2026-04-01` on a memory store request: sending both returns a `400` error. If your code sets beta headers explicitly, replace `managed-agents-2026-04-01` with `agent-memory-2026-07-22` on memory store calls rather than adding a second beta. Session endpoints, including attaching a memory store to a session, use `managed-agents-2026-04-01`. On Amazon Bedrock, memory store requests use `managed-agents-2026-04-01` too. Don’t send `agent-memory-2026-07-22` there.

  `GET /v1/memory_stores/{memory_store_id}/memories` behaves the same under either header: results come back in a stable, server-defined order, and `path_prefix` and `depth` apply the same way.
</Note>
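
If you set the `anthropic-beta` header yourself, the rules above reduce to one value per request. The following is a minimal sketch: `beta_header` and its `on_bedrock` flag are hypothetical names rather than SDK features, and it assumes you only pass it memory store or session paths.

```python
MEMORY_BETA = "agent-memory-2026-07-22"
AGENTS_BETA = "managed-agents-2026-04-01"


def beta_header(path: str, on_bedrock: bool = False) -> str:
    """Hypothetical helper: return the single beta value to send for a request path."""
    if on_bedrock:
        # Amazon Bedrock uses the Managed Agents beta for memory store requests too.
        return AGENTS_BETA
    if path.startswith("/v1/memory_stores"):
        return MEMORY_BETA
    # Assumption: any other path is a session endpoint.
    return AGENTS_BETA


print(beta_header("/v1/memory_stores"))  # agent-memory-2026-07-22
print(beta_header("/v1/sessions"))  # managed-agents-2026-04-01
```

Returning one string rather than a list means the helper can never produce the combination that returns a `400` error.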

## Overview

A **memory store** is a workspace-scoped collection of text documents optimized for Claude. When you attach a store to a session, it is mounted as a directory inside the session’s sandbox. The agent reads and writes it with the same file tools it uses for the rest of the filesystem, and a note describing each mount is automatically added to the system prompt so the agent knows where to look. These interactions require the [agent toolset](https://platform.claude.com/docs/en/managed-agents/tools), so enable it during [agent creation](https://platform.claude.com/docs/en/managed-agents/agent-setup).

On [self-hosted sandboxes](https://platform.claude.com/docs/en/managed-agents/self-hosted-sandboxes-memory), that directory is not a live mount. Instead, your environment worker downloads each attached store into your sandbox before the agent’s tools run and keeps that copy in sync with the store.

Each **memory** in a store is addressed by a path. You can read and edit memories directly through the API or the Claude Console to tune, import, or export them.

Every change to a memory creates an immutable **memory version**, giving you an audit trail and point-in-time recovery for everything the agent writes.
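
To see why immutable versions give you both an audit trail and recovery, consider this toy model of a single memory. It is a conceptual sketch, not the service’s implementation: `Version`, `ToyMemory`, and the integer version numbers are the sketch’s own (real versions have `memver_...` IDs). As in the API, a restore writes the old content back, which creates a new version.

```python
from dataclasses import dataclass


@dataclass(frozen=True)
class Version:
    """Hypothetical immutable snapshot of one memory."""

    number: int
    path: str
    content: str


class ToyMemory:
    """Hypothetical model: writes append snapshots and never modify old ones."""

    def __init__(self, path: str, content: str) -> None:
        self.versions = [Version(1, path, content)]

    @property
    def current(self) -> Version:
        return self.versions[-1]

    def write(self, content: str) -> None:
        self.versions.append(Version(len(self.versions) + 1, self.current.path, content))

    def restore(self, number: int) -> None:
        # Recovery writes old content back as a new version, keeping history intact.
        self.write(self.versions[number - 1].content)


memory = ToyMemory("/preferences/formatting.md", "Use tabs.")
memory.write("Use spaces.")
memory.restore(1)
print(memory.current.content, len(memory.versions))  # Use tabs. 3
```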

## Create a memory store

Give the store a `name` (csharp, go: `Name`) and a `description` (csharp, go: `Description`). The description is passed to the agent, telling it what the store contains.

<CodeGroup defaultLanguage="CLI">
  ```bash cURL
  curl -s https://api.anthropic.com/v1/memory_stores \
    -H "x-api-key: $ANTHROPIC_API_KEY" \
    -H "anthropic-version: 2026-10-21" \
    -H "anthropic-beta: agent-memory-2026-07-22" \
    -H "content-type: application/json" \
    -d '{
      "name": "User Preferences",
      "description": "Per-user preferences and project context."
    }'
  ```

  <CodeGroupItem>
    ```bash CLI
    ant apply memory_store.yaml
    ```

    <File filename="memory_store.yaml">
      ```yaml
      # yaml-language-server: $schema=https://platform.claude.com/schemas/ant/beta/memory_store.json
      name: User Preferences
      description: Per-user preferences and project context.
      ```
    </File>
  </CodeGroupItem>

  ```python Python
  import anthropic

  client = anthropic.Anthropic()

  store = client.beta.memory_stores.create(
      name="User Preferences",
      description="Per-user preferences and project context.",
  )
  print(store.id)  # memstore_01Hx...
  ```

  ```typescript TypeScript
  import Anthropic from "@anthropic-ai/sdk";

  const client = new Anthropic();

  const store = await client.beta.memoryStores.create({
    name: "User Preferences",
    description: "Per-user preferences and project context."
  });
  console.log(store.id); // memstore_01Hx...
  ```

  ```csharp C#
  var store = await client.Beta.MemoryStores.Create(new()
  {
      Name = "User Preferences",
      Description = "Per-user preferences and project context.",
  });
  Console.WriteLine(store.ID);  // memstore_01Hx...
  ```

  ```go Go
  client := anthropic.NewClient()
  ctx := context.Background()

  store, err := client.Beta.MemoryStores.New(ctx, anthropic.BetaMemoryStoreNewParams{
  	Name:        "User Preferences",
  	Description: anthropic.String("Per-user preferences and project context."),
  })
  if err != nil {
  	panic(err)
  }
  fmt.Println(store.ID) // memstore_01Hx...
  ```

  ```java Java
  var store = client.beta().memoryStores().create(
      MemoryStoreCreateParams.builder()
          .name("User Preferences")
          .description("Per-user preferences and project context.")
          .build()
  );
  IO.println(store.id());  // memstore_01Hx...
  ```

  ```php PHP
  use Anthropic\Client;

  $client = new Client();

  $store = $client->beta->memoryStores->create(
      name: 'User Preferences',
      description: 'Per-user preferences and project context.',
  );
  echo "{$store->id}\n"; // memstore_01Hx...
  ```

  ```ruby Ruby
  require "anthropic"

  client = Anthropic::Client.new

  store = client.beta.memory_stores.create(
    name: "User Preferences",
    description: "Per-user preferences and project context."
  )
  puts store.id # memstore_01Hx...
  ```

  ```rust Rust
  let params = MemoryStoreCreateParams::new("User Preferences")
      .description("Per-user preferences and project context.");
  let store = client.beta().memory_stores().create(params).await?;
  println!("{}", store.id); // memstore_01Hx...
  ```

  ```hcl Terraform
  resource "anthropic_beta_memory_store" "user_preferences" {
    name        = "User Preferences"
    description = "Per-user preferences and project context."
  }
  ```
</CodeGroup>

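The response includes the store’s `id` (csharp, go: `ID`), which has the form `memstore_...`. Pass this ID when attaching the store to a session. The cURL and CLI examples on this page read it from the `$store_id` shell variable.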

### Seed it with content (optional)

Pre-load a store with reference material before any agent runs:

<CodeGroup>
  ```bash cURL
  curl -s "https://api.anthropic.com/v1/memory_stores/$store_id/memories" \
    -H "x-api-key: $ANTHROPIC_API_KEY" \
    -H "anthropic-version: 2026-10-21" \
    -H "anthropic-beta: agent-memory-2026-07-22" \
    -H "content-type: application/json" \
    -d '{
      "path": "/formatting_standards.md",
      "content": "All reports use GAAP formatting. Dates are ISO-8601..."
    }'
  ```

  ```bash CLI
  ant beta:memory-stores:memories create \
    --memory-store-id "$store_id" \
    --path "/formatting_standards.md" \
    --content "All reports use GAAP formatting. Dates are ISO-8601..."
  ```

  ```python Python
  client.beta.memory_stores.memories.create(
      store.id,
      path="/formatting_standards.md",
      content="All reports use GAAP formatting. Dates are ISO-8601...",
  )
  ```

  ```typescript TypeScript
  await client.beta.memoryStores.memories.create(store.id, {
    path: "/formatting_standards.md",
    content: "All reports use GAAP formatting. Dates are ISO-8601..."
  });
  ```

  ```csharp C#
  await client.Beta.MemoryStores.Memories.Create(store.ID, new()
  {
      Path = "/formatting_standards.md",
      Content = "All reports use GAAP formatting. Dates are ISO-8601...",
  });
  ```

  ```go Go
  _, err = client.Beta.MemoryStores.Memories.New(ctx, store.ID, anthropic.BetaMemoryStoreMemoryNewParams{
  	Path:    "/formatting_standards.md",
  	Content: anthropic.String("All reports use GAAP formatting. Dates are ISO-8601..."),
  })
  if err != nil {
  	panic(err)
  }
  ```

  ```java Java
  client.beta().memoryStores().memories().create(
      store.id(),
      MemoryCreateParams.builder()
          .path("/formatting_standards.md")
          .content("All reports use GAAP formatting. Dates are ISO-8601...")
          .build()
  );
  ```

  ```php PHP
  $client->beta->memoryStores->memories->create(
      $store->id,
      path: '/formatting_standards.md',
      content: 'All reports use GAAP formatting. Dates are ISO-8601...',
  );
  ```

  ```ruby Ruby
  client.beta.memory_stores.memories.create(
    store.id,
    path: "/formatting_standards.md",
    content: "All reports use GAAP formatting. Dates are ISO-8601..."
  )
  ```

  ```rust Rust
  let memories = client.beta().memory_stores().memories();
  let params = MemoryCreateParams::builder()
      .memory_store_id(&store.id)
      .path("/formatting_standards.md")
      .content("All reports use GAAP formatting. Dates are ISO-8601...")
      .build();
  memories.create(params).await?;
  ```

  ```hcl Terraform
  resource "anthropic_beta_memory" "formatting_standards" {
    memory_store_id = anthropic_beta_memory_store.user_preferences.id
    path            = "/formatting_standards.md"
    content         = "All reports use GAAP formatting. Dates are ISO-8601..."

    # Agents edit memories during sessions; keep their changes.
    lifecycle {
      ignore_changes = [content]
    }
  }
  ```
</CodeGroup>

<Tip>
  Each memory is capped at 100 kB (\~25k tokens), and a store holds at most 10,000 memories. Structure memory as many small, focused files rather than a few large ones.
</Tip>
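
When seeding many files, you can check these limits locally before sending any requests. This is a minimal sketch: `check_seed` is a hypothetical helper, and it flags any file over 100,000 bytes of UTF-8 content to stay within the 100 kB cap.

```python
# The helper's own threshold for staying within the 100 kB cap.
MAX_MEMORY_BYTES = 100_000
MAX_MEMORIES = 10_000


def check_seed(files: dict, existing: int = 0) -> list:
    """Hypothetical helper: list limit violations for a {path: content} mapping."""
    problems = []
    if existing + len(files) > MAX_MEMORIES:
        problems.append(f"store would exceed {MAX_MEMORIES} memories")
    for path, content in files.items():
        # Count bytes, not characters: non-ASCII text takes more than one byte each.
        size = len(content.encode("utf-8"))
        if size > MAX_MEMORY_BYTES:
            problems.append(f"{path}: {size} bytes, split into smaller files")
    return problems


seed = {
    "/formatting_standards.md": "All reports use GAAP formatting.",
    "/handbook.md": "x" * 150_000,
}
print(check_seed(seed))  # ['/handbook.md: 150000 bytes, split into smaller files']
```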

## Attach a memory store to a session

Memory stores are attached in the session’s `resources` (csharp, go: `Resources`) array when the [session is created](https://platform.claude.com/docs/en/managed-agents/sessions#creating-a-session). Unlike file resources, memory stores can only be attached at session creation time; adding or removing one from a running session is not supported. You attach memory stores the same way for sessions on cloud and [self-hosted environments](https://platform.claude.com/docs/en/managed-agents/self-hosted-sandboxes-memory); self-hosted environments accept only `memory_store` resources.

Optionally, include `instructions` (csharp, go: `Instructions`) with session-specific guidance on how the agent should use this store. The agent sees this text alongside the store’s `name` (csharp, go: `Name`) and `description` (csharp, go: `Description`). Instructions are capped at 4,096 characters.

You can also set `access` (csharp, go: `Access`) to `read_write` (the default, shown explicitly in the following example) or `read_only`.

<CodeGroup>
  ```bash cURL
  curl -s https://api.anthropic.com/v1/sessions \
    -H "x-api-key: $ANTHROPIC_API_KEY" \
    -H "anthropic-version: 2026-10-21" \
    -H "anthropic-beta: managed-agents-2026-04-01" \
    -H "content-type: application/json" \
    -d '{
      "agent": "'"$agent_id"'",
      "environment_id": "'"$environment_id"'",
      "resources": [
        {
          "type": "memory_store",
          "memory_store_id": "'"$store_id"'",
          "access": "read_write",
          "instructions": "User preferences and project context. Check before starting any task."
        }
      ]
    }'
  ```

  ```bash CLI
  ant beta:sessions create <<YAML
  agent: $agent_id
  environment_id: $environment_id
  resources:
    - type: memory_store
      memory_store_id: $store_id
      access: read_write
      instructions: User preferences and project context. Check before starting any task.
  YAML
  ```

  ```python Python
  session = client.beta.sessions.create(
      agent=agent.id,
      environment_id=environment.id,
      resources=[
          {
              "type": "memory_store",
              "memory_store_id": store.id,
              "access": "read_write",
              "instructions": "User preferences and project context. Check before starting any task.",
          }
      ],
  )
  ```

  ```typescript TypeScript
  const session = await client.beta.sessions.create({
    agent: agent.id,
    environment_id: environment.id,
    resources: [
      {
        type: "memory_store",
        memory_store_id: store.id,
        access: "read_write",
        instructions: "User preferences and project context. Check before starting any task."
      }
    ]
  });
  ```

  ```csharp C#
  var session = await client.Beta.Sessions.Create(new()
  {
      Agent = agent.ID,
      EnvironmentID = environment.ID,
      Resources =
      [
          new BetaManagedAgentsMemoryStoreResourceParam
          {
              MemoryStoreID = store.ID,
              Access = "read_write",
              Instructions = "User preferences and project context. Check before starting any task.",
          },
      ],
  });
  ```

  ```go Go
  session, err := client.Beta.Sessions.New(ctx, anthropic.BetaSessionNewParams{
  	Agent: anthropic.BetaSessionNewParamsAgentUnion{
  		OfString: anthropic.String(agent.ID),
  	},
  	EnvironmentID: environment.ID,
  	Resources: []anthropic.BetaSessionNewParamsResourceUnion{{
  		OfMemoryStore: &anthropic.BetaManagedAgentsMemoryStoreResourceParam{
  			MemoryStoreID: store.ID,
  			Access:        anthropic.BetaManagedAgentsMemoryStoreResourceParamAccessReadWrite,
  			Instructions:  anthropic.String("User preferences and project context. Check before starting any task."),
  		},
  	}},
  })
  if err != nil {
  	panic(err)
  }
  ```

  ```java Java
  var session = client.beta().sessions().create(
      SessionCreateParams.builder()
          .agent(agent.id())
          .environmentId(environment.id())
          .addResource(
              BetaManagedAgentsMemoryStoreResourceParam.builder()
                  .memoryStoreId(store.id())
                  .access(BetaManagedAgentsMemoryStoreResourceParam.Access.READ_WRITE)
                  .instructions("User preferences and project context. Check before starting any task.")
                  .build()
          )
          .build()
  );
  ```

  ```php PHP
  $session = $client->beta->sessions->create(
      agent: $agent->id,
      environmentID: $environment->id,
      resources: [
          [
              'type' => 'memory_store',
              'memory_store_id' => $store->id,
              'access' => 'read_write',
              'instructions' => 'User preferences and project context. Check before starting any task.',
          ],
      ],
  );
  ```

  ```ruby Ruby
  session = client.beta.sessions.create(
    agent: agent.id,
    environment_id: environment.id,
    resources: [
      {
        type: "memory_store",
        memory_store_id: store.id,
        access: "read_write",
        instructions: "User preferences and project context. Check before starting any task."
      }
    ]
  )
  ```

  ```rust Rust
  let resource = BetaManagedAgentsMemoryStoreResourceParam::new(&store.id)
      .access(BetaManagedAgentsMountMode::ReadWrite)
      .instructions("User preferences and project context. Check before starting any task.");
  let params = SessionCreateParams::builder()
      .agent(&agent.id)
      .environment_id(&environment.id)
      .add_resource(resource)
      .build();
  let session = client.beta().sessions().create(params).await?;
  ```
</CodeGroup>

<Warning>
  Memory stores attach with `read_write` access by default. If the agent processes untrusted input (user-supplied prompts, fetched web content, or third-party tool output), a successful prompt injection could write malicious content into the store. Later sessions then read that content as trusted memory. Use `read_only` for reference material, shared lookups, and any store the agent does not need to modify.
</Warning>

Each session supports up to **8 memory stores**. Attach multiple stores when different parts of memory have different owners or access rules. Common reasons include:

* **Shared reference material:** one read-only store attached to many sessions (standards, conventions, domain knowledge), kept separate from each session’s own read-write store
* **Mapping to your product’s structure:** one store for each end user, team, or project, while sharing a single agent configuration
* **Different lifecycles:** a store that outlives any single session, or one you want to archive on its own schedule
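
The first two patterns can be combined in one `resources` array: a shared read-only store plus a per-user read-write store. In this sketch, `memory_resource`, `session_resources`, and the store IDs are hypothetical; the field names and limits come from this page.

```python
from typing import Optional

MAX_STORES_PER_SESSION = 8
MAX_INSTRUCTIONS_CHARS = 4096


def memory_resource(
    store_id: str, access: str = "read_only", instructions: Optional[str] = None
) -> dict:
    """Hypothetical helper. It defaults to read_only, unlike the API's read_write default."""
    if access not in ("read_only", "read_write"):
        raise ValueError(f"unsupported access mode: {access}")
    resource = {"type": "memory_store", "memory_store_id": store_id, "access": access}
    if instructions is not None:
        if len(instructions) > MAX_INSTRUCTIONS_CHARS:
            raise ValueError("instructions exceed 4,096 characters")
        resource["instructions"] = instructions
    return resource


def session_resources(*stores: dict) -> list:
    """Hypothetical helper: enforce the per-session store limit before calling the API."""
    if len(stores) > MAX_STORES_PER_SESSION:
        raise ValueError("a session supports at most 8 memory stores")
    return list(stores)


# Placeholder IDs: substitute the IDs of stores you created.
resources = session_resources(
    memory_resource("memstore_shared_example", instructions="Team standards. Reference only."),
    memory_resource("memstore_user_example", access="read_write"),
)
print([resource["access"] for resource in resources])  # ['read_only', 'read_write']
```

Pass the result as `resources` to `client.beta.sessions.create()`. Defaulting to `read_only` makes write access an explicit choice, which limits the stores a prompt injection could modify.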

### How the agent accesses memory

Each attached store is mounted inside the session’s sandbox as a directory under `/mnt/memory/`. The directory name is the store’s display name sanitized to a filesystem-safe slug (lowercased, with each non-alphanumeric run replaced by a single hyphen), so a store named “Demo Memory” mounts at `/mnt/memory/demo-memory/`. The exact path is returned in the `mount_path` (java, php: `mountPath`; csharp, go: `MountPath`) field on the session’s memory-store resource; read it from there rather than constructing it yourself.

The agent reads and writes the store with the standard [agent toolset](https://platform.claude.com/docs/en/managed-agents/tools). Writes under the mount path are persisted back to the store and stay in sync across sessions that share it. Writes to any other path under `/mnt/memory/` fail, because the sandbox mounts that parent directory read-only.

A short description of each mount is automatically added to the system prompt. It covers the display name, mount path, access mode, store `description` (csharp, go: `Description`), and any `instructions` (csharp, go: `Instructions`).
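
The following sketch shows why reading `mount_path` is safer than deriving it. `approximate_slug` and `mount_path_for` are hypothetical helpers. The slug function treats only ASCII letters and digits as alphanumeric, and the lookup assumes the session’s resources are plain dicts that echo `type` and `memory_store_id`.

```python
import re


def approximate_slug(display_name: str) -> str:
    """Hypothetical approximation of the slug rule; edge cases may differ from the service."""
    # Lowercase, then collapse each run of non-alphanumeric characters into one hyphen.
    return re.sub(r"[^a-z0-9]+", "-", display_name.lower())


def mount_path_for(resources: list, store_id: str) -> str:
    """Hypothetical helper: read the path the session reports for a store."""
    for resource in resources:
        # Assumption: response resources include `type` and `memory_store_id`.
        if resource["type"] == "memory_store" and resource["memory_store_id"] == store_id:
            return resource["mount_path"]
    raise KeyError(store_id)


# Two different display names reduce to the same approximate slug.
print(approximate_slug("Demo Memory"), approximate_slug("demo_memory"))  # demo-memory demo-memory

# Placeholder data standing in for a session response.
session_resources = [
    {
        "type": "memory_store",
        "memory_store_id": "memstore_example",
        "mount_path": "/mnt/memory/demo-memory/",
    }
]
print(mount_path_for(session_resources, "memstore_example"))  # /mnt/memory/demo-memory/
```

Because distinct names can share a slug, a lookup keyed by store ID is unambiguous where a derived path is not.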

`access` (csharp, go: `Access`) is enforced at the filesystem level: a `read_only` mount rejects writes, whereas writes to a `read_write` mount produce [memory versions](https://platform.claude.com/docs/en/managed-agents/memory#audit-memory-changes) attributed to the session.

<Note>
  On self-hosted sandboxes, each store’s directory is a local copy that the worker syncs with the store, not a live mount. A change reaches the store, and other sessions, only at a sync. See [How the worker handles memory](https://platform.claude.com/docs/en/managed-agents/self-hosted-sandboxes-memory#how-the-worker-handles-memory) and [Read-only stores and conflicts](https://platform.claude.com/docs/en/managed-agents/self-hosted-sandboxes-memory#read-only-stores-and-conflicts).
</Note>

The agent’s reads and writes appear in the [event stream](https://platform.claude.com/docs/en/managed-agents/events-and-streaming) as ordinary `agent.tool_use` and `agent.tool_result` events for whichever tool touched the mount.
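
Because memory access appears as ordinary tool events, one way to watch it is to filter `agent.tool_use` events by mount path. This is a heuristic sketch: `touches_mount` is a hypothetical helper, so check the event stream reference for the full event shape.

```python
def touches_mount(event: dict, mount_path: str) -> bool:
    """Hypothetical filter: True if a tool call mentions the mount path in its input."""
    if event.get("type") != "agent.tool_use":
        return False
    # Check only the top-level string values in the tool call's `input`.
    arguments = event.get("input", {}).values()
    return any(isinstance(value, str) and mount_path in value for value in arguments)


# Placeholder events, trimmed to the fields the filter uses.
events = [
    {"type": "agent.tool_use", "name": "bash", "input": {"command": "cat /mnt/memory/demo-memory/a.md"}},
    {"type": "agent.tool_use", "name": "bash", "input": {"command": "ls /tmp"}},
    {"type": "agent.tool_result"},
]
hits = [event["name"] for event in events if touches_mount(event, "/mnt/memory/demo-memory/")]
print(hits)  # ['bash']
```

A string match misses calls that reach the mount through a relative path, so rely on memory versions rather than this filter for an audit trail of writes.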

## View and edit memories

You can manage memory stores directly through the API to build review workflows, correct bad memories, or seed stores before any session runs.

### List memories

List the memories in a store. Results are returned in a stable, server-defined order.

* `path_prefix` scopes the list to one directory. It must end with `/` and matches whole path segments, so `path_prefix=/notes/` returns `/notes/todo.md` but not `/notes-archive/todo.md`.
* `depth` controls how deep the list goes below `path_prefix`: omit it (or pass `0`) to list the whole subtree, or pass `1` to list only the immediate children. Other values return a `400` error.

<CodeGroup>
  ```bash cURL
  curl -s "https://api.anthropic.com/v1/memory_stores/$store_id/memories?path_prefix=/" \
    -H "x-api-key: $ANTHROPIC_API_KEY" \
    -H "anthropic-version: 2026-10-21" \
    -H "anthropic-beta: agent-memory-2026-07-22"
  ```

  ```bash CLI
  ant beta:memory-stores:memories list \
    --memory-store-id "$store_id" \
    --path-prefix "/"
  ```

  ```python Python
  page = client.beta.memory_stores.memories.list(
      store.id,
      path_prefix="/",
  )
  for item in page.data:
      print(item.type, item.path)
  ```

  ```typescript TypeScript
  const page = await client.beta.memoryStores.memories.list(store.id, {
    path_prefix: "/"
  });
  for (const item of page.data) {
    console.log(item.type, item.path);
  }
  ```

  ```csharp C#
  var page = await client.Beta.MemoryStores.Memories.List(store.ID, new()
  {
      PathPrefix = "/",
  });
  await foreach (var item in page.Paginate())
  {
      var line = item.Match(
          memoryItem => $"memory  {memoryItem.Path}",
          prefixItem => $"memory_prefix  {prefixItem.Path}");
      Console.WriteLine(line);
  }
  ```

  ```go Go
  page, err := client.Beta.MemoryStores.Memories.List(ctx, store.ID, anthropic.BetaMemoryStoreMemoryListParams{
  	PathPrefix: anthropic.String("/"),
  })
  if err != nil {
  	panic(err)
  }
  for _, item := range page.Data {
  	fmt.Println(item.Type, item.Path)
  }
  ```

  ```java Java
  var page = client.beta().memoryStores().memories().list(
      store.id(),
      MemoryListParams.builder()
          .pathPrefix("/")
          .build()
  );
  for (var item : page.data()) {
      item.memory().ifPresent(memoryItem -> IO.println("memory  " + memoryItem.path()));
      item.memoryPrefix().ifPresent(prefixItem -> IO.println("memory_prefix  " + prefixItem.path()));
  }
  ```

  ```php PHP
  $page = $client->beta->memoryStores->memories->list(
      $store->id,
      pathPrefix: '/',
  );
  foreach ($page->data as $item) {
      echo "{$item->type}  {$item->path}\n";
  }
  ```

  ```ruby Ruby
  page = client.beta.memory_stores.memories.list(
    store.id,
    path_prefix: "/"
  )
  page.data.each do |entry|
    puts "#{entry.type}  #{entry.path}"
  end
  ```

  ```rust Rust
  let memories = client.beta().memory_stores().memories();
  let params = MemoryListParams::new(&store.id).path_prefix("/");
  let page = memories.list(params).await?;
  for item in page.data {
      println!("{} {}", item.kind(), item.path().unwrap_or_default());
  }
  ```
</CodeGroup>

See the [List memories](https://platform.claude.com/docs/en/api/beta/memory_stores/memories/list) reference for full parameters and response schema.
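
To see how `path_prefix` and `depth` interact, here is a local model of the filtering rules. `preview_list` is a hypothetical function, not an SDK call. It assumes that with `depth=1`, subdirectories come back as `memory_prefix` entries ending in `/`, and it sorts alphabetically, which may differ from the server-defined order.

```python
def preview_list(paths: list, path_prefix: str = "/", depth: int = 0) -> list:
    """Hypothetical local model of list filtering; returns (type, path) pairs."""
    if not path_prefix.endswith("/"):
        raise ValueError("path_prefix must end with '/'")
    if depth not in (0, 1):
        raise ValueError("depth must be 0 or 1")
    items = set()
    for path in paths:
        # The trailing slash makes this a whole-segment match.
        if not path.startswith(path_prefix):
            continue
        rest = path[len(path_prefix):]
        if depth == 1 and "/" in rest:
            # Assumption: a nested memory collapses into one entry for its subdirectory.
            items.add(("memory_prefix", path_prefix + rest.split("/", 1)[0] + "/"))
        else:
            items.add(("memory", path))
    return sorted(items)


paths = ["/notes/todo.md", "/notes/2026/q1.md", "/notes-archive/todo.md"]
print(preview_list(paths, "/notes/"))
# [('memory', '/notes/2026/q1.md'), ('memory', '/notes/todo.md')]
print(preview_list(paths, "/notes/", depth=1))
# [('memory', '/notes/todo.md'), ('memory_prefix', '/notes/2026/')]
```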

### Read a memory

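Retrieving an individual memory by ID returns its full content. The SDK examples use the memory object from [Create a memory](https://platform.claude.com/docs/en/managed-agents/memory#create-a-memory); the cURL and CLI examples read its ID from the `$mem_id` shell variable.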

<CodeGroup>
  ```bash cURL
  curl -s "https://api.anthropic.com/v1/memory_stores/$store_id/memories/$mem_id" \
    -H "x-api-key: $ANTHROPIC_API_KEY" \
    -H "anthropic-version: 2026-10-21" \
    -H "anthropic-beta: agent-memory-2026-07-22"
  ```

  ```bash CLI
  ant beta:memory-stores:memories retrieve \
    --memory-store-id "$store_id" \
    --memory-id "$mem_id"
  ```

  ```python Python
  retrieved = client.beta.memory_stores.memories.retrieve(
      mem.id,
      memory_store_id=store.id,
  )
  print(retrieved.content)
  ```

  ```typescript TypeScript
  const retrieved = await client.beta.memoryStores.memories.retrieve(mem.id, {
    memory_store_id: store.id
  });
  console.log(retrieved.content);
  ```

  ```csharp C#
  var retrieved = await client.Beta.MemoryStores.Memories.Retrieve(mem.ID, new()
  {
      MemoryStoreID = store.ID,
  });
  Console.WriteLine(retrieved.Content);
  ```

  ```go Go
  retrieved, err := client.Beta.MemoryStores.Memories.Get(ctx, mem.ID, anthropic.BetaMemoryStoreMemoryGetParams{
  	MemoryStoreID: store.ID,
  })
  if err != nil {
  	panic(err)
  }
  fmt.Println(retrieved.Content)
  ```

  ```java Java
  var retrieved = client.beta().memoryStores().memories().retrieve(
      mem.id(),
      MemoryRetrieveParams.builder()
          .memoryStoreId(store.id())
          .build()
  );
  IO.println(retrieved.content().orElseThrow());
  ```

  ```php PHP
  $retrieved = $client->beta->memoryStores->memories->retrieve($mem->id, memoryStoreID: $store->id);
  echo "{$retrieved->content}\n";
  ```

  ```ruby Ruby
  retrieved = client.beta.memory_stores.memories.retrieve(
    mem.id,
    memory_store_id: store.id
  )
  puts retrieved.content
  ```

  ```rust Rust
  let memories = client.beta().memory_stores().memories();
  let params = MemoryRetrieveParams::builder()
      .memory_store_id(&store.id)
      .memory_id(&memory.id)
      .build();
  let retrieved = memories.retrieve(params).await?;
  println!("{}", retrieved.content.unwrap_or_default());
  ```
</CodeGroup>

See the [Retrieve a memory](https://platform.claude.com/docs/en/api/beta/memory_stores/memories/retrieve) reference for full parameters and response schema.

### Create a memory

`POST /v1/memory_stores/{memory_store_id}/memories` creates a memory at a given `path` (csharp, go: `Path`). Create does not overwrite; to [update an existing memory](https://platform.claude.com/docs/en/managed-agents/memory#update-a-memory), use `POST /v1/memory_stores/{memory_store_id}/memories/{memory_id}`. The create call in each client is:

* **Python, Ruby:** `client.beta.memory_stores.memories.create()`
* **TypeScript:** `client.beta.memoryStores.memories.create()`
* **C#:** `client.Beta.MemoryStores.Memories.Create()`
* **Go:** `client.Beta.MemoryStores.Memories.New()`
* **Java:** `client.beta().memoryStores().memories().create()`
* **PHP:** `$client->beta->memoryStores->memories->create()`
* **Rust:** `client.beta().memory_stores().memories().create()`
* **CLI:** `ant beta:memory-stores:memories create`

<CodeGroup>
  ```bash cURL
  curl -s "https://api.anthropic.com/v1/memory_stores/$store_id/memories" \
    -H "x-api-key: $ANTHROPIC_API_KEY" \
    -H "anthropic-version: 2026-10-21" \
    -H "anthropic-beta: agent-memory-2026-07-22" \
    -H "content-type: application/json" \
    -d '{
      "path": "/preferences/formatting.md",
      "content": "Always use tabs, not spaces."
    }'
  ```

  ```bash CLI
  ant beta:memory-stores:memories create \
    --memory-store-id "$store_id" \
    --path "/preferences/formatting.md" \
    --content "Always use tabs, not spaces."
  ```

  ```python Python
  mem = client.beta.memory_stores.memories.create(
      store.id,
      path="/preferences/formatting.md",
      content="Always use tabs, not spaces.",
  )
  ```

  ```typescript TypeScript
  const mem = await client.beta.memoryStores.memories.create(store.id, {
    path: "/preferences/formatting.md",
    content: "Always use tabs, not spaces."
  });
  ```

  ```csharp C#
  var mem = await client.Beta.MemoryStores.Memories.Create(store.ID, new()
  {
      Path = "/preferences/formatting.md",
      Content = "Always use tabs, not spaces.",
  });
  ```

  ```go Go
  mem, err := client.Beta.MemoryStores.Memories.New(ctx, store.ID, anthropic.BetaMemoryStoreMemoryNewParams{
  	Path:    "/preferences/formatting.md",
  	Content: anthropic.String("Always use tabs, not spaces."),
  })
  if err != nil {
  	panic(err)
  }
  ```

  ```java Java
  var mem = client.beta().memoryStores().memories().create(
      store.id(),
      MemoryCreateParams.builder()
          .path("/preferences/formatting.md")
          .content("Always use tabs, not spaces.")
          .build()
  );
  ```

  ```php PHP
  $mem = $client->beta->memoryStores->memories->create(
      $store->id,
      path: '/preferences/formatting.md',
      content: 'Always use tabs, not spaces.',
  );
  ```

  ```ruby Ruby
  mem = client.beta.memory_stores.memories.create(
    store.id,
    path: "/preferences/formatting.md",
    content: "Always use tabs, not spaces."
  )
  ```

  ```rust Rust
  let memories = client.beta().memory_stores().memories();
  let params = MemoryCreateParams::builder()
      .memory_store_id(&store.id)
      .path("/preferences/formatting.md")
      .content("Always use tabs, not spaces.")
      .build();
  let memory = memories.create(params).await?;
  ```
</CodeGroup>

See the [Create a memory](https://platform.claude.com/docs/en/api/beta/memory_stores/memories/create) reference for full parameters and response schema.
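
Because create does not overwrite, writing to a path that may already exist takes a lookup first. This is a minimal create-or-update sketch: `upsert_memory` and `FakeMemories` are hypothetical, and it assumes listed memories expose an `id` and that the Python `list` call accepts `depth` as a keyword argument.

```python
from types import SimpleNamespace


def upsert_memory(memories, store_id: str, path: str, content: str):
    """Hypothetical helper: update the memory at `path` if it exists, otherwise create it."""
    parent = path.rsplit("/", 1)[0] + "/"
    # Only the first page is checked; paginate if the directory is large.
    page = memories.list(store_id, path_prefix=parent, depth=1)
    for item in page.data:
        # Assumption: items of type "memory" carry an `id`.
        if item.type == "memory" and item.path == path:
            return memories.update(item.id, memory_store_id=store_id, content=content)
    return memories.create(store_id, path=path, content=content)


class FakeMemories:
    """Hypothetical in-memory stand-in so the sketch runs offline; it ignores `depth`."""

    def __init__(self):
        self.items = {}

    def list(self, store_id, path_prefix, depth):
        matches = [m for m in self.items.values() if m.path.startswith(path_prefix)]
        return SimpleNamespace(data=matches)

    def create(self, store_id, path, content):
        mem = SimpleNamespace(type="memory", id=f"fake_{len(self.items)}", path=path, content=content)
        self.items[mem.id] = mem
        return mem

    def update(self, memory_id, memory_store_id, content):
        self.items[memory_id].content = content
        return self.items[memory_id]


fake = FakeMemories()
upsert_memory(fake, "memstore_example", "/preferences/formatting.md", "Use tabs.")
result = upsert_memory(fake, "memstore_example", "/preferences/formatting.md", "Use spaces.")
print(len(fake.items), result.content)  # 1 Use spaces.
```

Against the API, pass `client.beta.memory_stores.memories` in place of `fake`. The lookup and the write are separate requests, so add a `content_sha256` precondition to the update if other sessions might write to the same path.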

### Update a memory

`POST /v1/memory_stores/{memory_store_id}/memories/{memory_id}` modifies an existing memory by ID. You can change its `content` (csharp, go: `Content`), rename it by changing its `path` (csharp, go: `Path`), or both. The update call in each client is:

* **Python, Ruby:** `client.beta.memory_stores.memories.update()`
* **TypeScript:** `client.beta.memoryStores.memories.update()`
* **C#, Go:** `client.Beta.MemoryStores.Memories.Update()`
* **Java:** `client.beta().memoryStores().memories().update()`
* **PHP:** `$client->beta->memoryStores->memories->update()`
* **Rust:** `client.beta().memory_stores().memories().update()`
* **CLI:** `ant beta:memory-stores:memories update`

The following example renames a memory to an archive path:

<CodeGroup>
  ```bash cURL
  curl -s -X POST "https://api.anthropic.com/v1/memory_stores/$store_id/memories/$mem_id" \
    -H "x-api-key: $ANTHROPIC_API_KEY" \
    -H "anthropic-version: 2026-10-21" \
    -H "anthropic-beta: agent-memory-2026-07-22" \
    -H "content-type: application/json" \
    -d '{"path": "/archive/2026_q1_formatting.md"}'
  ```

  ```bash CLI
  ant beta:memory-stores:memories update \
    --memory-store-id "$store_id" \
    --memory-id "$mem_id" \
    --path "/archive/2026_q1_formatting.md"
  ```

  ```python Python
  client.beta.memory_stores.memories.update(
      mem.id,
      memory_store_id=store.id,
      path="/archive/2026_q1_formatting.md",
  )
  ```

  ```typescript TypeScript
  await client.beta.memoryStores.memories.update(mem.id, {
    memory_store_id: store.id,
    path: "/archive/2026_q1_formatting.md"
  });
  ```

  ```csharp C#
  await client.Beta.MemoryStores.Memories.Update(mem.ID, new()
  {
      MemoryStoreID = store.ID,
      Path = "/archive/2026_q1_formatting.md",
  });
  ```

  ```go Go
  _, err = client.Beta.MemoryStores.Memories.Update(ctx, mem.ID, anthropic.BetaMemoryStoreMemoryUpdateParams{
  	MemoryStoreID: store.ID,
  	Path:          anthropic.String("/archive/2026_q1_formatting.md"),
  })
  if err != nil {
  	panic(err)
  }
  ```

  ```java Java
  client.beta().memoryStores().memories().update(
      mem.id(),
      MemoryUpdateParams.builder()
          .memoryStoreId(store.id())
          .path("/archive/2026_q1_formatting.md")
          .build()
  );
  ```

  ```php PHP
  $client->beta->memoryStores->memories->update(
      $mem->id,
      memoryStoreID: $store->id,
      path: '/archive/2026_q1_formatting.md',
  );
  ```

  ```ruby Ruby
  client.beta.memory_stores.memories.update(
    mem.id,
    memory_store_id: store.id,
    path: "/archive/2026_q1_formatting.md"
  )
  ```

  ```rust Rust
  let memories = client.beta().memory_stores().memories();
  let params = MemoryUpdateParams::builder()
      .memory_store_id(&store.id)
      .memory_id(&memory.id)
      .path("/archive/2026_q1_formatting.md")
      .build();
  memories.update(params).await?;
  ```
</CodeGroup>

See the [Update a memory](https://platform.claude.com/docs/en/api/beta/memory_stores/memories/update) reference for full parameters and response schema.

#### Safe content edits (optimistic concurrency)

To avoid overwriting a concurrent write, pass a `content_sha256` precondition. The update applies only if the hash of the stored content still matches the hash you read earlier. On a mismatch, re-read the memory, reapply your change to the fresh content, and retry.

<CodeGroup>
  ```bash cURL
  curl -s -X POST "https://api.anthropic.com/v1/memory_stores/$store_id/memories/$mem_id" \
    -H "x-api-key: $ANTHROPIC_API_KEY" \
    -H "anthropic-version: 2026-10-21" \
    -H "anthropic-beta: agent-memory-2026-07-22" \
    -H "content-type: application/json" \
    -d '{
      "content": "CORRECTED: Always use 2-space indentation.",
      "precondition": {"type": "content_sha256", "content_sha256": "'"$mem_sha"'"}
    }'
  ```

  ```bash CLI
  ant beta:memory-stores:memories update \
    --memory-store-id "$store_id" \
    --memory-id "$mem_id" \
    --content "CORRECTED: Always use 2-space indentation." \
    --precondition "{type: content_sha256, content_sha256: $mem_sha}"
  ```

  ```python Python
  client.beta.memory_stores.memories.update(
      memory_id=mem.id,
      memory_store_id=store.id,
      content="CORRECTED: Always use 2-space indentation.",
      precondition={"type": "content_sha256", "content_sha256": mem.content_sha256},
  )
  ```

  ```typescript TypeScript
  await client.beta.memoryStores.memories.update(mem.id, {
    memory_store_id: store.id,
    content: "CORRECTED: Always use 2-space indentation.",
    precondition: { type: "content_sha256", content_sha256: mem.content_sha256 }
  });
  ```

  ```csharp C#
  await client.Beta.MemoryStores.Memories.Update(mem.ID, new()
  {
      MemoryStoreID = store.ID,
      Content = "CORRECTED: Always use 2-space indentation.",
      Precondition = new BetaManagedAgentsPrecondition { ContentSha256 = mem.ContentSha256 },
  });
  ```

  ```go Go
  _, err = client.Beta.MemoryStores.Memories.Update(ctx, mem.ID, anthropic.BetaMemoryStoreMemoryUpdateParams{
  	MemoryStoreID: store.ID,
  	Content:       anthropic.String("CORRECTED: Always use 2-space indentation."),
  	Precondition: anthropic.BetaManagedAgentsPreconditionParam{
  		ContentSha256: anthropic.String(mem.ContentSha256),
  	},
  })
  if err != nil {
  	panic(err)
  }
  ```

  ```java Java
  client.beta().memoryStores().memories().update(
      mem.id(),
      MemoryUpdateParams.builder()
          .memoryStoreId(store.id())
          .content("CORRECTED: Always use 2-space indentation.")
          .precondition(
              BetaManagedAgentsPrecondition.builder()
                  .contentSha256(mem.contentSha256())
                  .build()
          )
          .build()
  );
  ```

  ```php PHP
  $client->beta->memoryStores->memories->update(
      $mem->id,
      memoryStoreID: $store->id,
      content: 'CORRECTED: Always use 2-space indentation.',
      precondition: ['type' => 'content_sha256', 'content_sha256' => $mem->contentSha256],
  );
  ```

  ```ruby Ruby
  client.beta.memory_stores.memories.update(
    mem.id,
    memory_store_id: store.id,
    content: "CORRECTED: Always use 2-space indentation.",
    precondition: {type: "content_sha256", content_sha256: mem.content_sha256}
  )
  ```

  ```rust Rust
  let memories = client.beta().memory_stores().memories();
  let precondition = BetaManagedAgentsPrecondition::content_sha256(&memory.content_sha256);
  let params = MemoryUpdateParams::builder()
      .memory_store_id(&store.id)
      .memory_id(&memory.id)
      .content("CORRECTED: Always use 2-space indentation.")
      .precondition(precondition)
      .build();
  memories.update(params).await?;
  ```
</CodeGroup>
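
The re-read-and-retry loop might look like the following minimal sketch. It assumes that `retrieve()` takes the same arguments as `delete()` and that `content_sha256` is the hex SHA-256 of the UTF-8 content. `edit_with_retry`, `PreconditionFailed`, `FakeMemories`, and the IDs are hypothetical names. In real code, pass `client.beta.memory_stores.memories` and catch whichever error your SDK raises for a failed precondition.

```python
import hashlib
from types import SimpleNamespace


class PreconditionFailed(Exception):
    """Hypothetical stand-in for the error raised on a hash mismatch."""


def edit_with_retry(memories, store_id, memory_id, transform, max_attempts=3):
    """Apply transform to the latest content, retrying after concurrent writes."""
    for _ in range(max_attempts):
        # Assumption: retrieve() takes the same arguments as delete().
        current = memories.retrieve(memory_id, memory_store_id=store_id)
        try:
            return memories.update(
                memory_id,
                memory_store_id=store_id,
                content=transform(current.content),
                precondition={
                    "type": "content_sha256",
                    "content_sha256": current.content_sha256,
                },
            )
        except PreconditionFailed:
            continue  # Another writer got there first; re-read and recompute.
    raise RuntimeError(f"gave up after {max_attempts} conflicting writes")


class FakeMemories:
    """Hypothetical in-memory stand-in that simulates one concurrent write."""

    def __init__(self, content):
        self.content = content
        self.raced = False

    def _sha(self):
        # Assumption: the hash is the hex SHA-256 of the UTF-8 content.
        return hashlib.sha256(self.content.encode("utf-8")).hexdigest()

    def retrieve(self, memory_id, memory_store_id):
        return SimpleNamespace(content=self.content, content_sha256=self._sha())

    def update(self, memory_id, memory_store_id, content, precondition):
        if not self.raced:
            # Simulate another session writing between our read and our write.
            self.raced = True
            self.content += "\nUse LF line endings."
        if precondition["content_sha256"] != self._sha():
            raise PreconditionFailed()
        self.content = content
        return self.retrieve(memory_id, memory_store_id)


memories = FakeMemories("Use tabs.")
result = edit_with_retry(
    memories, "store-1", "mem-1",
    lambda text: text.replace("tabs", "2-space indentation"),
)
print(result.content)
```

Passing the edit as a function, rather than as a fixed string, lets each retry recompute the new content from the latest state, so the other writer’s change survives.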

### Delete a memory

<CodeGroup>
  ```bash cURL
  curl -s -X DELETE "https://api.anthropic.com/v1/memory_stores/$store_id/memories/$mem_id" \
    -H "x-api-key: $ANTHROPIC_API_KEY" \
    -H "anthropic-version: 2026-10-21" \
    -H "anthropic-beta: agent-memory-2026-07-22"
  ```

  ```bash CLI
  ant beta:memory-stores:memories delete \
    --memory-store-id "$store_id" \
    --memory-id "$mem_id"
  ```

  ```python Python
  client.beta.memory_stores.memories.delete(
      mem.id,
      memory_store_id=store.id,
  )
  ```

  ```typescript TypeScript
  await client.beta.memoryStores.memories.delete(mem.id, {
    memory_store_id: store.id
  });
  ```

  ```csharp C#
  await client.Beta.MemoryStores.Memories.Delete(mem.ID, new()
  {
      MemoryStoreID = store.ID,
  });
  ```

  ```go Go
  _, err = client.Beta.MemoryStores.Memories.Delete(ctx, mem.ID, anthropic.BetaMemoryStoreMemoryDeleteParams{
  	MemoryStoreID: store.ID,
  })
  if err != nil {
  	panic(err)
  }
  ```

  ```java Java
  client.beta().memoryStores().memories().delete(
      mem.id(),
      MemoryDeleteParams.builder()
          .memoryStoreId(store.id())
          .build()
  );
  ```

  ```php PHP
  $client->beta->memoryStores->memories->delete($mem->id, memoryStoreID: $store->id);
  ```

  ```ruby Ruby
  client.beta.memory_stores.memories.delete(
    mem.id,
    memory_store_id: store.id
  )
  ```

  ```rust Rust
  let memories = client.beta().memory_stores().memories();
  let params = MemoryDeleteParams::builder()
      .memory_store_id(&store.id)
      .memory_id(&memory.id)
      .build();
  memories.delete(params).await?;
  ```
</CodeGroup>

See the [Delete a memory](https://platform.claude.com/docs/en/api/beta/memory_stores/memories/delete) reference for full parameters and response schema.

## Audit memory changes

Every mutation to a memory creates an immutable **memory version** (`memver_...`). Use the version endpoints to audit who changed what and when, to inspect or restore a prior snapshot, and to redact sensitive content from history.

Versions belong to the store, not the individual memory. Deleting a memory doesn’t delete its versions, so the audit trail also covers deleted memories. Each version is kept for 30 days after it’s written, except that the recent versions of a live memory are always kept regardless of age. As a result, memories that change infrequently might retain history beyond 30 days.

A call to `GET /v1/memory_stores/{memory_store_id}/memories/{memory_id}` (python, ruby: `client.beta.memory_stores.memories.retrieve()`; typescript: `client.beta.memoryStores.memories.retrieve()`; go: `client.Beta.MemoryStores.Memories.Get()`; java: `client.beta().memoryStores().memories().retrieve()`; csharp: `client.Beta.MemoryStores.Memories.Retrieve()`; php: `$client->beta->memoryStores->memories->retrieve()`; cli: `ant beta:memory-stores:memories retrieve`; rust: `client.beta().memory_stores().memories().retrieve()`) always returns the latest version. The version endpoints give you the retained history.

There is no dedicated restore endpoint. To roll back, retrieve the version you want (it must still be retained) and write its `content` (csharp, go: `Content`) back:

* **If the memory still exists,** call `POST /v1/memory_stores/{memory_store_id}/memories/{memory_id}` (python, ruby: `client.beta.memory_stores.memories.update()`; typescript: `client.beta.memoryStores.memories.update()`; go, csharp: `client.Beta.MemoryStores.Memories.Update()`; java: `client.beta().memoryStores().memories().update()`; php: `$client->beta->memoryStores->memories->update()`; cli: `ant beta:memory-stores:memories update`; rust: `client.beta().memory_stores().memories().update()`).

* **If the parent memory has been deleted,** call `POST /v1/memory_stores/{memory_store_id}/memories` (python, ruby: `client.beta.memory_stores.memories.create()`; typescript: `client.beta.memoryStores.memories.create()`; go: `client.Beta.MemoryStores.Memories.New()`; java: `client.beta().memoryStores().memories().create()`; csharp: `client.Beta.MemoryStores.Memories.Create()`; php: `$client->beta->memoryStores->memories->create()`; cli: `ant beta:memory-stores:memories create`; rust: `client.beta().memory_stores().memories().create()`).
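
A rollback helper covering both cases could be sketched as follows. It assumes that a version exposes a `path` field, that `create()` accepts the store ID plus `path` and `content`, and that a redacted version returns `None` for `content`; check these against the API reference. `roll_back`, the `fake` object, the path, and the IDs are hypothetical. In real code, pass `client.beta.memory_stores` as `stores`.

```python
from types import SimpleNamespace


def roll_back(stores, store_id, memory_id, version_id, memory_deleted):
    """Write a retained version's content back as the latest version."""
    version = stores.memory_versions.retrieve(version_id, memory_store_id=store_id)
    if version.content is None:
        # Assumption: redacted versions come back without content.
        raise ValueError("version has no content to restore")
    if memory_deleted:
        # Assumption: versions expose `path`, and create() takes these arguments.
        return stores.memories.create(
            store_id, path=version.path, content=version.content
        )
    return stores.memories.update(
        memory_id, memory_store_id=store_id, content=version.content
    )


# Hypothetical stand-in that records which write call was made.
calls = []
fake = SimpleNamespace(
    memory_versions=SimpleNamespace(
        retrieve=lambda version_id, memory_store_id: SimpleNamespace(
            content="Use tabs.", path="/formatting.md"
        )
    ),
    memories=SimpleNamespace(
        update=lambda memory_id, **kw: calls.append(("update", kw["content"])),
        create=lambda store_id, **kw: calls.append(("create", kw["path"])),
    ),
)

roll_back(fake, "store-1", "mem-1", "memver_1", memory_deleted=False)
roll_back(fake, "store-1", "mem-1", "memver_1", memory_deleted=True)
print(calls)  # [('update', 'Use tabs.'), ('create', '/formatting.md')]
```

Because a rollback is an ordinary write, it creates a new version instead of erasing the ones in between.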

Past memory versions might be deleted after 30 days. To preserve memory history for longer, export versions through the API.
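
One possible export is to list every version in the store, retrieve each one for its full content, and write one JSON object per line. This sketch keeps only the `id`, `operation`, and `content` fields. `export_versions`, the `fake_versions` object, and the JSON Lines format are for illustration. In real code, pass `client.beta.memory_stores.memory_versions` and an open file.

```python
import io
import json
from types import SimpleNamespace


def export_versions(versions_api, store_id, out):
    """Write each retained version to `out` as JSON Lines; return the count."""
    count = 0
    # No memory_id filter, so this covers the whole store's history.
    for item in versions_api.list(store_id):
        # Retrieving an individual version returns the full content body.
        full = versions_api.retrieve(item.id, memory_store_id=store_id)
        record = {
            "id": item.id,
            "operation": str(item.operation),
            "content": full.content,
        }
        out.write(json.dumps(record) + "\n")
        count += 1
    return count


# Hypothetical stand-in data.
contents = {"memver_2": "Use 2 spaces.", "memver_1": "Use tabs."}
fake_versions = SimpleNamespace(
    list=lambda store_id: [
        SimpleNamespace(id="memver_2", operation="modified"),
        SimpleNamespace(id="memver_1", operation="created"),
    ],
    retrieve=lambda version_id, memory_store_id: SimpleNamespace(
        content=contents[version_id]
    ),
)

buffer = io.StringIO()
exported = export_versions(fake_versions, "store-1", buffer)
print(exported)  # 2
```

Redacting a version later doesn’t touch copies you’ve already exported, so scrub those separately.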

### List versions

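List version history for a store, newest first. The example filters to a single memory’s history. The SDK examples also save the ID of the second entry (the version before the newest) for the retrieve and redact examples, so they require a memory with at least two versions: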

<CodeGroup>
  ```bash cURL
  curl -s "https://api.anthropic.com/v1/memory_stores/$store_id/memory_versions?memory_id=$mem_id" \
    -H "x-api-key: $ANTHROPIC_API_KEY" \
    -H "anthropic-version: 2026-10-21" \
    -H "anthropic-beta: agent-memory-2026-07-22"
  ```

  ```bash CLI
  ant beta:memory-stores:memory-versions list \
    --memory-store-id "$store_id" \
    --memory-id "$mem_id" \
    --format json
  ```

  ```python Python
  versions = client.beta.memory_stores.memory_versions.list(
      store.id,
      memory_id=mem.id,
  )
  for version in versions:
      print(f"{version.id}: {version.operation}")

  version_id = versions.data[1].id
  ```

  ```typescript TypeScript
  const versions = await client.beta.memoryStores.memoryVersions.list(store.id, {
    memory_id: mem.id
  });
  for await (const memoryVersion of versions) {
    console.log(`${memoryVersion.id}: ${memoryVersion.operation}`);
  }

  const versionId = versions.data[1].id;
  ```

  ```csharp C#
  var versions = await client.Beta.MemoryStores.MemoryVersions.List(store.ID, new()
  {
      MemoryID = mem.ID,
  });
  var versionIds = new List<string>();
  await foreach (var memoryVersion in versions.Paginate())
  {
      Console.WriteLine($"{memoryVersion.ID}: {memoryVersion.Operation.Raw()}");
      versionIds.Add(memoryVersion.ID);
  }

  var versionId = versionIds[1];
  ```

  ```go Go
  versions := client.Beta.MemoryStores.MemoryVersions.ListAutoPaging(ctx, store.ID, anthropic.BetaMemoryStoreMemoryVersionListParams{
  	MemoryID: anthropic.String(mem.ID),
  })
  for versions.Next() {
  	memoryVersion := versions.Current()
  	fmt.Printf("%s: %s\n", memoryVersion.ID, memoryVersion.Operation)
  }
  if err := versions.Err(); err != nil {
  	panic(err)
  }

  vpage, err := client.Beta.MemoryStores.MemoryVersions.List(ctx, store.ID, anthropic.BetaMemoryStoreMemoryVersionListParams{
  	MemoryID: anthropic.String(mem.ID),
  })
  if err != nil {
  	panic(err)
  }
  versionID := vpage.Data[1].ID
  ```

  ```java Java
  var versions = client.beta().memoryStores().memoryVersions().list(
      store.id(),
      MemoryVersionListParams.builder()
          .memoryId(mem.id())
          .build()
  );
  for (var memoryVersion : versions.autoPager()) {
      IO.println(memoryVersion.id() + ": " + memoryVersion.operation());
  }

  var versionId = versions.data().get(1).id();
  ```

  ```php PHP
  $versions = $client->beta->memoryStores->memoryVersions->list(
      $store->id,
      memoryID: $mem->id,
  );
  foreach ($versions->pagingEachItem() as $memoryVersion) {
      echo "{$memoryVersion->id}: {$memoryVersion->operation}\n";
  }

  $versionId = $versions->data[1]->id;
  ```

  ```ruby Ruby
  versions = client.beta.memory_stores.memory_versions.list(
    store.id,
    memory_id: mem.id
  )
  versions.auto_paging_each do |version|
    puts "#{version.id}: #{version.operation}"
  end

  version_id = versions.data[1].id
  ```

  ```rust Rust
  let memory_versions = client.beta().memory_stores().memory_versions();
  let params = MemoryVersionListParams::new(&store.id).memory_id(&memory.id);
  let mut versions = memory_versions.list(params).auto_pager();
  let mut version_ids = Vec::new();
  while let Some(version) = versions.try_next().await? {
      println!("{}: {}", version.id, version.operation);
      version_ids.push(version.id);
  }

  let version_id = &version_ids[1];
  ```
</CodeGroup>

See the [List memory versions](https://platform.claude.com/docs/en/api/beta/memory_stores/memory_versions/list) reference for full parameters and response schema.
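
Indexing the second entry fails when a memory has only one retained version. A small guard, sketched here with the hypothetical helper `previous_version_id`, relies only on the newest-first ordering and accepts any iterable of versions, such as the result of `list()` filtered to one memory.

```python
from itertools import islice
from types import SimpleNamespace


def previous_version_id(versions):
    """Hypothetical helper: return the ID before the newest, or None if absent."""
    # Newest first: index 0 is the latest version, index 1 is the one before it.
    second = next(islice(versions, 1, 2), None)
    return second.id if second is not None else None


# Placeholder version objects.
two = [SimpleNamespace(id="memver_2"), SimpleNamespace(id="memver_1")]
one = [SimpleNamespace(id="memver_1")]
print(previous_version_id(two))  # memver_1
print(previous_version_id(one))  # None
```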

### Retrieve a version

Fetching an individual version returns the same fields as the list response plus the full `content` (csharp, go: `Content`) body.

<CodeGroup>
  ```bash cURL
  curl -s "https://api.anthropic.com/v1/memory_stores/$store_id/memory_versions/$version_id" \
    -H "x-api-key: $ANTHROPIC_API_KEY" \
    -H "anthropic-version: 2026-10-21" \
    -H "anthropic-beta: agent-memory-2026-07-22"
  ```

  ```bash CLI
  ant beta:memory-stores:memory-versions retrieve \
    --memory-store-id "$store_id" \
    --memory-version-id "$version_id"
  ```

  ```python Python
  version = client.beta.memory_stores.memory_versions.retrieve(
      version_id,
      memory_store_id=store.id,
  )
  print(version.content)
  ```

  ```typescript TypeScript
  const version = await client.beta.memoryStores.memoryVersions.retrieve(versionId, {
    memory_store_id: store.id
  });
  console.log(version.content);
  ```

  ```csharp C#
  var version = await client.Beta.MemoryStores.MemoryVersions.Retrieve(versionId, new()
  {
      MemoryStoreID = store.ID,
  });
  Console.WriteLine(version.Content);
  ```

  ```go Go
  version, err := client.Beta.MemoryStores.MemoryVersions.Get(ctx, versionID, anthropic.BetaMemoryStoreMemoryVersionGetParams{
  	MemoryStoreID: store.ID,
  })
  if err != nil {
  	panic(err)
  }
  fmt.Println(version.Content)
  ```

  ```java Java
  var version = client.beta().memoryStores().memoryVersions().retrieve(
      versionId,
      MemoryVersionRetrieveParams.builder()
          .memoryStoreId(store.id())
          .build()
  );
  IO.println(version.content().orElseThrow());
  ```

  ```php PHP
  $version = $client->beta->memoryStores->memoryVersions->retrieve(
      $versionId,
      memoryStoreID: $store->id,
  );
  echo "{$version->content}\n";
  ```

  ```ruby Ruby
  version = client.beta.memory_stores.memory_versions.retrieve(
    version_id,
    memory_store_id: store.id
  )
  puts version.content
  ```

  ```rust Rust
  let memory_versions = client.beta().memory_stores().memory_versions();
  let params = MemoryVersionRetrieveParams::builder()
      .memory_store_id(&store.id)
      .memory_version_id(version_id)
      .build();
  let version = memory_versions.retrieve(params).await?;
  println!("{}", version.content.unwrap_or_default());
  ```
</CodeGroup>

See the [Retrieve a memory version](https://platform.claude.com/docs/en/api/beta/memory_stores/memory_versions/retrieve) reference for full parameters and response schema.

### Redact a version

Redacting removes the content of a historical version while preserving the audit trail (who did what, and when). Use it for compliance workflows such as removing leaked secrets or PII, or fulfilling user deletion requests.

A version that is the current head of a live memory cannot be redacted. Write a new version first (or delete the memory), then redact the old one.

<CodeGroup>
  ```bash cURL
  curl -s -X POST "https://api.anthropic.com/v1/memory_stores/$store_id/memory_versions/$version_id/redact" \
    -H "x-api-key: $ANTHROPIC_API_KEY" \
    -H "anthropic-version: 2026-10-21" \
    -H "anthropic-beta: agent-memory-2026-07-22" \
    -H "content-type: application/json" \
    -d '{}'
  ```

  ```bash CLI
  ant beta:memory-stores:memory-versions redact \
    --memory-store-id "$store_id" \
    --memory-version-id "$version_id"
  ```

  ```python Python
  client.beta.memory_stores.memory_versions.redact(
      version_id,
      memory_store_id=store.id,
  )
  ```

  ```typescript TypeScript
  await client.beta.memoryStores.memoryVersions.redact(versionId, {
    memory_store_id: store.id
  });
  ```

  ```csharp C#
  await client.Beta.MemoryStores.MemoryVersions.Redact(versionId, new()
  {
      MemoryStoreID = store.ID,
  });
  ```

  ```go Go
  _, err = client.Beta.MemoryStores.MemoryVersions.Redact(ctx, versionID, anthropic.BetaMemoryStoreMemoryVersionRedactParams{
  	MemoryStoreID: store.ID,
  })
  if err != nil {
  	panic(err)
  }
  ```

  ```java Java
  client.beta().memoryStores().memoryVersions().redact(
      versionId,
      MemoryVersionRedactParams.builder()
          .memoryStoreId(store.id())
          .build()
  );
  ```

  ```php PHP
  $client->beta->memoryStores->memoryVersions->redact(
      $versionId,
      memoryStoreID: $store->id,
  );
  ```

  ```ruby Ruby
  client.beta.memory_stores.memory_versions.redact(
    version_id,
    memory_store_id: store.id
  )
  ```

  ```rust Rust
  let memory_versions = client.beta().memory_stores().memory_versions();
  let params = MemoryVersionRedactParams::builder()
      .memory_store_id(&store.id)
      .memory_version_id(version_id)
      .build();
  memory_versions.redact(params).await?;
  ```
</CodeGroup>

See the [Redact a memory version](https://platform.claude.com/docs/en/api/beta/memory_stores/memory_versions/redact) reference for full parameters and response schema.
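
Putting the head-version rule into practice, removing a leaked secret might take two steps: write a clean version, then redact every older version that still contains the secret. This sketch assumes that `memories.retrieve()` takes the same arguments as `delete()` and that a redacted version returns `None` for `content`. `scrub_secret`, the `[removed]` placeholder, the fake classes, and the IDs are hypothetical. In real code, pass `client.beta.memory_stores` as `stores`.

```python
from types import SimpleNamespace


def scrub_secret(stores, store_id, memory_id, secret):
    """Remove `secret` from a live memory and redact older versions holding it."""
    # Assumption: retrieve() takes the same arguments as delete().
    current = stores.memories.retrieve(memory_id, memory_store_id=store_id)
    if secret in current.content:
        # The head can't be redacted, so write a clean version on top of it.
        stores.memories.update(
            memory_id,
            memory_store_id=store_id,
            content=current.content.replace(secret, "[removed]"),
        )
    redacted = []
    versions = list(stores.memory_versions.list(store_id, memory_id=memory_id))
    for item in versions[1:]:  # Newest first, so skip the head at index 0.
        full = stores.memory_versions.retrieve(item.id, memory_store_id=store_id)
        # Assumption: already-redacted versions have no content.
        if full.content and secret in full.content:
            stores.memory_versions.redact(item.id, memory_store_id=store_id)
            redacted.append(item.id)
    return redacted


# Hypothetical in-memory history, newest first.
history = [
    SimpleNamespace(id="memver_2", content="token=abc123, use tabs"),
    SimpleNamespace(id="memver_1", content="token=abc123"),
]


class FakeMemories:
    def retrieve(self, memory_id, memory_store_id):
        return history[0]

    def update(self, memory_id, memory_store_id, content):
        new_id = f"memver_{len(history) + 1}"
        history.insert(0, SimpleNamespace(id=new_id, content=content))


class FakeVersions:
    def list(self, store_id, memory_id):
        return history[:]

    def retrieve(self, version_id, memory_store_id):
        return next(v for v in history if v.id == version_id)

    def redact(self, version_id, memory_store_id):
        if version_id == history[0].id:
            raise ValueError("cannot redact the head of a live memory")
        self.retrieve(version_id, memory_store_id).content = None


fake = SimpleNamespace(memories=FakeMemories(), memory_versions=FakeVersions())
redacted_ids = scrub_secret(fake, "store-1", "mem-1", "abc123")
print(redacted_ids)  # ['memver_2', 'memver_1']
```

If other sessions can write to the memory, consider adding a `content_sha256` precondition to the `update()` call so the cleanup doesn’t overwrite their changes.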

## Manage memory stores

In addition to [`create`](https://platform.claude.com/docs/en/api/beta/memory_stores/create), memory stores support [`retrieve`](https://platform.claude.com/docs/en/api/beta/memory_stores/retrieve), [`update`](https://platform.claude.com/docs/en/api/beta/memory_stores/update), [`list`](https://platform.claude.com/docs/en/api/beta/memory_stores/list), [`archive`](https://platform.claude.com/docs/en/api/beta/memory_stores/archive), and [`delete`](https://platform.claude.com/docs/en/api/beta/memory_stores/delete).

### List stores

List stores in the workspace. Archived stores are excluded by default; set `include_archived` (java, php: `includeArchived`; csharp, go: `IncludeArchived`) to `true` to include them.

<CodeGroup>
  ```bash cURL
  curl -s "https://api.anthropic.com/v1/memory_stores?include_archived=true" \
    -H "x-api-key: $ANTHROPIC_API_KEY" \
    -H "anthropic-version: 2026-10-21" \
    -H "anthropic-beta: agent-memory-2026-07-22"
  ```

  ```bash CLI
  ant beta:memory-stores list --include-archived
  ```

  ```python Python
  for memory_store in client.beta.memory_stores.list(include_archived=True):
      print(memory_store.id, memory_store.name, memory_store.archived_at)
  ```

  ```typescript TypeScript
  for await (const memoryStore of client.beta.memoryStores.list({ include_archived: true })) {
    console.log(memoryStore.id, memoryStore.name, memoryStore.archived_at);
  }
  ```

  ```csharp C#
  var stores = await client.Beta.MemoryStores.List(new() { IncludeArchived = true });
  await foreach (var memoryStore in stores.Paginate())
  {
      Console.WriteLine($"{memoryStore.ID} {memoryStore.Name} {memoryStore.ArchivedAt}");
  }
  ```

  ```go Go
  stores := client.Beta.MemoryStores.ListAutoPaging(ctx, anthropic.BetaMemoryStoreListParams{
  	IncludeArchived: anthropic.Bool(true),
  })
  for stores.Next() {
  	memoryStore := stores.Current()
  	fmt.Println(memoryStore.ID, memoryStore.Name, memoryStore.ArchivedAt)
  }
  if err := stores.Err(); err != nil {
  	panic(err)
  }
  ```

  ```java Java
  for (var memoryStore : client.beta().memoryStores().list(
      MemoryStoreListParams.builder()
          .includeArchived(true)
          .build()
  ).autoPager()) {
      IO.println(memoryStore.id() + " " + memoryStore.name() + " " + memoryStore.archivedAt());
  }
  ```

  ```php PHP
  foreach ($client->beta->memoryStores->list(includeArchived: true)->pagingEachItem() as $memoryStore) {
      // archivedAt is only set on archived stores.
      $archivedAt = isset($memoryStore->archivedAt) ? $memoryStore->archivedAt->format(DATE_ATOM) : '';
      echo "{$memoryStore->id} {$memoryStore->name} {$archivedAt}\n";
  }
  ```

  ```ruby Ruby
  client.beta.memory_stores.list(include_archived: true).auto_paging_each do |memory_store|
    puts "#{memory_store.id} #{memory_store.name} #{memory_store.archived_at}"
  end
  ```

  ```rust Rust
  let params = MemoryStoreListParams::new().include_archived(true);
  let mut stores = client.beta().memory_stores().list(params).auto_pager();
  while let Some(store) = stores.try_next().await? {
      println!("{} {} {:?}", store.id, store.name, store.archived_at);
  }
  ```
</CodeGroup>

See the [List memory stores](https://platform.claude.com/docs/en/api/beta/memory_stores/list) reference for full parameters and response schema.
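
When you include archived stores, you might want to separate them from active ones. This sketch assumes that `archived_at` is `None` on active stores in Python. `split_by_status` and the sample stores are hypothetical; in real code, pass the result of `client.beta.memory_stores.list(include_archived=True)`.

```python
from types import SimpleNamespace


def split_by_status(stores):
    """Hypothetical helper: return (active IDs, archived IDs)."""
    active, archived = [], []
    for store in stores:
        # Assumption: archived_at is None unless the store is archived.
        (active if store.archived_at is None else archived).append(store.id)
    return active, archived


# Placeholder stores.
sample = [
    SimpleNamespace(id="store-1", archived_at=None),
    SimpleNamespace(id="store-2", archived_at="some-timestamp"),
]
active_ids, archived_ids = split_by_status(sample)
print(active_ids, archived_ids)  # ['store-1'] ['store-2']
```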

### Archive a store

Archiving makes a store read-only and prevents it from being attached to new sessions. This is a one-way operation; you can’t unarchive a store.

<CodeGroup>
  ```bash cURL
  curl -s -X POST "https://api.anthropic.com/v1/memory_stores/$store_id/archive" \
    -H "x-api-key: $ANTHROPIC_API_KEY" \
    -H "anthropic-version: 2026-10-21" \
    -H "anthropic-beta: agent-memory-2026-07-22"
  ```

  ```bash CLI
  ant beta:memory-stores archive --memory-store-id "$store_id"
  ```

  ```python Python
  client.beta.memory_stores.archive(store.id)
  ```

  ```typescript TypeScript
  await client.beta.memoryStores.archive(store.id);
  ```

  ```csharp C#
  await client.Beta.MemoryStores.Archive(store.ID);
  ```

  ```go Go
  _, err = client.Beta.MemoryStores.Archive(ctx, store.ID, anthropic.BetaMemoryStoreArchiveParams{})
  if err != nil {
  	panic(err)
  }
  ```

  ```java Java
  client.beta().memoryStores().archive(store.id());
  ```

  ```php PHP
  $client->beta->memoryStores->archive($store->id);
  ```

  ```ruby Ruby
  client.beta.memory_stores.archive(store.id)
  ```

  ```rust Rust
  client.beta().memory_stores().archive(&store.id).await?;
  ```
</CodeGroup>

See the [Archive a memory store](https://platform.claude.com/docs/en/api/beta/memory_stores/archive) reference for full parameters and response schema.

To [permanently delete a store](https://platform.claude.com/docs/en/api/beta/memory_stores/delete) along with all of its memories and versions, call `DELETE /v1/memory_stores/{memory_store_id}` (python, ruby: `client.beta.memory_stores.delete()`; typescript: `client.beta.memoryStores.delete()`; go, csharp: `client.Beta.MemoryStores.Delete()`; java: `client.beta().memoryStores().delete()`; php: `$client->beta->memoryStores->delete()`; cli: `ant beta:memory-stores delete`; rust: `client.beta().memory_stores().delete()`).

## Best practices for memory management

When a store reaches its 10,000-memory limit, any write that would create a new memory fails. This covers both direct calls to `POST /v1/memory_stores/{memory_store_id}/memories` (python, ruby: `client.beta.memory_stores.memories.create()`; typescript: `client.beta.memoryStores.memories.create()`; go: `client.Beta.MemoryStores.Memories.New()`; java: `client.beta().memoryStores().memories().create()`; csharp: `client.Beta.MemoryStores.Memories.Create()`; php: `$client->beta->memoryStores->memories->create()`; cli: `ant beta:memory-stores:memories create`; rust: `client.beta().memory_stores().memories().create()`) and the agent’s file writes to unmapped paths. Existing memories remain readable and editable. The following practices help you stay well under the limit and recover gracefully if you reach it.

* **Use focused stores.** Rather than one large general-purpose store, use smaller purpose-built stores: one for each user, one for shared domain knowledge, and one for project-specific context. Each store has its own 10,000-memory limit, so keeping stores scoped reduces the chance any single one fills up.

* **Condense or prune before the store fills up.** Delete stale or redundant memories with `DELETE /v1/memory_stores/{memory_store_id}/memories/{memory_id}` (python, ruby: `client.beta.memory_stores.memories.delete()`; typescript: `client.beta.memoryStores.memories.delete()`; go, csharp: `client.Beta.MemoryStores.Memories.Delete()`; java: `client.beta().memoryStores().memories().delete()`; php: `$client->beta->memoryStores->memories->delete()`; cli: `ant beta:memory-stores:memories delete`; rust: `client.beta().memory_stores().memories().delete()`). You can also run a [dreaming session](https://platform.claude.com/docs/en/managed-agents/dreams), which consolidates fragmented content into a separate new output store rather than modifying the original. Switch your sessions over to that output store, then archive or delete the original.

* **Attach a new store when it makes sense.** If a store has grown beyond its useful scope, attach a fresh one for new content and attach the original with `read_only` access. The agent can read from both while writing only to the new one.

* **Limit write access where appropriate.** Sessions that only read shared reference material don’t need `read_write`. Keeping write access scoped to sessions that actually add new memories makes it easier to track where growth is coming from.
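
A periodic capacity check could map each store’s memory count to one of these practices. Only the 10,000-memory limit comes from this page; `capacity_action`, the 8,000 warning threshold, and the sample counts are assumptions to tune for your workload. How you obtain the counts (for example, by listing each store’s memories) is up to you.

```python
MEMORY_LIMIT = 10_000  # Per-store limit.


def capacity_action(memory_count, warn_at=8_000):
    """Hypothetical helper: suggest a next step for a store of this size."""
    if memory_count >= MEMORY_LIMIT:
        # Writes that create new memories already fail at this point.
        return "full: prune, or attach a new store and make this one read_only"
    if memory_count >= warn_at:  # Assumed threshold, not a platform value.
        return "near limit: condense or prune"
    return "ok"


# Placeholder counts keyed by hypothetical store names.
counts = {"user-notes": 120, "shared-domain": 8_400, "project-context": 10_000}
actions = {name: capacity_action(count) for name, count in counts.items()}
for name, action in actions.items():
    print(f"{name}: {action}")
```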

## Availability

Memory stores are in beta on every model.

### API support

#### Claude API

| API | Status | Models |
| ----- | ----- | ----- |
| [Managed Agents](https://platform.claude.com/docs/en/managed-agents/overview) | Beta<sup>1</sup> | [All models](https://platform.claude.com/docs/en/models/overview) |

1. Sending `managed-agents-2026-04-01` together with `agent-memory-2026-07-22` on a memory store call returns a 400 error.

#### [Amazon Bedrock](https://platform.claude.com/docs/en/build-with-claude/claude-in-amazon-bedrock)

| API | Status | Models |
| ----- | ----- | ----- |
| [Managed Agents](https://platform.claude.com/docs/en/managed-agents/overview) | Beta<sup>1</sup> | All models |

1. On Amazon Bedrock, memory store requests use the `managed-agents-2026-04-01` beta header, not `agent-memory-2026-07-22`. The agent reaches a store through memory tools that the service runs, not through a directory mounted in the sandbox. To set this up, follow AWS’s documentation.

#### [Claude Platform on AWS](https://platform.claude.com/docs/en/build-with-claude/claude-platform-on-aws)

| API | Status | Models |
| ----- | ----- | ----- |
| [Managed Agents](https://platform.claude.com/docs/en/managed-agents/overview) | Beta<sup>1</sup> | All models |

1. On Claude Platform on AWS, sessions on self-hosted environments can’t attach memory stores. Sending `managed-agents-2026-04-01` together with `agent-memory-2026-07-22` on a memory store call returns a 400 error.

#### [Claude Models on Google Cloud (Anthropic managed)](https://platform.claude.com/docs/en/build-with-claude/claude-models-on-google-cloud/anthropic-managed)

| API | Status | Models |
| ----- | ----- | ----- |
| [Managed Agents](https://platform.claude.com/docs/en/managed-agents/overview) | Beta<sup>1</sup> | All models |

1. On Claude Models on Google Cloud (Anthropic managed), memory stores aren’t supported for sessions on self-hosted environments. Sending `managed-agents-2026-04-01` together with `agent-memory-2026-07-22` on a memory store call returns a 400 error.

### Required beta headers

[Beta headers overview](https://platform.claude.com/docs/en/api/beta-headers)

Beta headers allow you to access experimental features and new model capabilities before they become part of the standard API.

| Header | Platforms |
| ----- | ----- |
| `agent-memory-2026-07-22` | Claude API, Claude Platform on AWS, Claude Models on Google Cloud (Anthropic managed) |
| `managed-agents-2026-04-01` | Amazon Bedrock |
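
If your code targets more than one platform, a small lookup might keep the two headers from being sent together on a memory store call. The header values come from the table; the platform keys and `memory_store_betas` are hypothetical names, and the sketch assumes that multiple betas are joined with commas in a single `anthropic-beta` value.

```python
MEMORY_BETA = "agent-memory-2026-07-22"
AGENTS_BETA = "managed-agents-2026-04-01"

# Hypothetical platform keys mapped to the required header.
REQUIRED_BETA = {
    "claude-api": MEMORY_BETA,
    "claude-platform-aws": MEMORY_BETA,
    "google-cloud": MEMORY_BETA,
    "bedrock": AGENTS_BETA,
}


def memory_store_betas(platform, extra=()):
    """Build the beta header value for a memory store call."""
    # dict.fromkeys drops duplicates while preserving order.
    betas = list(dict.fromkeys([REQUIRED_BETA[platform], *extra]))
    if MEMORY_BETA in betas and AGENTS_BETA in betas:
        # Fail locally instead of sending a request with both headers.
        raise ValueError("don't combine the two betas on a memory store call")
    # Assumption: multiple betas are comma-separated in one header value.
    return ",".join(betas)


print(memory_store_betas("claude-api"))  # agent-memory-2026-07-22
print(memory_store_betas("bedrock"))  # managed-agents-2026-04-01
```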

### Data handling

[Data handling overview](https://platform.claude.com/docs/en/manage-claude/api-and-data-retention#feature-eligibility)

| Item | Zero data retention | HIPAA |
| ----- | ----- | ----- |
| Status | Not eligible | Not eligible |
| Details | Not eligible for ZDR, except for self-hosted Managed Agents under Legacy ZDR. Sessions are stateful resources; transcripts persist until you delete them. [Learn more](https://platform.claude.com/docs/en/managed-agents/self-hosted-data-and-access#how-long-data-is-kept) | Not eligible for HIPAA. Applies to all Managed Agents sub-features. |

Applicable endpoints:

* `/v1/agents`
* `/v1/sessions`
* `/v1/environments`
