---
title: Multiagent orchestration
url: https://platform.claude.com/docs/en/managed-agents/multiagent-orchestration
description: Coordinate multiple agents within a single session.
featureMetadata:
  topic:
    title: Managed Agents
    url: https://platform.claude.com/docs/en/managed-agents/overview
  status: beta
  betaHeader: managed-agents-2026-04-01
  zdr:
    eligibility: not-eligible
    note: Not eligible for ZDR, except for self-hosted Managed Agents under Legacy ZDR. Sessions are stateful resources; transcripts persist until you delete them.
  supportedModels:
    - claude-fable-5-2
    - claude-mythos-5-2
    - claude-fable-5-1
    - claude-mythos-5-1
    - claude-fable-5
    - claude-mythos-5
    - claude-mythos-preview
    - claude-opus-5-6
    - claude-opus-5-5
    - claude-opus-5
    - claude-sonnet-5-6
    - claude-sonnet-5-5
    - claude-sonnet-5
    - claude-haiku-5-5
    - claude-haiku-4-5-20251001
    - claude-opus-4-8
    - claude-opus-4-7
    - claude-opus-4-6
    - claude-sonnet-4-6
    - claude-opus-4-5-20251101
  supportedPlatforms:
    Claude API: beta
    Amazon Bedrock:
      availability: beta
      note: On Amazon Bedrock, the agent's `multiagent` block takes only the `coordinator` type. The `multiagent_20261001` type and advisor models are not available.
    Claude Platform on AWS: beta
    Claude Models on Google Cloud (Anthropic managed): beta
---

Multiagent orchestration lets one agent coordinate with others to complete complex work. Agents can work in parallel, each in its own isolated context, which helps improve output quality and can shorten time to completion.

Not sure a multiagent setup fits your problem? See [when to use multiagent systems (and when not to)](https://claude.com/blog/building-multi-agent-systems-when-and-how-to-use-them).

## Hand work to other agents

The agent that a session runs can hand work to other agents in two ways. With **subagents**, it delegates tasks itself and reads what each subagent reports. With **dynamic workflows**, it writes a workflow: a program that runs many agents in the background and combines their results. It can also consult an **advisor** model for guidance while it does the work itself.

You decide which of these the agent can use, and the agent determines when to use them. To guide that choice, tell the agent in its system prompt when to use a workflow run. See [Tell the agent when to use a run](https://platform.claude.com/docs/en/managed-agents/multiagent-orchestration#tell-the-agent-when-to-use-a-run). You can also limit the agent to agents that you list.

With subagents, the agent itself determines what happens next. A [subagent’s thread](https://platform.claude.com/docs/en/managed-agents/session-threads) stays available until you archive it, so the agent can send it follow-up messages. With dynamic workflows, the agent writes a program that orchestrates other agents without its direct involvement. The program passes context and results from one agent to another, which frees the primary thread to communicate with the user and to check in on one or more running workflows and report their progress. The agent can’t send follow-up messages to a run’s threads, and the server archives each one by the end of its run.

| Approach | What happens | Use it when | Consider |
| ----- | ----- | ----- | ----- |
| [Delegate to subagents](https://platform.claude.com/docs/en/managed-agents/multiagent-orchestration#delegate-to-subagents) | The agent delegates tasks to its subagents. Each subagent works in its own [session thread](https://platform.claude.com/docs/en/managed-agents/session-threads), which you can list and stream. | The agent should follow up with a subagent after it reports, or it needs specialists that you list, with their own system prompts and tools. | Delegation is one level deep, and a session can have at most 25 child threads at a time, idle ones included. Advisor threads and a workflow run’s threads don’t count. |
| [Dynamic workflows](https://platform.claude.com/docs/en/managed-agents/multiagent-orchestration#dynamic-workflows) | The agent writes a workflow: a program that runs many agents in phases and combines their results. The server runs it in the background as one workflow run, which you can follow. The workflow defines the agents or picks them from a list you give. | Most work that needs more than one agent: work with many pieces, parallel work, or a long task that should complete sooner. Examples are audits, migrations, deep research, and cross-checking. | Every agent in a run uses tokens, so set a [session budget](https://platform.claude.com/docs/en/managed-agents/budgets) to cap the session’s spend, runs included. Tell the agent in its system prompt when to use a run. You follow the run by its phases and can read each of its threads. |
| [Give the session an advisor](https://platform.claude.com/docs/en/managed-agents/multiagent-orchestration#give-the-session-an-advisor) | The session’s [primary thread](https://platform.claude.com/docs/en/managed-agents/multiagent-orchestration#how-it-works) consults an advisor model mid-turn for guidance, such as planning an approach or reviewing work, and keeps doing the work itself. | One agent should do the work, with an advisor model’s judgment at key moments such as planning or a final review. | Only the primary thread can consult the advisor, and consultations are billed at the advisor model’s rates. |

You set these up in the `multiagent` block of the agent’s definition, which has a `type`. With the `multiagent_20261001` type, an agent can use all three together, and you can turn each one on or off. By default, `subagents` and `workflows` are both enabled, and each has `inline_agents` enabled, which is the setting for [agents that the agent or a workflow defines itself](https://platform.claude.com/docs/en/managed-agents/multiagent-orchestration#predefined-and-inline-agents). A block that sets only `type` uses these defaults:

```json
{
  "multiagent": { "type": "multiagent_20261001" }
}
```

To set which agents the agent can call, see [Predefined and inline agents](https://platform.claude.com/docs/en/managed-agents/multiagent-orchestration#predefined-and-inline-agents). To turn a setting off, see [Turn on dynamic workflows](https://platform.claude.com/docs/en/managed-agents/multiagent-orchestration#turn-on-dynamic-workflows).
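
To make the defaults concrete, the following minimal sketch expands a short `multiagent_20261001` block into an explicit one. The `with_defaults` helper is hypothetical and not part of any SDK. The inline default is `{"type": "enabled"}`, and `{"type": "disabled"}` turns it off.

```python
from copy import deepcopy


def with_defaults(block: dict) -> dict:
    """Hypothetical helper: return a copy of the block with the defaults written out."""
    expanded = deepcopy(block)
    for name in ("subagents", "workflows"):
        # Both settings are enabled when the block omits them.
        setting = expanded.setdefault(name, {"type": "enabled"})
        if setting["type"] == "enabled":
            # Inline agents are enabled by default.
            setting.setdefault("inline_agents", {"type": "enabled"})
            # Each list of predefined agents starts out empty.
            setting.setdefault("predefined_agents", [])
    return expanded


explicit = with_defaults({"type": "multiagent_20261001"})
```

The sketch adds no `advisor` entry, because an advisor needs a model that you choose.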

## Predefined and inline agents

Every subagent, and every agent in a workflow run, is one of two kinds:

* **Predefined agent:** An agent that you have already [created](https://platform.claude.com/docs/en/managed-agents/agent-setup), and that you list in the `multiagent` (csharp, go: `Multiagent`) block. It uses its own configuration: model, system prompt, tools, MCP servers, and skills.
* **Inline agent:** An agent that is not saved. The agent that the session runs, or a workflow, defines it when it hands out the work. It uses the model, tools, MCP servers, and skills of the agent that the session runs.

Both kinds work under `subagents` and under `workflows`:

| Kind of agent | Under `subagents` | Under `workflows` |
| ----- | ----- | ----- |
| Predefined | The agent can delegate to the agents that you list in `subagents.predefined_agents`. | A workflow can use the agents that you list in `workflows.predefined_agents`. |
| Inline | The agent can define an inline agent when it delegates. `subagents.inline_agents` turns this on or off. | A workflow can define inline agents, and it writes a system prompt for each. `workflows.inline_agents` turns this on or off. |

`subagents.predefined_agents` and `workflows.predefined_agents` are two separate lists: adding an agent to one list does not add it to the other. Both lists are empty by default. An entry in either list takes one of these forms:

* `{"type": "agent", "id": agent.id}` references a previously created `agent` by ID. If no `version` is specified, the reference is pinned to the agent’s latest version when the agent that lists it is created, or when an update sends the list.
* `{"type": "agent", "id": agent.id, "version": agent.version}` pins a specific agent version.
* `agent.id` alone, as a string, is short for `{"type": "agent", "id": agent.id}`.
* `{"type": "self"}` lists the agent itself, so that copies of it can do the work. If the session was created with [agent configuration overrides](https://platform.claude.com/docs/en/managed-agents/sessions#override-agent-configuration-for-a-session), those overrides also apply to these copies. Entries referenced by ID are unaffected.

The rules for these entries, and for the agents that they name, apply to both lists. See [List the subagents](https://platform.claude.com/docs/en/managed-agents/multiagent-orchestration#list-the-subagents).
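
As a rough model of how the four entry forms resolve when the list is saved, the following sketch expands the string shorthand, pins unversioned references, and resolves `self`. The `pin_entries` function, the `latest_versions` lookup, and the agent IDs are hypothetical; the server does this resolution for you.

```python
def pin_entries(entries: list, latest_versions: dict, owner: dict) -> list:
    """Hypothetical model of resolving a predefined_agents list at save time."""
    pinned = []
    for entry in entries:
        # A bare string is short for {"type": "agent", "id": ...}.
        if isinstance(entry, str):
            entry = {"type": "agent", "id": entry}
        # {"type": "self"} reads back as the agent's own id and version.
        if entry["type"] == "self":
            entry = {"type": "agent", "id": owner["id"], "version": owner["version"]}
        # An agent reference without a version is pinned to the latest version.
        if entry["type"] == "agent" and "version" not in entry:
            entry = {**entry, "version": latest_versions[entry["id"]]}
        # Versioned references pass through unchanged.
        pinned.append(entry)
    return pinned


latest = {"agent_reviewer": 3}  # hypothetical ID and version
owner = {"id": "agent_lead", "version": 1}  # hypothetical ID and version
saved = pin_entries(["agent_reviewer", {"type": "self"}], latest, owner)

# A newer version appears later, but the saved list keeps version 3.
latest["agent_reviewer"] = 4
```

In this model, the pin moves to version 4 only when the list is resolved again, which corresponds to an update that sends the list.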

Inline agents are on by default under both settings. To allow only the agents that you list, set `inline_agents` to `{"type": "disabled"}` under `subagents`, under `workflows`, or under both. A setting with inline agents off needs at least one agent in its `predefined_agents` list. With an empty list, the request fails with a 400 error. On an update, the server checks the settings as they stand after the update.

The following agent allows only the agents that it lists. It can delegate to one agent and to copies of itself, and a workflow can use version 2 of another agent:

```json
{
  "multiagent": {
    "type": "multiagent_20261001",
    "subagents": {
      "type": "enabled",
      "inline_agents": { "type": "disabled" },
      "predefined_agents": ["agent_01J8XkN5uT3vHpLqRfWdY2", { "type": "self" }]
    },
    "workflows": {
      "type": "enabled",
      "inline_agents": { "type": "disabled" },
      "predefined_agents": [
        { "type": "agent", "id": "agent_01Lm4cV8yQ2tNs7XbKdR5h", "version": 2 }
      ]
    }
  }
}
```
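
If you build these blocks in code, a client-side check can catch the empty-list case before the request fails with a 400 error. The following is a minimal sketch: `inline_rule_errors` is a hypothetical helper.

```python
def inline_rule_errors(multiagent: dict) -> list:
    """Hypothetical check: inline agents off requires a non-empty predefined_agents list."""
    errors = []
    for name in ("subagents", "workflows"):
        setting = multiagent.get(name, {"type": "enabled"})
        # inline_agents and predefined_agents belong to an enabled setting.
        if setting.get("type") != "enabled":
            continue
        inline_off = setting.get("inline_agents", {}).get("type") == "disabled"
        if inline_off and not setting.get("predefined_agents"):
            errors.append(f"{name}: inline agents are off and no agents are listed")
    return errors


problems = inline_rule_errors(
    {
        "type": "multiagent_20261001",
        "workflows": {"type": "enabled", "inline_agents": {"type": "disabled"}},
    }
)
```

For an update, pass the block as it would stand after the update, not only the fields that you send.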

## Delegate to subagents

### What to delegate

Multiagent coordination is best suited for complex tasks that either span a variety of surfaces or break down into multiple well-scoped subtasks that contribute to an overall goal.

Patterns that work well:

* **Parallelization:** Fan out independent subtasks simultaneously (searching multiple sources, analyzing separate files) and have the agent synthesize the results.
* **Specialization:** Route to agents with domain-focused system prompts and tools, such as a security agent or a documentation agent, rather than loading a single agent with every capability.
* **Escalation:** Consult a more capable agent or model for a subset of complex subtasks. To consult a model, [give the session an advisor](https://platform.claude.com/docs/en/managed-agents/multiagent-orchestration#give-the-session-an-advisor).

### How it works

All agents share the same sandbox, filesystem, and [vault credentials](https://platform.claude.com/docs/en/managed-agents/vaults), but each agent runs in its own **session thread**, a context-isolated event stream with its own conversation history. The agent that the session runs reports activity in the **primary thread**, which is the session-level [event stream](https://platform.claude.com/docs/en/managed-agents/events-and-streaming). Additional threads are spawned at runtime when that agent delegates work. A workflow run also creates threads.

A subagent’s thread is persistent. The agent can send a follow-up to a subagent it called earlier, and that subagent retains everything from its previous turns.
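
Because these threads persist, idle ones still count toward the limit of 25 child threads per session at a time until you archive them, while advisor threads and a workflow run’s threads don’t count. The following sketch shows that counting rule. The `ThreadInfo` record and its `kind` and `status` values are hypothetical rather than the API’s thread schema.

```python
from dataclasses import dataclass

MAX_CHILD_THREADS = 25


@dataclass
class ThreadInfo:
    """Hypothetical record, not the API's thread object."""

    kind: str  # "primary", "subagent", "advisor", or "workflow"
    status: str  # "running", "idle", or "archived"


def free_child_slots(threads: list) -> int:
    """Count how many more subagent threads fit under the limit."""
    # Only subagent threads count, idle ones included.
    # A thread stops counting once you archive it.
    used = sum(1 for t in threads if t.kind == "subagent" and t.status != "archived")
    return MAX_CHILD_THREADS - used


threads = [
    ThreadInfo("primary", "running"),
    ThreadInfo("subagent", "running"),
    ThreadInfo("subagent", "idle"),
    ThreadInfo("subagent", "archived"),
    ThreadInfo("advisor", "idle"),
    ThreadInfo("workflow", "running"),
]
print(free_child_slots(threads))  # 23
```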

Which configuration a subagent uses depends on whether it is a [predefined or an inline agent](https://platform.claude.com/docs/en/managed-agents/multiagent-orchestration#predefined-and-inline-agents). Session-level [agent configuration overrides](https://platform.claude.com/docs/en/managed-agents/sessions#override-agent-configuration-for-a-session) apply to the agent that the session runs and to its `self` copies. Each agent keeps its own conversation history.
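
The following sketch models that choice of configuration for `self` copies and for agents referenced by ID. The `subagent_config` function and the agent ID are hypothetical.

```python
def subagent_config(entry: dict, lead: dict, overrides: dict, saved_agents: dict) -> dict:
    """Hypothetical model of which configuration a subagent runs with."""
    if entry["type"] == "self":
        # Copies of the agent get the session overrides too.
        return {**lead, **overrides}
    # An agent referenced by ID keeps its own configuration.
    return saved_agents[entry["id"]]


lead = {"model": "claude-opus-5-6", "system": "You coordinate engineering work."}
overrides = {"model": "claude-sonnet-5-6"}
saved_agents = {"agent_reviewer": {"model": "claude-haiku-5-5"}}  # hypothetical ID

copy_config = subagent_config({"type": "self"}, lead, overrides, saved_agents)
reviewer_config = subagent_config(
    {"type": "agent", "id": "agent_reviewer"}, lead, overrides, saved_agents
)
```

Here the `self` copy runs on the overridden model, while the reviewer keeps the model from its own definition.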

### List the subagents

When [defining your agent](https://platform.claude.com/docs/en/managed-agents/agent-setup), set the `predefined_agents` (java, php: `predefinedAgents`; csharp, go: `PredefinedAgents`) list of `subagents` (csharp, go: `Subagents`) in the `multiagent` (csharp, go: `Multiagent`) block to list the agents that it can delegate to:

<CodeGroup defaultLanguage="CLI">
  ```bash cURL
  curl -fsS https://api.anthropic.com/v1/agents \
    -H "x-api-key: $ANTHROPIC_API_KEY" \
    -H "anthropic-version: 2026-10-21" \
    -H "anthropic-beta: managed-agents-2026-04-01" \
    -H "content-type: application/json" \
    -d '{
      "name": "Engineering Lead",
      "model": "claude-opus-5-6",
      "system": "You coordinate engineering work. Delegate code review to the reviewer agent and test writing to the test agent.",
      "tools": [
        {
          "type": "agent_toolset_20260401"
        }
      ],
      "multiagent": {
        "type": "multiagent_20261001",
        "subagents": {
          "type": "enabled",
          "predefined_agents": [
            {"type": "agent", "id": "'"$REVIEWER_AGENT_ID"'"},
            {"type": "agent", "id": "'"$TEST_WRITER_AGENT_ID"'"}
          ]
        }
      }
    }'
  ```

  <CodeGroupItem>
    ```bash CLI
    ant apply engineering-lead.md reviewer.md test-writer.md
    ```

    <File filename="engineering-lead.md">
      ```markdown
      ---
      name: Engineering Lead
      model: claude-opus-5-6
      tools:
        - type: agent_toolset_20260401
      multiagent:
        type: multiagent_20261001
        subagents:
          type: enabled
          predefined_agents: # ant apply replaces each path with {type: agent, id, version}
            - ./reviewer.md
            - ./test-writer.md
      ---

      You coordinate engineering work. Delegate code review to the reviewer agent
      and test writing to the test agent.
      ```
    </File>

    <File filename="reviewer.md">
      ```markdown
      ---
      name: reviewer
      model: claude-haiku-5-5
      ---

      You are a code reviewer.
      ```
    </File>

    <File filename="test-writer.md">
      ```markdown
      ---
      name: test-writer
      model: claude-haiku-5-5
      ---

      You write unit tests.
      ```
    </File>
  </CodeGroupItem>

  ```python Python
  lead_agent = client.beta.agents.create(
      name="Engineering Lead",
      model="claude-opus-5-6",
      system="You coordinate engineering work. Delegate code review to the reviewer agent and test writing to the test agent.",
      tools=[
          {"type": "agent_toolset_20260401"},
      ],
      multiagent={
          "type": "multiagent_20261001",
          "subagents": {
              "type": "enabled",
              "predefined_agents": [
                  {"type": "agent", "id": reviewer_agent.id},
                  {"type": "agent", "id": test_writer_agent.id},
              ],
          },
      },
  )
  ```

  ```typescript TypeScript
  const leadAgent = await client.beta.agents.create({
    name: "Engineering Lead",
    model: "claude-opus-5-6",
    system:
      "You coordinate engineering work. Delegate code review to the reviewer agent and test writing to the test agent.",
    tools: [{ type: "agent_toolset_20260401" }],
    multiagent: {
      type: "multiagent_20261001",
      subagents: {
        type: "enabled",
        predefined_agents: [
          { type: "agent", id: reviewerAgent.id },
          { type: "agent", id: testWriterAgent.id }
        ]
      }
    }
  });
  ```

  ```csharp C#
  var leadAgent = await client.Beta.Agents.Create(new()
  {
      Name = "Engineering Lead",
      Model = BetaManagedAgentsModel.ClaudeOpus5_6,
      System = "You coordinate engineering work. Delegate code review to the reviewer agent and test writing to the test agent.",
      Tools = [new BetaManagedAgentsAgentToolset20260401Params()],
      Multiagent = new BetaManagedAgentsMultiagent20261001Params
      {
          Subagents = new BetaManagedAgentsMultiagentSubagentsEnabledParams
          {
              PredefinedAgents = [reviewerAgent.ID, testWriterAgent.ID],
          },
      },
  });
  ```

  ```go Go
  leadAgent, err := client.Beta.Agents.New(ctx, anthropic.BetaAgentNewParams{
  	Name:   "Engineering Lead",
  	Model:  anthropic.BetaManagedAgentsModelConfigParams{ID: anthropic.BetaManagedAgentsModelClaudeOpus5_6},
  	System: anthropic.String("You coordinate engineering work. Delegate code review to the reviewer agent and test writing to the test agent."),
  	Tools: []anthropic.BetaAgentNewParamsToolUnion{{
  		OfAgentToolset20260401: &anthropic.BetaManagedAgentsAgentToolset20260401Params{},
  	}},
  	Multiagent: anthropic.BetaManagedAgentsMultiagentParamsUnion{
  		OfMultiagent20261001: &anthropic.BetaManagedAgentsMultiagent20261001Params{
  			Subagents: anthropic.BetaManagedAgentsMultiagentSubagentsParamsUnion{
  				OfEnabled: &anthropic.BetaManagedAgentsMultiagentSubagentsEnabledParams{
  					PredefinedAgents: []anthropic.BetaManagedAgentsMultiagentPredefinedAgentParamsUnion{
  						{OfString: anthropic.String(reviewerAgent.ID)},
  						{OfString: anthropic.String(testWriterAgent.ID)},
  					},
  				},
  			},
  		},
  	},
  })
  if err != nil {
  	panic(err)
  }
  ```

  ```java Java
  var leadAgent = client.beta().agents().create(
      AgentCreateParams.builder()
          .name("Engineering Lead")
          .model(BetaManagedAgentsModel.CLAUDE_OPUS_5_6)
          .system("You coordinate engineering work. Delegate code review to the reviewer agent and test writing to the test agent.")
          .addTool(BetaManagedAgentsAgentToolset20260401Params.builder().build())
          .multiagent(BetaManagedAgentsMultiagent20261001Params.builder()
              .subagents(BetaManagedAgentsMultiagentSubagentsEnabledParams.builder()
                  .addPredefinedAgent(BetaManagedAgentsAgentParams.builder()
                      .id(reviewerAgent.id())
                      .build())
                  .addPredefinedAgent(BetaManagedAgentsAgentParams.builder()
                      .id(testWriterAgent.id())
                      .build())
                  .build())
              .build())
          .build()
  );
  ```

  ```php PHP
  $leadAgent = $client->beta->agents->create(
      name: 'Engineering Lead',
      model: 'claude-opus-5-6',
      system: 'You coordinate engineering work. Delegate code review to the reviewer agent and test writing to the test agent.',
      tools: [
          ['type' => 'agent_toolset_20260401'],
      ],
      multiagent: [
          'type' => 'multiagent_20261001',
          'subagents' => [
              'type' => 'enabled',
              'predefined_agents' => [
                  ['type' => 'agent', 'id' => $reviewerAgent->id],
                  ['type' => 'agent', 'id' => $testWriterAgent->id],
              ],
          ],
      ],
  );
  ```

  ```ruby Ruby
  lead_agent = client.beta.agents.create(
    name: "Engineering Lead",
    model: Anthropic::Beta::BetaManagedAgentsModel::CLAUDE_OPUS_5_6,
    system: "You coordinate engineering work. Delegate code review to the reviewer agent and test writing to the test agent.",
    tools: [
      {type: "agent_toolset_20260401"}
    ],
    multiagent: {
      type: "multiagent_20261001",
      subagents: {
        type: "enabled",
        predefined_agents: [
          {type: "agent", id: reviewer_agent.id},
          {type: "agent", id: test_writer_agent.id}
        ]
      }
    }
  )
  ```

  ```rust Rust
  let system = "You coordinate engineering work. Delegate code review to the reviewer agent \
                and test writing to the test agent.";
  let subagents = BetaManagedAgentsMultiagentSubagentsEnabledParams::new()
      .add_predefined_agent(BetaManagedAgentsAgentParams::new(&reviewer_agent.id))
      .add_predefined_agent(BetaManagedAgentsAgentParams::new(&test_writer_agent.id));
  let params = AgentCreateParams::builder()
      .name("Engineering Lead")
      .model(BetaManagedAgentsModel::ClaudeOpus5_6)
      .system(system)
      .add_tool(BetaManagedAgentsAgentToolParams::agent_toolset_20260401())
      .multiagent(BetaManagedAgentsMultiagent20261001Params::new().subagents(subagents))
      .build();
  let lead_agent = client.beta().agents().create(params).await?;
  ```

  ```hcl Terraform
  resource "anthropic_beta_agent" "reviewer" {
    name   = "reviewer"
    model  = { id = "claude-haiku-5-5" }
    system = "You are a code reviewer."
  }

  resource "anthropic_beta_agent" "test_writer" {
    name   = "test-writer"
    model  = { id = "claude-haiku-5-5" }
    system = "You write unit tests."
  }

  resource "anthropic_beta_agent" "engineering_lead" {
    name  = "Engineering Lead"
    model = { id = "claude-opus-5-6" }
    tools = [
      { agent_toolset_20260401 = {} },
    ]
    multiagent = {
      multiagent_20261001 = {
        subagents = {
          enabled = {
            predefined_agents = [
              { agent = { id = anthropic_beta_agent.reviewer.id, version = anthropic_beta_agent.reviewer.version } },
              { agent = { id = anthropic_beta_agent.test_writer.id, version = anthropic_beta_agent.test_writer.version } },
            ]
          }
        }
      }
    }
    system = "You coordinate engineering work. Delegate code review to the reviewer agent and test writing to the test agent."
  }
  ```
</CodeGroup>

The agent can also delegate to inline agents unless you turn them off. For that setting, and for the forms that an entry of the `predefined_agents` (java, php: `predefinedAgents`; csharp, go: `PredefinedAgents`) list of `subagents` (csharp, go: `Subagents`) takes, see [Predefined and inline agents](https://platform.claude.com/docs/en/managed-agents/multiagent-orchestration#predefined-and-inline-agents).

Setting `"advisor": {"type": "enabled", "model": "<model id>"}` gives the session’s primary thread an advisor it can consult mid-turn. The advisor is a setting in the `multiagent` (csharp, go: `Multiagent`) block, not an entry in the `predefined_agents` list. See [Give the session an advisor](https://platform.claude.com/docs/en/managed-agents/multiagent-orchestration#give-the-session-an-advisor).

Dynamic workflows are also enabled by default with the `multiagent_20261001` type, so this agent can plan large tasks that run many agents in the background. To turn them off, or to list agents that a workflow can use, see [Turn on dynamic workflows](https://platform.claude.com/docs/en/managed-agents/multiagent-orchestration#turn-on-dynamic-workflows).
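
To show where each setting sits, the following minimal sketch builds a block with listed subagents, an advisor, and workflows turned off. The `lead_multiagent` helper and its arguments are hypothetical.

```python
def lead_multiagent(subagent_ids: list, advisor_model: str) -> dict:
    """Hypothetical helper: build a multiagent block with subagents and an advisor."""
    return {
        "type": "multiagent_20261001",
        "subagents": {
            "type": "enabled",
            "predefined_agents": [
                {"type": "agent", "id": agent_id} for agent_id in subagent_ids
            ],
        },
        # The advisor is a sibling of subagents, not an entry in predefined_agents.
        "advisor": {"type": "enabled", "model": advisor_model},
        # This is the form that turns workflows off.
        "workflows": {"type": "disabled"},
    }
```

You would pass the result as the `multiagent` argument when you create the agent.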

The following rules apply to the agents you list in the `predefined_agents` (java, php: `predefinedAgents`; csharp, go: `PredefinedAgents`) list of either `subagents` (csharp, go: `Subagents`) or `workflows` (csharp, go: `Workflows`):

* **Pinning:** The agent’s configuration, including the `predefined_agents` (java, php: `predefinedAgents`; csharp, go: `PredefinedAgents`) list of `subagents` (csharp, go: `Subagents`), is snapshotted when the agent is created or updated. Referenced agents stay pinned to the versions resolved then and don’t pick up later updates to their definitions. An update that doesn’t send the list keeps the versions that are already pinned. To delegate to a newer version of a referenced agent, [update the agent](https://platform.claude.com/docs/en/managed-agents/agent-setup#update-an-agent) so the `predefined_agents` (java, php: `predefinedAgents`; csharp, go: `PredefinedAgents`) list of `subagents` (csharp, go: `Subagents`) references that version.
* **One level:** The agent can delegate to only one level of agents. Referencing another agent that has `multiagent` (csharp, go: `Multiagent`) set fails the create or update request with a 400 validation error.
* **Up to 20 agents:** The `predefined_agents` (java, php: `predefinedAgents`; csharp, go: `PredefinedAgents`) list of `subagents` (csharp, go: `Subagents`) can list up to 20 unique agents. The limit is for each list: the `predefined_agents` (java, php: `predefinedAgents`; csharp, go: `PredefinedAgents`) list of `workflows` (csharp, go: `Workflows`) can also list up to 20. The agent can call multiple copies of each subagent, within the session’s [thread limit](https://platform.claude.com/docs/en/managed-agents/session-threads).
* **Inference geography:** The agent and every agent that you list, in the `predefined_agents` (java, php: `predefinedAgents`; csharp, go: `PredefinedAgents`) list of `subagents` (csharp, go: `Subagents`) or of `workflows` (csharp, go: `Workflows`), must pin the same [inference geography](https://platform.claude.com/docs/en/manage-claude/data-residency) (`inference_geo` (java, php: `inferenceGeo`; csharp, go: `InferenceGeo`) in the `model` (csharp, go: `Model`) of the [agent definition](https://platform.claude.com/docs/en/managed-agents/agent-setup)), or none of them can pin one. A mismatch in either list is rejected with a 400 validation error. That check runs both when the agent is saved and when a [session-create override](https://platform.claude.com/docs/en/managed-agents/sessions#override-agent-configuration-for-a-session) changes any of the pins.
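
The one-level, 20-agent, and inference geography rules can be sketched as a client-side preflight check. The helper names and the agent ID are hypothetical. The sketch checks only the entries that reference an agent by ID, and `model` is either a string or an object with an optional `inference_geo`. The server’s validation remains the source of truth.

```python
MAX_AGENTS_PER_LIST = 20


def inference_geo(agent: dict):
    """Return the pinned geography, or None. The model is a str or a dict."""
    model = agent["model"]
    return model.get("inference_geo") if isinstance(model, dict) else None


def list_errors(lead: dict, saved_agents: dict) -> list:
    """Hypothetical preflight check for both predefined_agents lists."""
    errors = []
    for name in ("subagents", "workflows"):
        entries = lead["multiagent"].get(name, {}).get("predefined_agents", [])
        unique = set()
        for entry in entries:
            if isinstance(entry, dict) and entry["type"] == "self":
                continue  # this sketch checks only entries that reference an agent by ID
            agent_id = entry if isinstance(entry, str) else entry["id"]
            unique.add(agent_id)
            agent = saved_agents[agent_id]
            # One level: a referenced agent must not have multiagent set.
            if agent.get("multiagent") is not None:
                errors.append(f"{name}: {agent_id} has multiagent set")
            # Same pin everywhere, or no pin anywhere (None == None passes).
            if inference_geo(agent) != inference_geo(lead):
                errors.append(f"{name}: {agent_id} has a different inference_geo")
        # The limit applies to each list separately.
        if len(unique) > MAX_AGENTS_PER_LIST:
            errors.append(f"{name}: more than {MAX_AGENTS_PER_LIST} unique agents")
    return errors


lead = {
    "model": {"id": "claude-opus-5-6", "inference_geo": "us"},
    "multiagent": {
        "type": "multiagent_20261001",
        "subagents": {"type": "enabled", "predefined_agents": ["agent_reviewer"]},
    },
}
# The reviewer pins no geography while the lead does, so the check reports a mismatch.
errors = list_errors(lead, {"agent_reviewer": {"model": "claude-haiku-5-5"}})
```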

### Create the session

Create a session referencing the agent. The agent delegates to the agents you list in the `predefined_agents` (java, php: `predefinedAgents`; csharp, go: `PredefinedAgents`) list of `subagents` (csharp, go: `Subagents`) as needed. It can also delegate to [inline agents](https://platform.claude.com/docs/en/managed-agents/multiagent-orchestration#predefined-and-inline-agents) unless you turn them off.

<CodeGroup>
  ```bash cURL
  curl -fsSL https://api.anthropic.com/v1/sessions \
    -H "x-api-key: $ANTHROPIC_API_KEY" \
    -H "anthropic-version: 2026-10-21" \
    -H "anthropic-beta: managed-agents-2026-04-01" \
    -H "content-type: application/json" \
    -d '{
      "agent": "'"$LEAD_AGENT_ID"'",
      "environment_id": "'"$ENVIRONMENT_ID"'"
    }'
  ```

  ```bash CLI
  ant beta:sessions create \
    --agent "$LEAD_AGENT_ID" \
    --environment-id "$ENVIRONMENT_ID"
  ```

  ```python Python
  session = client.beta.sessions.create(
      agent=lead_agent.id,
      environment_id=environment.id,
  )
  ```

  ```typescript TypeScript
  const session = await client.beta.sessions.create({
    agent: leadAgent.id,
    environment_id: environment.id
  });
  ```

  ```csharp C#
  var session = await client.Beta.Sessions.Create(new()
  {
      Agent = leadAgent.ID,
      EnvironmentID = environment.ID,
  });
  ```

  ```go Go
  session, err := client.Beta.Sessions.New(ctx, anthropic.BetaSessionNewParams{
  	Agent: anthropic.BetaSessionNewParamsAgentUnion{
  		OfString: anthropic.String(leadAgent.ID),
  	},
  	EnvironmentID: environment.ID,
  })
  if err != nil {
  	panic(err)
  }
  ```

  ```java Java
  var session = client.beta().sessions().create(SessionCreateParams.builder()
      .agent(leadAgent.id())
      .environmentId(environment.id())
      .build());
  ```

  ```php PHP
  $session = $client->beta->sessions->create(
      agent: $leadAgent->id,
      environmentID: $environment->id,
  );
  ```

  ```ruby Ruby
  session = client.beta.sessions.create(
    agent: lead_agent.id,
    environment_id: environment.id
  )
  ```

  ```rust Rust
  let params = SessionCreateParams::builder()
      .agent(&lead_agent.id)
      .environment_id(&environment.id)
      .build();
  let session = client.beta().sessions().create(params).await?;
  ```
</CodeGroup>

### Connect agents to MCP servers

MCP servers are agent-scoped: each agent definition declares its own servers and tools. An inline agent has no agent definition, so it uses the MCP servers and tools of the agent that the session runs. Vault credentials are session-scoped: `vault_ids` (java: `vaultIds`; php: `vaultIDs`; csharp: `VaultIds`; go: `VaultIDs`) passed at session creation apply to every thread. This has two implications for your integration:

* To authenticate MCP servers, include a vault credential for every MCP server used across all agents.
* To limit an agent’s access, declare only the servers it needs in its agent definition. You can’t limit an inline agent this way. To allow only the agents you list, disable `inline_agents` (java, php: `inlineAgents`; csharp, go: `InlineAgents`) in both `subagents` (csharp, go: `Subagents`) and `workflows` (csharp, go: `Workflows`), and list at least one agent in each. See [Predefined and inline agents](https://platform.claude.com/docs/en/managed-agents/multiagent-orchestration#predefined-and-inline-agents).

[Agent configuration overrides](https://platform.claude.com/docs/en/managed-agents/sessions#override-agent-configuration-for-a-session) at session creation can replace the MCP servers of the agent that the session runs and those of its `self` copies.
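
Because servers are declared per agent but credentials are passed per session, it can help to collect every server before you choose `vault_ids`. The following is a minimal sketch: `servers_missing_credentials` is a hypothetical helper. A credential’s `mcp_server_url` is matched to a server’s `url` after both URLs are normalized, while this sketch compares them as written.

```python
def servers_missing_credentials(agents: list, credential_urls: set) -> set:
    """Hypothetical check: find MCP server URLs that no session credential covers."""
    # Take the union of the servers that any agent in the session declares.
    declared = {
        server["url"] for agent in agents for server in agent.get("mcp_servers", [])
    }
    # A credential is matched to a server by URL; this sketch skips the normalization.
    return declared - credential_urls


lead = {"name": "lead"}  # declares no MCP servers
researcher = {
    "name": "researcher",
    "mcp_servers": [
        {"type": "url", "name": "github", "url": "https://api.githubcopilot.com/mcp/"}
    ],
}
# The researcher's server needs a credential even though the lead never uses it.
missing = servers_missing_credentials([lead, researcher], set())
```

If the session uses overrides, pass the lead agent’s configuration with the overrides applied. Inline agents need no separate entry, since they use the lead agent’s servers.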

With a `limited` [environment](https://platform.claude.com/docs/en/managed-agents/environments#networking), session creation fails with a 400 error when the agent, or an agent you list in the `predefined_agents` (java, php: `predefinedAgents`; csharp, go: `PredefinedAgents`) list of `subagents` (csharp, go: `Subagents`) or `workflows` (csharp, go: `Workflows`), declares an MCP server whose host is not in `allowed_hosts` (java, php: `allowedHosts`; csharp, go: `AllowedHosts`). Setting `allow_mcp_servers` (java: `allowMcpServers`; php: `allowMCPServers`; csharp: `AllowMcpServers`; go: `AllowMCPServers`) to `true` in the environment’s networking turns this check off.
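
A rough client-side version of this host check might look like the following. The `blocked_mcp_hosts` helper is hypothetical.

```python
from urllib.parse import urlparse


def blocked_mcp_hosts(agents: list, networking: dict) -> set:
    """Hypothetical check: find MCP hosts that would fail session creation."""
    # networking looks like {"type": "limited", "allowed_hosts": [...]}.
    if networking.get("type") != "limited" or networking.get("allow_mcp_servers"):
        return set()
    hosts = {
        urlparse(server["url"]).hostname
        for agent in agents
        for server in agent.get("mcp_servers", [])
    }
    allowed = networking.get("allowed_hosts", [])
    # A bare hostname matches that exact host. "*.example.com" matches every
    # subdomain of example.com, but not example.com itself.
    return {
        host
        for host in hosts
        if not any(
            host.endswith(pattern[1:]) if pattern.startswith("*.") else host == pattern
            for pattern in allowed
        )
    }


researcher = {"mcp_servers": [{"url": "https://api.githubcopilot.com/mcp/"}]}
blocked = blocked_mcp_hosts([researcher], {"type": "limited", "allowed_hosts": []})
print(blocked)  # {'api.githubcopilot.com'}
```

Pass the agent that the session runs together with every agent from both lists.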

Create the researcher, which declares the GitHub MCP server, and the agent that delegates to the researcher:

<CodeGroup defaultLanguage="CLI">
  ```bash cURL
  # Create the researcher
  curl --fail-with-body -sS https://api.anthropic.com/v1/agents \
    -H "x-api-key: $ANTHROPIC_API_KEY" \
    -H "anthropic-version: 2026-10-21" \
    -H "anthropic-beta: managed-agents-2026-04-01" \
    -H "content-type: application/json" \
    -d '{
      "name": "researcher",
      "model": "claude-haiku-5-5",
      "mcp_servers": [{"type": "url", "name": "github", "url": "https://api.githubcopilot.com/mcp/"}],
      "tools": [{"type": "mcp_toolset", "mcp_server_name": "github"}]
    }'

  # Create the agent that delegates to it: set research_agent_id to the ID from the first response
  curl --fail-with-body -sS https://api.anthropic.com/v1/agents \
    -H "x-api-key: $ANTHROPIC_API_KEY" \
    -H "anthropic-version: 2026-10-21" \
    -H "anthropic-beta: managed-agents-2026-04-01" \
    -H "content-type: application/json" \
    -d '{
      "name": "lead",
      "model": "claude-opus-5-6",
      "tools": [{"type": "agent_toolset_20260401"}],
      "multiagent": {
        "type": "multiagent_20261001",
        "subagents": {
          "type": "enabled",
          "predefined_agents": [{"type": "agent", "id": "'"$research_agent_id"'"}]
        }
      }
    }'
  ```

  <CodeGroupItem>
    ```bash CLI
    ant apply lead.md researcher.md
    ```

    <File filename="lead.md">
      ```markdown
      ---
      name: lead
      model: claude-opus-5-6
      tools:
        - type: agent_toolset_20260401
      multiagent:
        type: multiagent_20261001
        subagents:
          type: enabled
          predefined_agents: # ant apply replaces each path with {type: agent, id, version}
            - ./researcher.md
      ---
      ```
    </File>

    <File filename="researcher.md">
      ```markdown
      ---
      name: researcher
      model: claude-haiku-5-5
      mcp_servers:
        - type: url
          name: github
          url: https://api.githubcopilot.com/mcp/
      tools:
        - type: mcp_toolset
          mcp_server_name: github
      ---
      ```
    </File>
  </CodeGroupItem>

  ```python Python
  research_agent = client.beta.agents.create(
      name="researcher",
      model="claude-haiku-5-5",
      mcp_servers=[
          {"type": "url", "name": "github", "url": "https://api.githubcopilot.com/mcp/"},
      ],
      tools=[{"type": "mcp_toolset", "mcp_server_name": "github"}],
  )

  lead_agent = client.beta.agents.create(
      name="lead",
      model="claude-opus-5-6",
      tools=[{"type": "agent_toolset_20260401"}],
      multiagent={
          "type": "multiagent_20261001",
          "subagents": {
              "type": "enabled",
              "predefined_agents": [{"type": "agent", "id": research_agent.id}],
          },
      },
  )
  ```

  ```typescript TypeScript
  const researchAgent = await client.beta.agents.create({
    name: "researcher",
    model: "claude-haiku-5-5",
    mcp_servers: [{ type: "url", name: "github", url: "https://api.githubcopilot.com/mcp/" }],
    tools: [{ type: "mcp_toolset", mcp_server_name: "github" }]
  });

  const leadAgent = await client.beta.agents.create({
    name: "lead",
    model: "claude-opus-5-6",
    tools: [{ type: "agent_toolset_20260401" }],
    multiagent: {
      type: "multiagent_20261001",
      subagents: {
        type: "enabled",
        predefined_agents: [{ type: "agent", id: researchAgent.id }]
      }
    }
  });
  ```

  ```csharp C#
  var researchAgent = await client.Beta.Agents.Create(new()
  {
      Name = "researcher",
      Model = BetaManagedAgentsModel.ClaudeHaiku5_5,
      McpServers =
      [
          new()
          {
              Name = "github",
              Url = "https://api.githubcopilot.com/mcp/",
          },
      ],
      Tools = [new BetaManagedAgentsMcpToolsetParams { McpServerName = "github" }],
  });

  var leadAgent = await client.Beta.Agents.Create(new()
  {
      Name = "lead",
      Model = BetaManagedAgentsModel.ClaudeOpus5_6,
      Tools = [new BetaManagedAgentsAgentToolset20260401Params()],
      Multiagent = new BetaManagedAgentsMultiagent20261001Params
      {
          Subagents = new BetaManagedAgentsMultiagentSubagentsEnabledParams
          {
              PredefinedAgents = [new BetaManagedAgentsAgentParams { ID = researchAgent.ID }],
          },
      },
  });
  ```

  ```go Go
  researcher, err := client.Beta.Agents.New(ctx, anthropic.BetaAgentNewParams{
  	Name:  "researcher",
  	Model: anthropic.BetaManagedAgentsModelConfigParams{ID: anthropic.BetaManagedAgentsModelClaudeHaiku5_5},
  	MCPServers: []anthropic.BetaManagedAgentsURLMCPServerParams{{
  		Name: "github",
  		URL:  "https://api.githubcopilot.com/mcp/",
  	}},
  	Tools: []anthropic.BetaAgentNewParamsToolUnion{{
  		OfMCPToolset: &anthropic.BetaManagedAgentsMCPToolsetParams{
  			MCPServerName: "github",
  		},
  	}},
  })
  if err != nil {
  	panic(err)
  }

  leadAgent, err := client.Beta.Agents.New(ctx, anthropic.BetaAgentNewParams{
  	Name:  "lead",
  	Model: anthropic.BetaManagedAgentsModelConfigParams{ID: anthropic.BetaManagedAgentsModelClaudeOpus5_6},
  	Tools: []anthropic.BetaAgentNewParamsToolUnion{{
  		OfAgentToolset20260401: &anthropic.BetaManagedAgentsAgentToolset20260401Params{},
  	}},
  	Multiagent: anthropic.BetaManagedAgentsMultiagentParamsUnion{
  		OfMultiagent20261001: &anthropic.BetaManagedAgentsMultiagent20261001Params{
  			Subagents: anthropic.BetaManagedAgentsMultiagentSubagentsParamsUnion{
  				OfEnabled: &anthropic.BetaManagedAgentsMultiagentSubagentsEnabledParams{
  					PredefinedAgents: []anthropic.BetaManagedAgentsMultiagentPredefinedAgentParamsUnion{{
  						OfBetaManagedAgentsAgent: &anthropic.BetaManagedAgentsAgentParams{
  							ID: researcher.ID,
  						},
  					}},
  				},
  			},
  		},
  	},
  })
  if err != nil {
  	panic(err)
  }
  ```

  ```java Java
  var researcher = client.beta().agents().create(
      AgentCreateParams.builder()
          .name("researcher")
          .model(BetaManagedAgentsModel.CLAUDE_HAIKU_5_5)
          .addMcpServer(BetaManagedAgentsUrlMcpServerParams.builder()
              .name("github")
              .url("https://api.githubcopilot.com/mcp/")
              .build())
          .addTool(BetaManagedAgentsMcpToolsetParams.builder()
              .mcpServerName("github")
              .build())
          .build()
  );

  var leadAgent = client.beta().agents().create(
      AgentCreateParams.builder()
          .name("lead")
          .model(BetaManagedAgentsModel.CLAUDE_OPUS_5_6)
          .addTool(BetaManagedAgentsAgentToolset20260401Params.builder().build())
          .multiagent(BetaManagedAgentsMultiagent20261001Params.builder()
              .subagents(BetaManagedAgentsMultiagentSubagentsEnabledParams.builder()
                  .addPredefinedAgent(BetaManagedAgentsAgentParams.builder()
                      .id(researcher.id())
                      .build())
                  .build())
              .build())
          .build()
  );
  ```

  ```php PHP
  $researchAgent = $client->beta->agents->create(
      name: 'researcher',
      model: 'claude-haiku-5-5',
      mcpServers: [
          ['type' => 'url', 'name' => 'github', 'url' => 'https://api.githubcopilot.com/mcp/'],
      ],
      tools: [
          ['type' => 'mcp_toolset', 'mcp_server_name' => 'github'],
      ],
  );

  $leadAgent = $client->beta->agents->create(
      name: 'lead',
      model: 'claude-opus-5-6',
      tools: [
          ['type' => 'agent_toolset_20260401'],
      ],
      multiagent: [
          'type' => 'multiagent_20261001',
          'subagents' => [
              'type' => 'enabled',
              'predefined_agents' => [
                  ['type' => 'agent', 'id' => $researchAgent->id],
              ],
          ],
      ],
  );
  ```

  ```ruby Ruby
  research_agent = client.beta.agents.create(
    name: "researcher",
    model: Anthropic::Beta::BetaManagedAgentsModel::CLAUDE_HAIKU_5_5,
    mcp_servers: [
      {type: "url", name: "github", url: "https://api.githubcopilot.com/mcp/"}
    ],
    tools: [
      {type: "mcp_toolset", mcp_server_name: "github"}
    ]
  )

  lead_agent = client.beta.agents.create(
    name: "lead",
    model: Anthropic::Beta::BetaManagedAgentsModel::CLAUDE_OPUS_5_6,
    tools: [
      {type: "agent_toolset_20260401"}
    ],
    multiagent: {
      type: "multiagent_20261001",
      subagents: {
        type: "enabled",
        predefined_agents: [
          {type: "agent", id: research_agent.id}
        ]
      }
    }
  )
  ```

  ```rust Rust
  let github = BetaManagedAgentsUrlMcpServerParams::builder()
      .name("github")
      .url("https://api.githubcopilot.com/mcp/")
      .build();
  let params = AgentCreateParams::builder()
      .name("researcher")
      .model(BetaManagedAgentsModel::ClaudeHaiku5_5)
      .add_mcp_server(github)
      .add_tool(BetaManagedAgentsAgentToolParams::mcp_toolset("github"))
      .build();
  let research_agent = client.beta().agents().create(params).await?;

  let subagents = BetaManagedAgentsMultiagentSubagentsEnabledParams::new()
      .add_predefined_agent(BetaManagedAgentsAgentParams::new(&research_agent.id));
  let params = AgentCreateParams::builder()
      .name("lead")
      .model(BetaManagedAgentsModel::ClaudeOpus5_6)
      .add_tool(BetaManagedAgentsAgentToolParams::agent_toolset_20260401())
      .multiagent(BetaManagedAgentsMultiagent20261001Params::new().subagents(subagents))
      .build();
  let lead_agent = client.beta().agents().create(params).await?;
  ```

  ```hcl Terraform
  resource "anthropic_beta_agent" "researcher" {
    name  = "researcher"
    model = { id = "claude-haiku-5-5" }
    mcp_servers = [
      { url = { name = "github", url = "https://api.githubcopilot.com/mcp/" } },
    ]
    tools = [
      {
        mcp_toolset = {
          mcp_server_name = "github"
        }
      },
    ]
  }

  resource "anthropic_beta_agent" "lead" {
    name  = "lead"
    model = { id = "claude-opus-5-6" }
    tools = [
      { agent_toolset_20260401 = {} },
    ]
    multiagent = {
      multiagent_20261001 = {
        subagents = {
          enabled = {
            predefined_agents = [
              { agent = { id = anthropic_beta_agent.researcher.id, version = anthropic_beta_agent.researcher.version } },
            ]
          }
        }
      }
    }
  }
  ```
</CodeGroup>

Then create the session with the vault that holds the GitHub credential:

<CodeGroup>
  ```bash cURL
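  # lead_agent_id, environment_id, and vault_id hold the IDs of the lead agent, the environment, and the vault
  curl --fail-with-body -sS https://api.anthropic.com/v1/sessions \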
    -H "x-api-key: $ANTHROPIC_API_KEY" \
    -H "anthropic-version: 2026-10-21" \
    -H "anthropic-beta: managed-agents-2026-04-01" \
    -H "content-type: application/json" \
    -d '{
      "agent": "'"$lead_agent_id"'",
      "environment_id": "'"$environment_id"'",
      "vault_ids": ["'"$vault_id"'"]
    }'
  ```

  ```bash CLI
  ant beta:sessions create \
    --agent "$lead_agent_id" \
    --environment-id "$environment_id" \
    --vault-id "$vault_id"
  ```

  ```python Python
  session = client.beta.sessions.create(
      agent=lead_agent.id,
      environment_id=environment.id,
      vault_ids=[vault.id],
  )
  print(session.id)
  ```

  ```typescript TypeScript
  const session = await client.beta.sessions.create({
    agent: leadAgent.id,
    environment_id: environment.id,
    vault_ids: [vault.id]
  });
  console.log(session.id);
  ```

  ```csharp C#
  var session = await client.Beta.Sessions.Create(new()
  {
      Agent = leadAgent.ID,
      EnvironmentID = environment.ID,
      VaultIds = [vault.ID],
  });
  Console.WriteLine(session.ID);
  ```

  ```go Go
  session, err := client.Beta.Sessions.New(ctx, anthropic.BetaSessionNewParams{
  	Agent: anthropic.BetaSessionNewParamsAgentUnion{
  		OfString: anthropic.String(leadAgent.ID),
  	},
  	EnvironmentID: environment.ID,
  	VaultIDs:      []string{vault.ID},
  })
  if err != nil {
  	panic(err)
  }
  fmt.Println(session.ID)
  ```

  ```java Java
  var session = client.beta().sessions().create(SessionCreateParams.builder()
      .agent(leadAgent.id())
      .environmentId(environment.id())
      .vaultIds(List.of(vault.id()))
      .build());
  IO.println(session.id());
  ```

  ```php PHP
  $session = $client->beta->sessions->create(
      agent: $leadAgent->id,
      environmentID: $environment->id,
      vaultIDs: [$vault->id],
  );
  echo "{$session->id}\n";
  ```

  ```ruby Ruby
  session = client.beta.sessions.create(
    agent: lead_agent.id,
    environment_id: environment.id,
    vault_ids: [vault.id]
  )
  puts session.id
  ```

  ```rust Rust
  let params = SessionCreateParams::builder()
      .agent(&lead_agent.id)
      .environment_id(&environment.id)
      .add_vault_id(&vault.id)
      .build();
  let session = client.beta().sessions().create(params).await?;
  println!("{}", session.id);
  ```
</CodeGroup>

In this example, only the researcher declares the GitHub MCP server, so the lead agent (the agent that the session runs) can’t call that server’s tools. The session’s `vault_ids` (java: `vaultIds`; php: `vaultIDs`; csharp: `VaultIds`; go: `VaultIDs`) supply the GitHub credential to the researcher’s thread.

<Tip>
  If an agent’s MCP calls fail to authenticate after you declare the server, confirm that the credential’s `mcp_server_url` (java: `mcpServerUrl`; php: `mcpServerURL`; csharp: `McpServerUrl`; go: `MCPServerURL`) refers to the same server as the agent’s `mcp_servers[].url` (java, php: `mcpServers[].url`; csharp: `McpServers[].Url`; go: `MCPServers[].URL`). Both URLs are normalized before matching: the scheme and host are lowercased, and default ports and trailing slashes are stripped. A difference in host casing, a default port, or a trailing slash doesn’t prevent a match. A different path, subdomain, or non-default port does.
</Tip>
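
To check a credential URL against a declared server before you debug further, you can approximate those matching rules locally. This is a minimal sketch, not the server’s matching code: `normalize` and `same_server` are hypothetical helpers, and they cover only URLs without a query string.

```python
from urllib.parse import urlsplit

# The default port for each scheme.
DEFAULT_PORTS = {"http": 80, "https": 443}


def normalize(url: str) -> str:
    """Hypothetical helper: approximate the documented URL normalization."""
    parts = urlsplit(url)
    scheme = parts.scheme.lower()
    host = (parts.hostname or "").lower()
    # Keep the port only when it isn't the default for the scheme.
    if parts.port not in (None, DEFAULT_PORTS.get(scheme)):
        host = f"{host}:{parts.port}"
    path = parts.path.rstrip("/")
    return f"{scheme}://{host}{path}"


def same_server(credential_url: str, declared_url: str) -> bool:
    """Hypothetical helper: True when both URLs normalize to the same value."""
    return normalize(credential_url) == normalize(declared_url)


declared = "https://api.githubcopilot.com/mcp/"
print(same_server("https://API.githubcopilot.com:443/mcp", declared))  # True
print(same_server("https://api.githubcopilot.com:8443/mcp/", declared))  # False
```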

### Threads

Each agent’s session thread has its own event stream. To list, interrupt, or archive threads, read their events, and handle tool permissions across them, see [Session threads](https://platform.claude.com/docs/en/managed-agents/session-threads).

## Dynamic workflows

With dynamic workflows, an agent can take on work with many pieces, such as reviewing hundreds of documents or cross-checking many sources. The agent writes a **workflow:** a program that runs many agents in phases and combines what they return. The server runs it in the background as a **workflow run** while the agent keeps working or ends its turn. A run’s agents can work at the same time, so a long task can finish sooner than if one agent did each piece in turn. You turn dynamic workflows on or off with the `workflows` (csharp, go: `Workflows`) setting in the agent’s `multiagent` (csharp, go: `Multiagent`) block.
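
The phase-and-combine pattern can be pictured with ordinary local code. This sketch is only an analogy: the agent writes the real workflow and the server runs it, so nothing here reflects the workflow’s actual format. Threads stand in for agents, and `read_contract`, `review_finding`, `run_phase`, and the file names are hypothetical.

```python
from concurrent.futures import ThreadPoolExecutor


def read_contract(name: str) -> dict:
    # Hypothetical stand-in for an agent that reads one contract.
    return {"contract": name, "finding": f"summary of {name}"}


def review_finding(result: dict) -> dict:
    # Hypothetical stand-in for a second agent that checks the first one's result.
    return {**result, "reviewed": True}


def run_phase(agent, inputs: list) -> list:
    # Run one agent per input concurrently, and wait for the whole phase to finish.
    with ThreadPoolExecutor(max_workers=8) as pool:
        return list(pool.map(agent, inputs))


contracts = ["a.pdf", "b.pdf", "c.pdf"]  # hypothetical inputs
findings = run_phase(read_contract, contracts)  # phase 1: read in parallel
reviewed = run_phase(review_finding, findings)  # phase 2: review every result

# Combine the results of the last phase into one report.
report = {item["contract"]: item["finding"] for item in reviewed}
print(report)
```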

* **How a run starts:** You describe the work in a `user.message`. From that, the agent determines whether and when to start a run, so there’s no additional API call. To influence that decision, describe when to use a run in the `user.message` or in the agent’s system prompt. (Permission policies apply to the tools that a run’s agents call, not to starting the run.)
* **Which agents it uses:** [Inline agents](https://platform.claude.com/docs/en/managed-agents/multiagent-orchestration#predefined-and-inline-agents) that the workflow defines, predefined agents that you put in the `predefined_agents` (java, php: `predefinedAgents`; csharp, go: `PredefinedAgents`) list of `workflows` (csharp, go: `Workflows`), or both. If you list none, the workflow defines them all. An inline agent uses the model of the agent that the session runs. To let a run use another model for some of its agents, create those agents with that model and add them to the same list.
* **How you follow it:** Run events arrive on the session’s event stream, and each agent in the run works in a [session thread](https://platform.claude.com/docs/en/managed-agents/session-threads) that you can list, read, and stream. See [Workflow runs](https://platform.claude.com/docs/en/managed-agents/workflow-runs) for the events, interrupts, [limits](https://platform.claude.com/docs/en/managed-agents/workflow-runs#limits), and [what a run’s threads show](https://platform.claude.com/docs/en/managed-agents/workflow-runs#a-runs-threads).
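
The rule for which model a run’s agent uses can be sketched as a small lookup. This is an illustration of the rule rather than an API call: `model_for`, the `created_agents` table, and the ID `agent_reader` are hypothetical.

```python
from typing import Optional

session_agent_model = "claude-opus-5-6"

# Hypothetical record of agents you already created, keyed by a made-up ID.
created_agents = {"agent_reader": {"model": "claude-haiku-5-5"}}

multiagent = {
    "type": "multiagent_20261001",
    "workflows": {
        "type": "enabled",
        "predefined_agents": [{"type": "agent", "id": "agent_reader"}],
    },
}


def model_for(agent_id: Optional[str]) -> str:
    """Hypothetical helper: None means an inline agent the workflow defines."""
    if agent_id is None:
        # Inline agents use the model of the agent that the session runs.
        return session_agent_model
    listed = {entry["id"] for entry in multiagent["workflows"]["predefined_agents"]}
    if agent_id not in listed:
        raise ValueError(f"{agent_id} is not listed in workflows.predefined_agents")
    # Predefined agents use the model they were created with.
    return created_agents[agent_id]["model"]


print(model_for(None))  # claude-opus-5-6
print(model_for("agent_reader"))  # claude-haiku-5-5
```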

These complete examples use dynamic workflows:

* In the [Knowledge wiki with a dynamic workflow](https://github.com/anthropics/claude-quickstarts/tree/main/managed-agents/knowledge-wiki) quickstart on GitHub, a workflow run builds a wiki in a [memory store](https://platform.claude.com/docs/en/managed-agents/memory) from source documents.
* In the [Dreaming with a dynamic workflow](https://platform.claude.com/cookbook/managed-agents-cma-dreaming-with-a-dynamic-workflow) recipe in the Claude Cookbook, a workflow run distills past session transcripts into a memory store.

### Turn on dynamic workflows

When [defining your agent](https://platform.claude.com/docs/en/managed-agents/agent-setup), set `multiagent.type` to `"multiagent_20261001"` and enable `workflows` (csharp, go: `Workflows`). With this type, dynamic workflows and delegation to subagents are both on by default. To use dynamic workflows without delegation, also set `subagents` (csharp, go: `Subagents`) to `{"type": "disabled"}`.
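
A minimal sketch of a workflows-only `multiagent` block, using only the fields described on this page (the variable name `workflows_only` is arbitrary):

```python
# Workflows on, delegation off. The variable name is arbitrary.
workflows_only = {
    "type": "multiagent_20261001",
    "workflows": {"type": "enabled"},
    # Without this entry, subagents stay enabled, because that is their default.
    "subagents": {"type": "disabled"},
}
```

Pass the value as the `multiagent` argument when you create the agent.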

Before you change an existing agent’s `multiagent.type`, see [how to move an agent to this type](https://platform.claude.com/docs/en/managed-agents/multiagent-orchestration#move-from-the-coordinator-type).

The following example turns on dynamic workflows for a contract-review agent. It also disables web search and web fetch, because reviewing contracts doesn’t require the web:

<CodeGroup defaultLanguage="CLI">
  ```bash cURL
  curl -fsS https://api.anthropic.com/v1/agents \
    -H "x-api-key: $ANTHROPIC_API_KEY" \
    -H "anthropic-version: 2026-10-21" \
    -H "anthropic-beta: managed-agents-2026-04-01" \
    -H "content-type: application/json" \
    -d '{
      "name": "Contract Reviewer",
      "model": "claude-opus-5-6",
      "system": "You review contracts. When you are asked to review more than a few contracts, start a workflow run that reads them in parallel and combines the findings. Review one or two contracts yourself, without a run.",
      "tools": [
        {
          "type": "agent_toolset_20260401",
          "configs": [
            {"name": "web_search", "enabled": false},
            {"name": "web_fetch", "enabled": false}
          ]
        }
      ],
      "multiagent": {"type": "multiagent_20261001", "workflows": {"type": "enabled"}}
    }'
  ```

  <CodeGroupItem>
    ```bash CLI
    ant apply contract-reviewer.md
    ```

    <File filename="contract-reviewer.md">
      ```markdown
      ---
      name: Contract Reviewer
      model: claude-opus-5-6
      tools:
        - type: agent_toolset_20260401
          configs:
            - name: web_search
              enabled: false
            - name: web_fetch
              enabled: false
      multiagent:
        type: multiagent_20261001
        workflows:
          type: enabled
      ---

      You review contracts. When you're asked to review more than a few contracts, start a workflow run that reads them in parallel and combines the findings. Review one or two contracts yourself, without a run.
      ```
    </File>
  </CodeGroupItem>

  ```python Python
  agent = client.beta.agents.create(
      name="Contract Reviewer",
      model="claude-opus-5-6",
      system="You review contracts. When you're asked to review more than a few contracts, start a workflow run that reads them in parallel and combines the findings. Review one or two contracts yourself, without a run.",
      tools=[
          {
              "type": "agent_toolset_20260401",
              "configs": [
                  {"name": "web_search", "enabled": False},
                  {"name": "web_fetch", "enabled": False},
              ],
          },
      ],
      multiagent={"type": "multiagent_20261001", "workflows": {"type": "enabled"}},
  )
  ```

  ```typescript TypeScript
  const agent = await client.beta.agents.create({
    name: "Contract Reviewer",
    model: "claude-opus-5-6",
    system:
      "You review contracts. When you're asked to review more than a few contracts, start a workflow run that reads them in parallel and combines the findings. Review one or two contracts yourself, without a run.",
    tools: [
      {
        type: "agent_toolset_20260401",
        configs: [
          { name: "web_search", enabled: false },
          { name: "web_fetch", enabled: false }
        ]
      }
    ],
    multiagent: { type: "multiagent_20261001", workflows: { type: "enabled" } }
  });
  ```

  ```csharp C#
  var agent = await client.Beta.Agents.Create(new()
  {
      Name = "Contract Reviewer",
      Model = BetaManagedAgentsModel.ClaudeOpus5_6,
      System = "You review contracts. When you're asked to review more than a few contracts, start a workflow run that reads them in parallel and combines the findings. Review one or two contracts yourself, without a run.",
      Tools =
      [
          new BetaManagedAgentsAgentToolset20260401Params
          {
              Configs =
              [
                  new BetaManagedAgentsWebSearchToolConfigParams { Enabled = false },
                  new BetaManagedAgentsWebFetchToolConfigParams { Enabled = false },
              ],
          },
      ],
      Multiagent = new BetaManagedAgentsMultiagent20261001Params
      {
          Workflows = new BetaManagedAgentsMultiagentWorkflowsEnabledParams(),
      },
  });
  ```

  ```go Go
  agent, err := client.Beta.Agents.New(ctx, anthropic.BetaAgentNewParams{
  	Name:   "Contract Reviewer",
  	Model:  anthropic.BetaManagedAgentsModelConfigParams{ID: anthropic.BetaManagedAgentsModelClaudeOpus5_6},
  	System: anthropic.String("You review contracts. When you're asked to review more than a few contracts, start a workflow run that reads them in parallel and combines the findings. Review one or two contracts yourself, without a run."),
  	Tools: []anthropic.BetaAgentNewParamsToolUnion{{
  		OfAgentToolset20260401: &anthropic.BetaManagedAgentsAgentToolset20260401Params{
  			Configs: []anthropic.BetaManagedAgentsAgentToolConfigParamsUnion{
  				{OfWebSearch: &anthropic.BetaManagedAgentsWebSearchToolConfigParams{
  					Enabled: anthropic.Bool(false),
  				}},
  				{OfWebFetch: &anthropic.BetaManagedAgentsWebFetchToolConfigParams{
  					Enabled: anthropic.Bool(false),
  				}},
  			},
  		},
  	}},
  	Multiagent: anthropic.BetaManagedAgentsMultiagentParamsUnion{
  		OfMultiagent20261001: &anthropic.BetaManagedAgentsMultiagent20261001Params{
  			Workflows: anthropic.BetaManagedAgentsMultiagentWorkflowsParamsUnion{
  				OfEnabled: &anthropic.BetaManagedAgentsMultiagentWorkflowsEnabledParams{},
  			},
  		},
  	},
  })
  if err != nil {
  	panic(err)
  }
  ```

  ```java Java
  var agent = client.beta().agents().create(
      AgentCreateParams.builder()
          .name("Contract Reviewer")
          .model(BetaManagedAgentsModel.CLAUDE_OPUS_5_6)
          .system("You review contracts. When you're asked to review more than a few contracts, start a workflow run that reads them in parallel and combines the findings. Review one or two contracts yourself, without a run.")
          .addTool(BetaManagedAgentsAgentToolset20260401Params.builder()
              .addConfig(BetaManagedAgentsWebSearchToolConfigParams.builder()
                  .enabled(false)
                  .build())
              .addConfig(BetaManagedAgentsWebFetchToolConfigParams.builder()
                  .enabled(false)
                  .build())
              .build())
          .multiagent(BetaManagedAgentsMultiagent20261001Params.builder()
              .workflows(BetaManagedAgentsMultiagentWorkflowsEnabledParams.builder().build())
              .build())
          .build()
  );
  ```

  ```php PHP
  use Anthropic\Beta\Agents\BetaManagedAgentsAgentToolset20260401Params;
  use Anthropic\Beta\Agents\BetaManagedAgentsModel;
  use Anthropic\Beta\Agents\BetaManagedAgentsWebFetchToolConfigParams;
  use Anthropic\Beta\Agents\BetaManagedAgentsWebSearchToolConfigParams;

  $agent = $client->beta->agents->create(
      name: 'Contract Reviewer',
      model: BetaManagedAgentsModel::CLAUDE_OPUS_5_6,
      system: "You review contracts. When you're asked to review more than a few contracts, start a workflow run that reads them in parallel and combines the findings. Review one or two contracts yourself, without a run.",
      tools: [
          BetaManagedAgentsAgentToolset20260401Params::with(
              configs: [
                  BetaManagedAgentsWebSearchToolConfigParams::with(enabled: false),
                  BetaManagedAgentsWebFetchToolConfigParams::with(enabled: false),
              ],
          ),
      ],
      multiagent: ['type' => 'multiagent_20261001', 'workflows' => ['type' => 'enabled']],
  );
  ```

  ```ruby Ruby
  agent = client.beta.agents.create(
    name: "Contract Reviewer",
    model: Anthropic::Beta::BetaManagedAgentsModel::CLAUDE_OPUS_5_6,
    system_: "You review contracts. When you're asked to review more than a few contracts, start a workflow run that reads them in parallel and combines the findings. Review one or two contracts yourself, without a run.",
    tools: [
      {
        type: "agent_toolset_20260401",
        configs: [
          {name: "web_search", enabled: false},
          {name: "web_fetch", enabled: false}
        ]
      }
    ],
    multiagent: {type: "multiagent_20261001", workflows: {type: "enabled"}}
  )
  ```

  ```rust Rust
  let system = "You review contracts. When you're asked to review more than a few contracts, \
                start a workflow run that reads them in parallel and combines the findings. \
                Review one or two contracts yourself, without a run.";
  let toolset = BetaManagedAgentsAgentToolset20260401Params::new()
      .add_config(BetaManagedAgentsWebSearchToolConfigParams::new().enabled(false))
      .add_config(BetaManagedAgentsWebFetchToolConfigParams::new().enabled(false));
  let multiagent = BetaManagedAgentsMultiagent20261001Params::new()
      .workflows(BetaManagedAgentsMultiagentWorkflowsParams::enabled());
  let params = AgentCreateParams::builder()
      .name("Contract Reviewer")
      .model(BetaManagedAgentsModel::ClaudeOpus5_6)
      .system(system)
      .add_tool(toolset)
      .multiagent(multiagent)
      .build();
  let agent = client.beta().agents().create(params).await?;
  ```

  ```hcl Terraform
  resource "anthropic_beta_agent" "contract_reviewer" {
    name   = "Contract Reviewer"
    model  = { id = "claude-opus-5-6" }
    system = "You review contracts. When you're asked to review more than a few contracts, start a workflow run that reads them in parallel and combines the findings. Review one or two contracts yourself, without a run."
    tools = [
      {
        agent_toolset_20260401 = {
          configs = [
            { web_search = { enabled = false } },
            { web_fetch = { enabled = false } },
          ]
        }
      },
    ]
    multiagent = {
      multiagent_20261001 = {
        workflows = { enabled = {} }
      }
    }
  }
  ```
</CodeGroup>

To let a workflow use agents you’ve already created, list them in `workflows.predefined_agents`. The `subagents` and `advisor` settings go in the same `multiagent` block. To list subagents, see [Delegate to subagents](https://platform.claude.com/docs/en/managed-agents/multiagent-orchestration#delegate-to-subagents). To set an advisor, see [Give the session an advisor](https://platform.claude.com/docs/en/managed-agents/multiagent-orchestration#give-the-session-an-advisor). The following `multiagent` block lists one agent for workflows, lists two subagents, and sets an advisor:

```json
{
  "multiagent": {
    "type": "multiagent_20261001",
    "workflows": {
      "type": "enabled",
      "predefined_agents": [{ "type": "agent", "id": "agent_01Lm4cV8yQ2tNs7XbKdR5h" }]
    },
    "subagents": {
      "type": "enabled",
      "predefined_agents": [
        { "type": "agent", "id": "agent_01J8XkN5uT3vHpLqRfWdY2" },
        { "type": "agent", "id": "agent_01HqR2k7vXbZ9mNpL3wYcT" }
      ]
    },
    "advisor": { "type": "enabled", "model": "claude-opus-5-6" }
  }
}
```

You enable or disable each setting independently:

| Setting | What it turns on | Agents go in | Default |
| ----- | ----- | ----- | ----- |
| `workflows` | Dynamic workflows | `workflows.predefined_agents`, up to 20 | Enabled |
| `subagents` | Delegating to subagents: the agents you list, and inline agents that the agent defines itself | `subagents.predefined_agents`, up to 20 | Enabled |
| `advisor` | An advisor model | None. Set `model`. | Disabled |

For what goes in each list, and for how to allow only the agents that you list, see [Predefined and inline agents](https://platform.claude.com/docs/en/managed-agents/multiagent-orchestration#predefined-and-inline-agents).
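
The defaults and limits in the table can be checked locally before you send a request. This is a sketch of a client-side check, not the server’s validation; `effective_settings` is a hypothetical helper, and it covers only the rules shown in the table.

```python
# Defaults and the list limit come from the settings table.
DEFAULT_TYPES = {"workflows": "enabled", "subagents": "enabled", "advisor": "disabled"}
MAX_PREDEFINED_AGENTS = 20


def effective_settings(multiagent: dict) -> dict:
    """Hypothetical helper: report whether each setting ends up enabled or disabled."""
    state = {}
    for name, default_type in DEFAULT_TYPES.items():
        # A setting you leave out when creating the agent takes its default.
        setting = multiagent.get(name) or {"type": default_type}
        if len(setting.get("predefined_agents") or []) > MAX_PREDEFINED_AGENTS:
            raise ValueError(f"{name} lists more than {MAX_PREDEFINED_AGENTS} agents")
        if name == "advisor" and setting["type"] == "enabled" and not setting.get("model"):
            raise ValueError("an enabled advisor needs a model")
        state[name] = setting["type"]
    return state


advisor_block = {
    "type": "multiagent_20261001",
    "advisor": {"type": "enabled", "model": "claude-opus-5-6"},
}
print(effective_settings(advisor_block))
# {'workflows': 'enabled', 'subagents': 'enabled', 'advisor': 'enabled'}
```

A block that sets only `advisor` still has workflows and subagents enabled, so disable them explicitly if you don’t want them.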

Keep the following in mind:

* **Updating:** An update that keeps the `multiagent_20261001` type changes only what it sends:

  * A setting or field you leave out keeps its stored value.
  * A setting or field you send as `null` takes its default, and so does everything inside it, whatever you had stored.
  * A `predefined_agents` (java, php: `predefinedAgents`; csharp, go: `PredefinedAgents`) list you send replaces the stored list.
  * A setting you send with a different `type` replaces the stored setting, and the fields you leave out of it take their defaults.
  * Every object you send needs its `type`, and an enabled `advisor` (csharp, go: `Advisor`) needs its `model` (csharp, go: `Model`).

* **Turning it off:** Set `workflows` (csharp, go: `Workflows`) to `{"type": "disabled"}`. It stays off until an update turns it on again. Sending `null` turns it on, because its default is enabled. The same applies to `subagents` (csharp, go: `Subagents`).

* **Existing sessions:** A session copies the agent’s setting at creation time, so changing the agent later doesn’t affect sessions that already exist.

* **Agents you can list:** An agent that has `multiagent` (csharp, go: `Multiagent`) set can’t appear in another agent’s `predefined_agents` (java, php: `predefinedAgents`; csharp, go: `PredefinedAgents`) lists, either under `subagents` (csharp, go: `Subagents`) or under `workflows` (csharp, go: `Workflows`). An agent can list itself in either list with `{"type": "self"}`, which reads back as its own `id` and `version`.

* **Tool names:** The `ant__` prefix is reserved. If your agent already has a custom tool whose name starts with `ant__`, an update fails with a 400 error until you send `tools` (csharp, go: `Tools`) without that name. Creating a session also fails with a 400 error if its agent, or an agent in either list, has such a tool. Rename or remove the tool in the same update that turns dynamic workflows on. See [Custom tools](https://platform.claude.com/docs/en/managed-agents/tools#custom-tools).

* **Budget:** To cap the session’s spend, including runs, set a [session budget](https://platform.claude.com/docs/en/managed-agents/budgets) when you create the session. You can’t add one to an existing session. Runs pause when the session reaches the budget. They resume when you raise or remove the budget, unless an interrupt also paused them. See [Cost and budgets](https://platform.claude.com/docs/en/managed-agents/workflow-runs#cost-and-budgets).
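
The update rules and the reserved-prefix rule above can be modeled in a few lines, which helps when predicting what an update will store. This is a sketch of the documented behavior, not the server’s implementation: `apply_update`, `reserved_tool_names`, and the ID `agent_a` are hypothetical.

```python
import copy

# inline_agents defaults to enabled, and predefined_agents is empty by default.
DEFAULTS = {
    "workflows": {
        "type": "enabled",
        "inline_agents": {"type": "enabled"},
        "predefined_agents": [],
    },
    "subagents": {
        "type": "enabled",
        "inline_agents": {"type": "enabled"},
        "predefined_agents": [],
    },
    "advisor": {"type": "disabled"},
}


def apply_update(stored: dict, update: dict) -> dict:
    """Hypothetical model of an update that keeps the multiagent_20261001 type."""
    result = copy.deepcopy(stored)  # settings left out of the update keep their value
    for name, sent in update.items():
        if name == "type":
            continue
        default = copy.deepcopy(DEFAULTS[name])
        if sent is None:
            result[name] = default  # null resets the whole setting
            continue
        setting = result.get(name, default)
        if sent["type"] != setting["type"]:
            # A different type replaces the stored setting; omitted fields take defaults.
            setting = default if default["type"] == sent["type"] else {"type": sent["type"]}
        for field, value in sent.items():
            if value is not None:
                setting[field] = copy.deepcopy(value)  # a sent list replaces the stored one
            elif field in DEFAULTS[name]:
                setting[field] = copy.deepcopy(DEFAULTS[name][field])  # null field resets
            else:
                setting.pop(field, None)
        result[name] = setting
    return result


def reserved_tool_names(tools: list) -> list:
    """Hypothetical helper: names that use the reserved ant__ prefix."""
    return [tool["name"] for tool in tools if tool.get("name", "").startswith("ant__")]


stored = {
    "type": "multiagent_20261001",
    "workflows": {"type": "disabled"},
    "subagents": {"type": "enabled", "predefined_agents": [{"type": "agent", "id": "agent_a"}]},
    "advisor": {"type": "enabled", "model": "claude-opus-5-6"},
}
update = {"type": "multiagent_20261001", "workflows": None, "advisor": {"type": "disabled"}}
updated = apply_update(stored, update)
print(updated["workflows"])  # {'type': 'enabled', 'inline_agents': {'type': 'enabled'}, 'predefined_agents': []}
print(updated["advisor"])  # {'type': 'disabled'}
```

In this case, sending `null` for `workflows` turns it back on, the advisor’s stored `model` is dropped because its `type` changed, and `subagents` is unchanged because the update left it out.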

### Tell the agent when to use a run

Turning dynamic workflows on lets the agent start workflow runs, but the agent determines when to start one. To guide that choice, add an instruction to the agent’s system prompt. For example, the contract-review agent in [Turn on dynamic workflows](https://platform.claude.com/docs/en/managed-agents/multiagent-orchestration#turn-on-dynamic-workflows) uses this system prompt:

```text wrap
You review contracts. When you're asked to review more than a few contracts, start a workflow run that reads them in parallel and combines the findings. Review one or two contracts yourself, without a run.
```

To adapt it, name the tasks in your agent’s domain that call for a run, and the small tasks the agent should do itself. You can also guide how a run does the work, as in these examples:

* **How to split the work:** “In a run, use one agent per contract. Then have a second agent review every contract, not only the ones where the first agent found something, and look for what the first agent missed. Anything that fails the review gets redone and reviewed again.”
* **What to do when an agent fails:** “One agent failing must not fail the run. If an agent fails to read a contract, list that contract as not covered. When the run ends, tell me which contracts weren’t covered.”
* **A time limit:** “Give the run a one-hour time limit.”
* **Plan first:** “Before you start a run, describe its phases and how many agents each one runs. Then wait for my go-ahead.” There’s no approval step before a run starts, so nothing enforces this instruction beyond the agent following it.

Reserve runs for the tasks that need them, because every agent in a run uses tokens.
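
One way to keep this guidance manageable is to assemble the system prompt from separate pieces. This sketch reuses wording from this section; the variable names and the blank-line separator are arbitrary choices, not requirements.

```python
# When to start a run, and when the agent should work on its own.
when_to_run = (
    "You review contracts. When you're asked to review more than a few contracts, "
    "start a workflow run that reads them in parallel and combines the findings. "
    "Review one or two contracts yourself, without a run."
)

# Optional guidance on how a run does the work. These are instructions, not enforced settings.
run_guidance = [
    "One agent failing must not fail the run. If an agent fails to read a contract, "
    "list that contract as not covered. When the run ends, tell me which contracts "
    "weren't covered.",
    "Give the run a one-hour time limit.",
]

# Arbitrary choice: separate the pieces with blank lines.
system_prompt = "\n\n".join([when_to_run, *run_guidance])
print(system_prompt)
```

Pass the result as the agent’s `system` value.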

Then [create a session](https://platform.claude.com/docs/en/managed-agents/sessions) with the agent, as you would with any agent, and describe the work in a `user.message`. You can also ask for a run in that message.
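
As a sketch, a message that asks for a run directly might be built as follows. The `user.message` type comes from this page; the `content` layout of text blocks and the `contracts/` path are assumptions, so check the sessions documentation for the exact event shape and how to send it.

```python
import json

# Assumption: content is a list of text blocks.
event = {
    "type": "user.message",
    "content": [
        {
            "type": "text",
            # "contracts/" is a hypothetical location for the input files.
            "text": "Review every contract in contracts/. Use a workflow run for this.",
        }
    ],
}

payload = json.dumps(event)
print(payload)
```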

See [Workflow runs](https://platform.claude.com/docs/en/managed-agents/workflow-runs) for a run’s events, how to interrupt a session that has open runs, what changes while a run is open, and budgets and limits.

## Give the session an advisor

Enabling the `advisor` (csharp, go: `Advisor`) setting in the agent’s `multiagent` (csharp, go: `Multiagent`) block gives the session’s primary thread an **advisor:** a model it can consult mid-turn for strategic guidance, such as planning an approach, moving past an obstacle, or reviewing work before finishing. The setting is disabled by default. To enable it, set `advisor` (csharp, go: `Advisor`) to `{"type": "enabled", "model": "..."}`. The object has exactly two fields, `type` and `model`:

<CodeGroup defaultLanguage="CLI">
  ```bash cURL
  curl -fsS https://api.anthropic.com/v1/agents \
    -H "x-api-key: $ANTHROPIC_API_KEY" \
    -H "anthropic-version: 2026-10-21" \
    -H "anthropic-beta: managed-agents-2026-04-01" \
    -H "content-type: application/json" \
    -d '{
      "name": "Backend engineer",
      "model": "claude-sonnet-5",
      "system": "You implement backend features end to end. Consult the advisor before major backend design decisions.",
      "multiagent": {
        "type": "multiagent_20261001",
        "advisor": {"type": "enabled", "model": "claude-opus-5-6"}
      }
    }'
  ```

  <CodeGroupItem>
    ```bash CLI
    ant apply backend-engineer.md
    ```

    <File filename="backend-engineer.md">
      ```markdown
      ---
      name: Backend engineer
      model: claude-sonnet-5
      multiagent:
        type: multiagent_20261001
        advisor:
          type: enabled
          model: claude-opus-5-6
      ---

      You implement backend features end to end. Consult the advisor before major backend design decisions.
      ```
    </File>
  </CodeGroupItem>

  ```python Python
  agent = client.beta.agents.create(
      name="Backend engineer",
      model="claude-sonnet-5",
      system="You implement backend features end to end. Consult the advisor before major backend design decisions.",
      multiagent={
          "type": "multiagent_20261001",
          "advisor": {"type": "enabled", "model": "claude-opus-5-6"},
      },
  )
  print(agent.id)
  ```

  ```typescript TypeScript
  const agent = await client.beta.agents.create({
    name: "Backend engineer",
    model: "claude-sonnet-5",
    system:
      "You implement backend features end to end. Consult the advisor before major backend design decisions.",
    multiagent: {
      type: "multiagent_20261001",
      advisor: { type: "enabled", model: "claude-opus-5-6" }
    }
  });
  console.log(agent.id);
  ```

  ```csharp C#
  var agent = await client.Beta.Agents.Create(new()
  {
      Name = "Backend engineer",
      Model = BetaManagedAgentsModel.ClaudeSonnet5,
      System = "You implement backend features end to end. Consult the advisor before major backend design decisions.",
      Multiagent = new BetaManagedAgentsMultiagent20261001Params
      {
          Advisor = new BetaManagedAgentsMultiagentAdvisorEnabledParams { Model = "claude-opus-5-6" },
      },
  });
  Console.WriteLine(agent.ID);
  ```

  ```go Go
  agent, err := client.Beta.Agents.New(ctx, anthropic.BetaAgentNewParams{
  	Name:   "Backend engineer",
  	Model:  anthropic.BetaManagedAgentsModelConfigParams{ID: anthropic.BetaManagedAgentsModelClaudeSonnet5},
  	System: anthropic.String("You implement backend features end to end. Consult the advisor before major backend design decisions."),
  	Multiagent: anthropic.BetaManagedAgentsMultiagentParamsUnion{
  		OfMultiagent20261001: &anthropic.BetaManagedAgentsMultiagent20261001Params{
  			Advisor: anthropic.BetaManagedAgentsMultiagentAdvisorParamsUnion{
  				OfEnabled: &anthropic.BetaManagedAgentsMultiagentAdvisorEnabledParams{
  					Model: "claude-opus-5-6",
  				},
  			},
  		},
  	},
  })
  if err != nil {
  	panic(err)
  }
  fmt.Println(agent.ID)
  ```

  ```java Java
  var agent = client.beta().agents().create(
      AgentCreateParams.builder()
          .name("Backend engineer")
          .model(BetaManagedAgentsModel.CLAUDE_SONNET_5)
          .system("You implement backend features end to end. Consult the advisor before major backend design decisions.")
          .multiagent(BetaManagedAgentsMultiagent20261001Params.builder()
              .advisor(BetaManagedAgentsMultiagentAdvisorEnabledParams.builder()
                  .model("claude-opus-5-6")
                  .build())
              .build())
          .build()
  );
  IO.println(agent.id());
  ```

  ```php PHP
  $agent = $client->beta->agents->create(
      name: 'Backend engineer',
      model: BetaManagedAgentsModel::CLAUDE_SONNET_5,
      system: 'You implement backend features end to end. Consult the advisor before major backend design decisions.',
      multiagent: [
          'type' => 'multiagent_20261001',
          'advisor' => ['type' => 'enabled', 'model' => 'claude-opus-5-6'],
      ],
  );
  echo $agent->id, PHP_EOL;
  ```

  ```ruby Ruby
  agent = client.beta.agents.create(
    name: "Backend engineer",
    model: Anthropic::Beta::BetaManagedAgentsModel::CLAUDE_SONNET_5,
    system_: "You implement backend features end to end. Consult the advisor before major backend design decisions.",
    multiagent: {
      type: "multiagent_20261001",
      advisor: {type: "enabled", model: "claude-opus-5-6"}
    }
  )
  puts agent.id
  ```

  ```rust Rust
  let system = "You implement backend features end to end. \
                Consult the advisor before major backend design decisions.";
  let advisor = BetaManagedAgentsMultiagentAdvisorParams::enabled("claude-opus-5-6");
  let params = AgentCreateParams::builder()
      .name("Backend engineer")
      .model(BetaManagedAgentsModel::ClaudeSonnet5)
      .system(system)
      .multiagent(BetaManagedAgentsMultiagent20261001Params::new().advisor(advisor))
      .build();
  let agent = client.beta().agents().create(params).await?;
  println!("{}", agent.id);
  ```

  ```hcl Terraform
  resource "anthropic_beta_agent" "backend_engineer" {
    name   = "Backend engineer"
    model  = { id = "claude-sonnet-5" }
    system = "You implement backend features end to end. Consult the advisor before major backend design decisions."
    multiagent = {
      multiagent_20261001 = {
        advisor = {
          enabled = {
            model = "claude-opus-5-6"
          }
        }
      }
    }
  }
  ```
</CodeGroup>

This example sets only `advisor` (csharp, go: `Advisor`). The other two settings, `subagents` (csharp, go: `Subagents`) and `workflows` (csharp, go: `Workflows`), keep their defaults, so both are enabled, and the agent can also delegate to inline agents and start workflow runs. For an agent that consults an advisor and does all the work itself, set both to `{"type": "disabled"}`.
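
A minimal sketch of that advisor-only `multiagent` block, written as a Python dict. The keys and values come from this page; the variable name `advisor_only` is illustrative.

```python
import json

# Illustrative variable name. The agent consults an advisor but never hands work off.
advisor_only = {
    "type": "multiagent_20261001",
    "advisor": {"type": "enabled", "model": "claude-opus-5-6"},
    "subagents": {"type": "disabled"},  # no delegation to subagents
    "workflows": {"type": "disabled"},  # no workflow runs
}

print(json.dumps(advisor_only, indent=2))
```

Pass the dict as the `multiagent` argument when you create the agent.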

You can’t list the advisor in the `predefined_agents` (java, php: `predefinedAgents`; csharp, go: `PredefinedAgents`) list of `subagents` (csharp, go: `Subagents`) or `workflows` (csharp, go: `Workflows`). An enabled `advisor` (csharp, go: `Advisor`) reserves the name `anthropic.advisor`. While it is enabled, neither list can hold an agent literally named `anthropic.advisor`: the request is rejected with a 400 validation error.
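
To catch the name conflict before you send the request, you can check it on the client. This is a sketch, not an SDK feature: `conflicts_with_advisor` is a hypothetical helper, and it assumes you have already looked up the names of the agents in both lists.

```python
RESERVED_ADVISOR_NAME = "anthropic.advisor"


def conflicts_with_advisor(advisor: dict, listed_agent_names: list) -> bool:
    """Hypothetical helper: True if the reserved name is taken while the advisor is on."""
    # The name is reserved only while the advisor is enabled.
    if advisor.get("type") != "enabled":
        return False
    # Assumption: listed_agent_names holds names from both predefined_agents lists.
    return RESERVED_ADVISOR_NAME in listed_agent_names


enabled = {"type": "enabled", "model": "claude-opus-5-6"}
print(conflicts_with_advisor(enabled, ["reviewer", "anthropic.advisor"]))  # True
print(conflicts_with_advisor({"type": "disabled"}, ["anthropic.advisor"]))  # False
```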

The advisor model must meet a minimum capability level, and the agent’s own model must not be more capable than its advisor; models of equal capability can pair. An invalid pairing is rejected with a 400 validation error when the agent is saved, and again when a session is created. The pairing is also checked when each consultation starts: if it’s no longer valid, that consultation fails and the session continues. Valid pairings follow the advisor tool’s [model compatibility](https://platform.claude.com/docs/en/agents-and-tools/tool-use/advisor-tool#model-compatibility) table.
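
The pairing rule has two conditions, which this sketch spells out. The model names, ranks, and minimum rank are hypothetical placeholders, not real values; the model compatibility table is the source of truth for actual pairings.

```python
# Hypothetical names and ranks for illustration only (higher means more capable).
CAPABILITY_RANK = {"small-model": 1, "medium-model": 2, "large-model": 3}
MIN_ADVISOR_RANK = 2  # hypothetical minimum capability level for an advisor


def is_valid_pairing(agent_model: str, advisor_model: str) -> bool:
    """Hypothetical helper that mirrors the shape of the pairing rule."""
    advisor_rank = CAPABILITY_RANK[advisor_model]
    meets_minimum = advisor_rank >= MIN_ADVISOR_RANK
    # Equal capability is allowed; a more capable agent model is not.
    agent_not_stronger = CAPABILITY_RANK[agent_model] <= advisor_rank
    return meets_minimum and agent_not_stronger


print(is_valid_pairing("medium-model", "medium-model"))  # True: equal capability
print(is_valid_pairing("large-model", "medium-model"))  # False: agent is stronger
print(is_valid_pairing("small-model", "small-model"))  # False: advisor below minimum
```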

The advisor is also available as a [server tool on the Messages API](https://platform.claude.com/docs/en/agents-and-tools/tool-use/advisor-tool). The Managed Agents surface differs in configuration and delivery: the `advisor` (csharp, go: `Advisor`) setting has no `max_uses`, `max_tokens`, or `caching` fields, and advice arrives through thread events rather than `advisor_tool_result` blocks.

### How consultations work

Each consultation runs as a platform-spawned thread named `anthropic.advisor`, which terminates itself when the consultation completes. The advice is delivered to the primary thread as an `agent.thread_message_received` event.

You can identify a consultation’s events by the reserved name `anthropic.advisor`. The thread lifecycle events carry it as `agent_name` (java, php: `agentName`; csharp, go: `AgentName`), and the advice delivery carries it as `from_agent_name` (java, php: `fromAgentName`; csharp, go: `FromAgentName`). A consultation emits the standard thread events, typically in this order:

1. `session.thread_created`
2. `session.thread_status_running`
3. `agent.thread_message_received` (the advice)
4. `session.thread_status_idle` (`stop_reason: end_turn`)
5. `session.thread_status_terminated`

A consultation emits no `agent.tool_use` events, and no `agent.thread_message_sent` event appears on the session’s event stream. The platform composes the consultation input, so the agent doesn’t send it. If you list the advisor thread’s own events, the advice also appears there as an `agent.thread_message_sent` event. The advice delivery (event 3) is not guaranteed to arrive before the advisor thread’s idle and terminated events, so don’t treat those as a signal that the advice has already been delivered.
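
One way to stay independent of event order is to track “thread ended” and “advice received” separately. This minimal sketch assumes each event is a dict with the event name in `type` and the advice blocks in `content`; `ConsultationTracker` is a hypothetical class, and the sample events are trimmed and invented for illustration.

```python
ADVISOR = "anthropic.advisor"


class ConsultationTracker:
    """Hypothetical helper that follows a single consultation."""

    def __init__(self):
        self.advice = None
        self.thread_ended = False

    def handle(self, event: dict) -> None:
        kind = event["type"]  # assumption: the event name is in "type"
        if kind == "agent.thread_message_received" and event.get("from_agent_name") == ADVISOR:
            self.advice = event["content"]  # assumption: advice blocks are in "content"
        elif kind == "session.thread_status_terminated" and event.get("agent_name") == ADVISOR:
            # Termination says nothing about whether the advice has arrived yet.
            self.thread_ended = True


# Invented events in which the advice arrives after the thread terminates.
events = [
    {"type": "session.thread_created", "agent_name": ADVISOR},
    {"type": "session.thread_status_terminated", "agent_name": ADVISOR},
    {
        "type": "agent.thread_message_received",
        "from_agent_name": ADVISOR,
        "content": [{"type": "redacted"}],
    },
]

tracker = ConsultationTracker()
for event in events:
    tracker.handle(event)
    print(event["type"], tracker.thread_ended, tracker.advice is not None)
```

Don’t block indefinitely waiting for the advice event, because an interrupted consultation can end with no advice delivered.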

Whether your client can read the advice depends on the advisor model’s policy, which mirrors the [result variants](https://platform.claude.com/docs/en/agents-and-tools/tool-use/advisor-tool#result-variants) split on the Messages API advisor tool. An advisor model that returns plaintext results there delivers readable text here. One that returns redacted results delivers a `[{"type": "redacted"}]` placeholder on every client surface, while the agent still reads the full advice server-side.

The agent-creation example uses `claude-opus-5-6` as the advisor. It returns redacted results, so your client sees only the placeholder. To read the advice on the event stream, use an advisor that returns plaintext, such as Claude Opus 4.8. Some agent models pair only with redacted-result advisors; see the advisor tool’s [Model compatibility](https://platform.claude.com/docs/en/agents-and-tools/tool-use/advisor-tool#model-compatibility) section.

A model’s policy can change with no change to the API, so handle both `text` and `redacted` blocks. Advisor thinking is never surfaced. Clients cannot send `redacted` blocks themselves; an event containing one is rejected with a 400 validation error.
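
A minimal sketch of handling both block types when you display advice. It assumes a `text` block carries its string in a `text` field; `render_advice`, the placeholder wording, and the sample advice are hypothetical.

```python
def render_advice(blocks: list) -> str:
    """Hypothetical helper: turn advice blocks into a display string."""
    parts = []
    for block in blocks:
        if block["type"] == "text":
            parts.append(block["text"])  # assumption: the string is in "text"
        elif block["type"] == "redacted":
            # The agent read the advice server-side; the client only gets a placeholder.
            parts.append("[advice redacted]")
    return "\n".join(parts)


print(render_advice([{"type": "text", "text": "Add an index first."}]))  # Add an index first.
print(render_advice([{"type": "redacted"}]))  # [advice redacted]
```

Branching on the block type, rather than on the advisor model’s name, keeps the client working if a model’s policy changes.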

A failed or interrupted consultation never fails the agent’s turn: the agent continues after a generic notice that the consultation failed. A session-level `user.interrupt` during a consultation terminates the advisor thread with no advice delivered; a `user.interrupt` with the advisor thread’s `session_thread_id` (java: `sessionThreadId`; php: `sessionThreadID`; csharp, go: `SessionThreadID`) abandons only that consultation.
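
The two interrupts differ only in whether they carry `session_thread_id`. This sketch builds both payloads, assuming the event name goes in a `type` field; `build_interrupt` and the thread ID are hypothetical.

```python
from typing import Optional


def build_interrupt(session_thread_id: Optional[str] = None) -> dict:
    """Hypothetical helper that builds a user.interrupt event payload."""
    event = {"type": "user.interrupt"}  # assumption: the event name is in "type"
    if session_thread_id is not None:
        # Scoped to the advisor thread: abandons only that consultation.
        event["session_thread_id"] = session_thread_id
    return event


session_level = build_interrupt()  # session-level interrupt, no thread ID
advisor_scoped = build_interrupt("example-advisor-thread-id")  # hypothetical ID
print(session_level)
print(advisor_scoped)
```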

### Advisor threads

The advisor is not a subagent. The agent’s `list_agents` tool doesn’t show it, and `send_to_agent`, which sends a subagent a follow-up message, can’t reach it. Only the session’s primary thread can consult it; subagents can’t.

Advisor threads are exempt from the 25-child-thread limit. They appear in the session’s [thread list](https://platform.claude.com/docs/en/managed-agents/session-threads). Their `agent` is the advisor form, `{"type": "advisor", "model": ...}`, with the model you configured, and their `parent_thread_id` is the primary thread’s ID.
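
Because advisor threads share the thread list with other child threads, you may want to separate them. A minimal sketch, assuming each thread is a dict with `id`, `agent`, and `parent_thread_id`; `split_child_threads`, the IDs, and the non-advisor `agent` shape are hypothetical.

```python
def split_child_threads(threads: list, primary_id: str) -> tuple:
    """Hypothetical helper: return (advisor_threads, other_child_threads)."""
    advisors, others = [], []
    for thread in threads:
        if thread.get("parent_thread_id") != primary_id:
            continue  # skips the primary thread and anything not parented to it
        # Advisor threads are marked by the advisor form of the "agent" field.
        bucket = advisors if thread["agent"]["type"] == "advisor" else others
        bucket.append(thread)
    return advisors, others


# Invented, trimmed thread records.
threads = [
    {"id": "primary", "agent": {"type": "agent"}, "parent_thread_id": None},
    {"id": "child-1", "agent": {"type": "agent"}, "parent_thread_id": "primary"},
    {
        "id": "child-2",
        "agent": {"type": "advisor", "model": "claude-opus-5-6"},
        "parent_thread_id": "primary",
    },
]

advisors, others = split_child_threads(threads, "primary")
print(len(advisors), len(others))  # 1 1
```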

Prompt caching on the advisor’s side is automatic; there is nothing to configure. Consultations are billed at the advisor model’s rates, and their tokens appear in the advisor thread’s usage and in the session’s usage totals. They also count against a [session budget](https://platform.claude.com/docs/en/managed-agents/budgets), at the advisor model’s list price. Each consultation sends the advisor the primary thread’s conversation so far, so consultations late in a long session use more input tokens.
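
A rough worked example of why timing matters. The token counts are hypothetical, the price is the base input rate of Claude Opus 5.6, and the estimate ignores output tokens and prompt caching, so treat it as an illustration of the growth rather than a billing formula.

```python
PRICE_PER_MILLION_INPUT = 4.0  # Claude Opus 5.6 base input price in USD


def estimate_input_cost(conversation_tokens: list) -> float:
    """Hypothetical estimate: each consultation resends the conversation so far."""
    return sum(conversation_tokens) * PRICE_PER_MILLION_INPUT / 1_000_000


# Invented conversation lengths at the moment of each consultation.
early = [5_000, 10_000, 15_000]  # 30,000 input tokens in total
late = [80_000, 120_000, 160_000]  # 360,000 input tokens in total

print(f"{estimate_input_cost(early):.2f}")  # 0.12
print(f"{estimate_input_cost(late):.2f}")  # 1.44
```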

### Removing the advisor

To remove the advisor, [update the agent](https://platform.claude.com/docs/en/managed-agents/agent-setup#update-an-agent) with `advisor` (csharp, go: `Advisor`) set to `{"type": "disabled"}`. On an agent that already has the `multiagent_20261001` type, a setting that the update leaves out keeps its stored value, so you don’t need to send `subagents` (csharp, go: `Subagents`) or `workflows` (csharp, go: `Workflows`) again. For the same reason, an update that leaves `advisor` (csharp, go: `Advisor`) out keeps the advisor. Before you change an existing agent’s `multiagent.type`, see [how to move an agent to this type](https://platform.claude.com/docs/en/managed-agents/multiagent-orchestration#move-from-the-coordinator-type).
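
A sketch of the `multiagent` block such an update could send, with a local dict merge standing in for the server’s behavior. The stored values are illustrative.

```python
# Illustrative stored block on an agent that already has this type.
stored = {
    "type": "multiagent_20261001",
    "subagents": {"type": "disabled"},
    "workflows": {"type": "enabled"},
    "advisor": {"type": "enabled", "model": "claude-opus-5-6"},
}

# The update sends "type" and only the changed setting.
update = {"type": "multiagent_20261001", "advisor": {"type": "disabled"}}

# Stand-in for the server: settings the update leaves out keep their stored values.
result = {**stored, **update}
print(result["advisor"])  # {'type': 'disabled'}
print(result["subagents"])  # {'type': 'disabled'}
print(result["workflows"])  # {'type': 'enabled'}
```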

## Move from the `coordinator` type

Like `multiagent_20261001`, the `coordinator` type lets an agent delegate to subagents that you list and consult an advisor model. With the `coordinator` type, the agent can’t start workflow runs or define subagents itself. The API accepts both types.

To move an agent to `multiagent_20261001`, [update the agent](https://platform.claude.com/docs/en/managed-agents/agent-setup#update-an-agent) with a `multiagent` block of that type:

1. Set `type` to `"multiagent_20261001"`.
2. In `subagents.predefined_agents`, list the agents that the agent can call. The entries keep the form they have in the `coordinator` block.
3. If the agent has an advisor, set `advisor` to `{"type": "enabled", "model": "..."}` with the advisor’s model.
4. Send the whole block in one update.

For example, this block gives an agent two subagents and an advisor:

```json
{
  "multiagent": {
    "type": "multiagent_20261001",
    "subagents": {
      "type": "enabled",
      "predefined_agents": [
        { "type": "agent", "id": "agent_01J8XkN5uT3vHpLqRfWdY2" },
        { "type": "agent", "id": "agent_01HqR2k7vXbZ9mNpL3wYcT" }
      ]
    },
    "advisor": { "type": "enabled", "model": "claude-opus-5-6" }
  }
}
```

That block leaves out `workflows` and `subagents.inline_agents`, so both take their default, which is enabled. As a result, the moved agent can also start workflow runs and define subagents itself. To keep either one off, set it to `{"type": "disabled"}` in the same update. See [Turn on dynamic workflows](https://platform.claude.com/docs/en/managed-agents/multiagent-orchestration#turn-on-dynamic-workflows) and [Predefined and inline agents](https://platform.claude.com/docs/en/managed-agents/multiagent-orchestration#predefined-and-inline-agents).

If the agent has an advisor and no subagents, set `subagents` to `{"type": "disabled"}` to keep delegation off. A request that disables `subagents.inline_agents` and lists no agents fails with a 400 error.
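
These rules can be sketched as a builder that keeps the moved agent close to its `coordinator` behavior, with no workflow runs and no inline agents. `build_move_block` is a hypothetical helper, not part of the SDK; the keys, values, and agent ID come from this page.

```python
from typing import Optional


def build_move_block(predefined_agents: list, advisor_model: Optional[str] = None) -> dict:
    """Hypothetical helper: build a block that leaves workflows and inline agents off."""
    block = {"type": "multiagent_20261001", "workflows": {"type": "disabled"}}
    if predefined_agents:
        block["subagents"] = {
            "type": "enabled",
            "predefined_agents": predefined_agents,
            "inline_agents": {"type": "disabled"},
        }
    else:
        # Disabling inline_agents with no listed agents fails with a 400 error,
        # so turn off delegation as a whole instead.
        block["subagents"] = {"type": "disabled"}
    if advisor_model is not None:
        block["advisor"] = {"type": "enabled", "model": advisor_model}
    return block


with_subagent = build_move_block(
    [{"type": "agent", "id": "agent_01J8XkN5uT3vHpLqRfWdY2"}], "claude-opus-5-6"
)
advisor_only = build_move_block([], "claude-opus-5-6")
print(with_subagent["subagents"]["inline_agents"])  # {'type': 'disabled'}
print(advisor_only["subagents"])  # {'type': 'disabled'}
```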

The update that moves the agent replaces the whole `multiagent` block, so send the list of agents and the advisor again, as the JSON example does. Any setting you leave out takes its default:

* **`subagents.predefined_agents`:** The list is empty, so the agent loses the subagents that you listed.
* **`advisor`:** The advisor is disabled.

Once the agent has the `multiagent_20261001` type, a setting that a later update leaves out keeps its stored value.
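
The difference between the moving update and later updates can be modeled locally. This is a simplified sketch, not the server’s implementation: `apply_update` is hypothetical, it merges at the top level only, and the stored `coordinator` block is trimmed to its `type`.

```python
import copy

NEW_TYPE = "multiagent_20261001"
# Defaults described on this page (other nested settings omitted for brevity).
DEFAULTS = {
    "subagents": {"type": "enabled", "predefined_agents": []},
    "workflows": {"type": "enabled"},
    "advisor": {"type": "disabled"},
}


def apply_update(stored: dict, update: dict) -> dict:
    """Hypothetical model of an update that sends a multiagent_20261001 block."""
    # Already on the new type: omitted settings keep their stored values.
    # Moving from another type: omitted settings fall back to their defaults.
    base = stored if stored["type"] == NEW_TYPE else DEFAULTS
    return {**copy.deepcopy(base), **update}


advisor = {"type": "enabled", "model": "claude-opus-5-6"}

forgot = apply_update({"type": "coordinator"}, {"type": NEW_TYPE})
print(forgot["advisor"])  # {'type': 'disabled'}

moved = apply_update({"type": "coordinator"}, {"type": NEW_TYPE, "advisor": advisor})
later = apply_update(moved, {"type": NEW_TYPE, "workflows": {"type": "disabled"}})
print(later["advisor"]["type"])  # enabled
```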

The update doesn’t change sessions that already exist. To use the new block, create a session after the update.

## Availability

Multiagent orchestration is in beta on every model.

### API support

#### Claude API, [Claude Platform on AWS](https://platform.claude.com/docs/en/build-with-claude/claude-platform-on-aws), [Claude Models on Google Cloud (Anthropic managed)](https://platform.claude.com/docs/en/build-with-claude/claude-models-on-google-cloud/anthropic-managed)

| API | Status | Models |
| ----- | ----- | ----- |
| [Managed Agents](https://platform.claude.com/docs/en/managed-agents/overview) | Beta | [All models](https://platform.claude.com/docs/en/models/overview) |

#### [Amazon Bedrock](https://platform.claude.com/docs/en/build-with-claude/claude-in-amazon-bedrock)

| API | Status | Models |
| ----- | ----- | ----- |
| [Managed Agents](https://platform.claude.com/docs/en/managed-agents/overview) | Beta<sup>1</sup> | All models |

1. On Amazon Bedrock, the agent’s `multiagent` block takes only the `coordinator` type. The `multiagent_20261001` type and advisor models are not available.

### Required beta headers

[Beta headers overview](https://platform.claude.com/docs/en/api/beta-headers)

Beta headers allow you to access experimental features and new model capabilities before they become part of the standard API.

* `managed-agents-2026-04-01`

### Data handling

[Data handling overview](https://platform.claude.com/docs/en/manage-claude/api-and-data-retention#feature-eligibility)

| Item | Zero data retention | HIPAA |
| ----- | ----- | ----- |
| Status | Not eligible | Not eligible |
| Details | Not eligible for ZDR, except for self-hosted Managed Agents under Legacy ZDR. Sessions are stateful resources; transcripts persist until you delete them. [Learn more](https://platform.claude.com/docs/en/managed-agents/self-hosted-data-and-access#how-long-data-is-kept) | Not eligible for HIPAA. Applies to all Managed Agents sub-features. |

Applicable endpoints:

* `/v1/agents`
* `/v1/sessions`
* `/v1/environments`