---
title: Scheduled deployments
url: https://platform.claude.com/docs/en/managed-agents/scheduled-deployments
description: "Create and manage deployments with the Claude API: run an agent on a recurring cron schedule and inspect its run history."
featureMetadata:
  topic:
    title: Managed Agents
    url: https://platform.claude.com/docs/en/managed-agents/overview
  status: beta
  betaHeader: managed-agents-2026-04-01
  zdr:
    eligibility: not-eligible
    note: Not eligible for ZDR, except for self-hosted Managed Agents under Legacy ZDR. Sessions are stateful resources; transcripts persist until you delete them.
  supportedModels:
    - claude-fable-5-2
    - claude-mythos-5-2
    - claude-fable-5-1
    - claude-mythos-5-1
    - claude-fable-5
    - claude-mythos-5
    - claude-mythos-preview
    - claude-opus-5-6
    - claude-opus-5-5
    - claude-opus-5
    - claude-sonnet-5-6
    - claude-sonnet-5-5
    - claude-sonnet-5
    - claude-haiku-5-5
    - claude-haiku-4-5-20251001
    - claude-opus-4-8
    - claude-opus-4-7
    - claude-opus-4-6
    - claude-sonnet-4-6
    - claude-opus-4-5-20251101
  supportedPlatforms:
    Claude API: beta
    Claude Platform on AWS: beta
    Claude Models on Google Cloud (Anthropic managed): beta
---

A **scheduled deployment** allows an [agent](https://platform.claude.com/docs/en/managed-agents/agent-setup) to start [sessions](https://platform.claude.com/docs/en/managed-agents/sessions) autonomously, so the agent can complete tasks on a predictable cadence. You create and manage deployments with the Deployments API, part of the Claude API.

For the launch context and examples of what teams run on schedules, see [scheduled deployments and vaults in Claude Managed Agents](https://claude.com/blog/whats-new-in-claude-managed-agents) on the blog.

## Create a scheduled deployment

When you create a deployment, you pass the [session configuration](https://platform.claude.com/docs/en/managed-agents/sessions) that each run needs, plus a `schedule` (csharp, go: `Schedule`).

* Deployments require [agent configuration](https://platform.claude.com/docs/en/managed-agents/agent-setup) and [environment configuration](https://platform.claude.com/docs/en/managed-agents/environments), and optionally accept [files](https://platform.claude.com/docs/en/managed-agents/files), [GitHub](https://platform.claude.com/docs/en/managed-agents/github), [memory stores](https://platform.claude.com/docs/en/managed-agents/memory), and [vaults](https://platform.claude.com/docs/en/managed-agents/vaults). A deployment that targets a [self-hosted environment](https://platform.claude.com/docs/en/managed-agents/self-hosted-sandboxes-memory) can attach memory stores; `file` and `github_repository` resources require a cloud environment. The Claude Console deployment form does not currently offer memory stores for self-hosted environments; attach them through the API or the SDK instead.
* Deployments also require at least one initial event, a `user.message` or `user.define_outcome`, that starts each session’s work. In a deployment file for `ant apply`, the text below the frontmatter becomes that `user.message`.
* In the `schedule` (csharp, go: `Schedule`), you define a cron `expression` (csharp, go: `Expression`) and a `timezone` (csharp, go: `Timezone`). The finest supported granularity is one minute.

<Note>
  On [Claude Platform on AWS](https://platform.claude.com/docs/en/build-with-claude/claude-platform-on-aws), each run creates its session as an IAM role in your AWS account. When you create the agent, set `execution_identity` to `{"type": "aws_role", "role_arn": "arn:aws:iam::123456789012:role/example-role"}`. You can set the role only when you create the agent, and not in the Claude Console. If an agent has no role, create another agent with one. Creating a deployment for an agent without this field returns a 400 error.

  * **Trust policy:** Allow the `aws-external-anthropic.amazonaws.com` service principal to call `sts:AssumeRole` and `sts:SetSourceIdentity`.
  * **Role permissions:** Allow `aws-external-anthropic:CreateSession`, `sts:GetWebIdentityToken`, and `sts:TagGetWebIdentityToken`.
  * **Caller permissions:** The IAM principal that sets the role on the agent needs `iam:PassRole` on that role. The role must be in the same AWS account. No [managed policy](https://platform.claude.com/docs/en/api/claude-platform-on-aws-iam-actions#managed-policies) grants `iam:PassRole`.
</Note>
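
As a minimal sketch, the three AWS requirements can be written as IAM policy documents. The service principal, actions, and placeholder role ARN come from the note; the `policy` helper is hypothetical, and `"Resource": "*"` on the role permissions is an assumption that you might want to narrow for your account.

```python
import json

# Placeholder ARN; replace it with a role in your own AWS account.
ROLE_ARN = "arn:aws:iam::123456789012:role/example-role"


def policy(statement: dict) -> dict:
    """Hypothetical helper: wrap one Allow statement in an IAM policy document."""
    return {"Version": "2012-10-17", "Statement": [{"Effect": "Allow", **statement}]}


# Attached to the role as its trust policy: who can assume it.
trust_policy = policy({
    "Principal": {"Service": "aws-external-anthropic.amazonaws.com"},
    "Action": ["sts:AssumeRole", "sts:SetSourceIdentity"],
})

# Attached to the role as a permissions policy: what it can do.
role_permissions = policy({
    "Action": [
        "aws-external-anthropic:CreateSession",
        "sts:GetWebIdentityToken",
        "sts:TagGetWebIdentityToken",
    ],
    "Resource": "*",  # Assumption: unscoped for brevity.
})

# Attached to the principal that creates the agent, scoped to this one role.
caller_permissions = policy({"Action": "iam:PassRole", "Resource": ROLE_ARN})

# Passed as `execution_identity` when the agent is created.
execution_identity = {"type": "aws_role", "role_arn": ROLE_ARN}

print(json.dumps(trust_policy, indent=2))
```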

The following example creates a deployment:

<CodeGroup defaultLanguage="CLI">
  ```bash cURL
  curl --fail-with-body -sS "https://api.anthropic.com/v1/deployments?beta=true" \
    -H "x-api-key: $ANTHROPIC_API_KEY" \
    -H "anthropic-version: 2026-10-21" \
    -H "anthropic-beta: managed-agents-2026-04-01" \
    -H "content-type: application/json" \
    -d '{
      "name": "Weekly compliance scan",
      "agent": "'"$AGENT_ID"'",
      "environment_id": "'"$ENVIRONMENT_ID"'",
      "initial_events": [
        {"type": "user.message", "content": [{"type": "text", "text": "Run the weekly compliance scan."}]}
      ],
      "schedule": {
        "type": "cron",
        "expression": "0 20 * * 5",
        "timezone": "America/New_York"
      }
    }'
  ```

  <CodeGroupItem>
    ```bash CLI
    ant apply deployment.md
    ```

    <File filename="deployment.md">
      ```markdown
      ---
      name: Weekly compliance scan
      agent: agent_011CYm1BLqPXpQRk5khsSXrs
      environment_id: env_01595EKxaaTTGwwY3kyXdtbs
      schedule:
        type: cron
        expression: "0 20 * * 5"
        timezone: America/New_York
      ---

      Run the weekly compliance scan.
      ```
    </File>

    [`ant apply`](https://platform.claude.com/docs/en/cli-sdks-libraries/cli/apply) prints the new deployment’s ID and records it in `claude-lock.json`. To see the deployment object, run `ant beta:deployments retrieve`.
  </CodeGroupItem>

  ```python Python
  deployment = client.beta.deployments.create(
      name="Weekly compliance scan",
      agent=agent.id,
      environment_id=environment.id,
      initial_events=[
          {
              "type": "user.message",
              "content": [{"type": "text", "text": "Run the weekly compliance scan."}],
          },
      ],
      schedule={
          "type": "cron",
          "expression": "0 20 * * 5",
          "timezone": "America/New_York",
      },
  )
  ```

  ```typescript TypeScript
  const deployment = await client.beta.deployments.create({
    name: "Weekly compliance scan",
    agent: agent.id,
    environment_id: environment.id,
    initial_events: [
      {
        type: "user.message",
        content: [{ type: "text", text: "Run the weekly compliance scan." }]
      }
    ],
    schedule: {
      type: "cron",
      expression: "0 20 * * 5",
      timezone: "America/New_York"
    }
  });
  ```

  ```csharp C#
  var deployment = await client.Beta.Deployments.Create(new()
  {
      Name = "Weekly compliance scan",
      Agent = agent.ID,
      EnvironmentID = environment.ID,
      InitialEvents =
      [
          new BetaManagedAgentsUserMessageEventParams
          {
              Content = [new BetaManagedAgentsTextBlock { Text = "Run the weekly compliance scan." }],
          },
      ],
      Schedule = new BetaManagedAgentsScheduleParams
      {
          Expression = "0 20 * * 5",
          Timezone = "America/New_York",
      },
  });
  ```

  ```go Go
  deployment, err := client.Beta.Deployments.New(ctx, anthropic.BetaDeploymentNewParams{
  	Name:          "Weekly compliance scan",
  	Agent:         anthropic.BetaDeploymentNewParamsAgentUnion{OfString: anthropic.String(agent.ID)},
  	EnvironmentID: environment.ID,
  	InitialEvents: []anthropic.BetaManagedAgentsDeploymentInitialEventParamsUnion{{
  		OfUserMessage: &anthropic.BetaManagedAgentsUserMessageEventParams{
  			Content: []anthropic.BetaManagedAgentsUserMessageEventParamsContentUnion{{
  				OfText: &anthropic.BetaManagedAgentsTextBlockParam{
  					Text: "Run the weekly compliance scan.",
  				},
  			}},
  		},
  	}},
  	Schedule: anthropic.BetaManagedAgentsScheduleParams{
  		Expression: "0 20 * * 5",
  		Timezone:   "America/New_York",
  	},
  })
  if err != nil {
  	panic(err)
  }
  ```

  ```java Java
  var deployment = client.beta().deployments().create(
      DeploymentCreateParams.builder()
          .name("Weekly compliance scan")
          .agent(agent.id())
          .environmentId(environment.id())
          .addInitialEvent(
              BetaManagedAgentsUserMessageEventParams.builder()
                  .addTextContent("Run the weekly compliance scan.")
                  .build()
          )
          .schedule(
              BetaManagedAgentsScheduleParams.builder()
                  .expression("0 20 * * 5")
                  .timezone("America/New_York")
                  .build()
          )
          .build()
  );
  ```

  ```php PHP
  $deployment = $client->beta->deployments->create(
      name: 'Weekly compliance scan',
      agent: $agent->id,
      environmentID: $environment->id,
      initialEvents: [
          [
              'type' => 'user.message',
              'content' => [['type' => 'text', 'text' => 'Run the weekly compliance scan.']],
          ],
      ],
      schedule: [
          'type' => 'cron',
          'expression' => '0 20 * * 5',
          'timezone' => 'America/New_York',
      ],
  );
  ```

  ```ruby Ruby
  deployment = client.beta.deployments.create(
    name: "Weekly compliance scan",
    agent: agent.id,
    environment_id: environment.id,
    initial_events: [
      {
        type: "user.message",
        content: [{type: "text", text: "Run the weekly compliance scan."}]
      }
    ],
    schedule: {
      type: "cron",
      expression: "0 20 * * 5",
      timezone: "America/New_York"
    }
  )
  ```

  ```rust Rust
  let task = "Run the weekly compliance scan.";
  let event = BetaManagedAgentsDeploymentInitialEventParams::user_message(task);
  let schedule = BetaManagedAgentsCronScheduleParams::builder()
      .expression("0 20 * * 5")
      .timezone("America/New_York")
      .build();

  let params = DeploymentCreateParams::builder()
      .name("Weekly compliance scan")
      .agent(&agent.id)
      .environment_id(&environment.id)
      .add_initial_event(event)
      .schedule(schedule)
      .build();
  let deployment = client.beta().deployments().create(params).await?;
  ```

  ```hcl Terraform
  resource "anthropic_beta_deployment" "weekly_compliance_scan" {
    name = "Weekly compliance scan"
    agent = {
      agent = { id = "agent_011CYm1BLqPXpQRk5khsSXrs" }
      # or { id = anthropic_beta_agent.<name>.id, version = anthropic_beta_agent.<name>.version }
    }
    environment_id = "env_01595EKxaaTTGwwY3kyXdtbs" # or anthropic_beta_environment.<name>.id
    schedule = {
      cron = {
        expression = "0 20 * * 5"
        timezone   = "America/New_York"
      }
    }
    initial_events = [
      {
        user_message = {
          content = [
            { text = { text = "Run the weekly compliance scan." } },
          ]
        }
      },
    ]
  }
  ```
</CodeGroup>

The response is a deployment object whose `schedule.upcoming_runs_at` lists the next fire times. Use them to confirm that the schedule is set correctly.

```json
{
  "id": "depl_01xyz",
  "status": "active",
  "paused_reason": null,
  "schedule": {
    "type": "cron",
    "expression": "0 20 * * 5",
    "timezone": "America/New_York",
    "last_run_at": null,
    "upcoming_runs_at": [
      "2026-05-09T00:00:00Z",
      "2026-05-16T00:00:00Z",
      "2026-05-23T00:00:00Z"
    ]
  }
}
```
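
The timestamps in this response are in UTC, so a Friday evening schedule in New York shows up as Saturday midnight. One way to check them is to convert each back to the deployment's timezone, as in this sketch. The `local_fire_times` helper is hypothetical, and it assumes the `schedule` object has been parsed into a dictionary.

```python
from datetime import datetime
from zoneinfo import ZoneInfo

# Fields copied from the example response.
schedule = {
    "timezone": "America/New_York",
    "upcoming_runs_at": [
        "2026-05-09T00:00:00Z",
        "2026-05-16T00:00:00Z",
        "2026-05-23T00:00:00Z",
    ],
}


def local_fire_times(schedule: dict) -> list:
    """Hypothetical helper: convert UTC fire times to the schedule's timezone."""
    tz = ZoneInfo(schedule["timezone"])
    return [
        # Python versions before 3.11 do not parse a trailing "Z".
        datetime.fromisoformat(ts.replace("Z", "+00:00")).astimezone(tz)
        for ts in schedule["upcoming_runs_at"]
    ]


for fire_time in local_fire_times(schedule):
    # First line printed: Fri 2026-05-08 20:00 EDT
    print(fire_time.strftime("%a %Y-%m-%d %H:%M %Z"))
```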

The upcoming run timestamps reflect the exact schedule configured. However, to distribute load, actual execution applies jitter of up to 15 percent of the interval between runs, with a minimum of 5 seconds and a maximum of 9 minutes.
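
If you alert on late runs, it can help to estimate the largest jitter to expect for a given schedule. This sketch assumes the bound is 15 percent of the interval, clamped between 5 seconds and 9 minutes; `max_jitter` is a hypothetical helper, not the scheduler's implementation.

```python
from datetime import timedelta


def max_jitter(interval: timedelta) -> timedelta:
    """Hypothetical helper: estimate the upper bound on jitter for an interval."""
    # Assumption: the 5-second and 9-minute limits clamp the 15 percent value.
    return max(timedelta(seconds=5), min(interval * 15 / 100, timedelta(minutes=9)))


print(max_jitter(timedelta(minutes=1)))  # 0:00:09
print(max_jitter(timedelta(weeks=1)))  # 0:09:00
```

Under this reading, any schedule that runs hourly or less often reaches the 9-minute cap.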

Each organization can have up to **1,000 scheduled deployments**. Contact Anthropic support if you need more.

See the [Create Deployment](https://platform.claude.com/docs/en/api/beta/deployments/create) reference for all parameters and the response schema.

### Cron and timezone semantics

* **Expression:** Standard POSIX cron (`minute hour day-of-month month day-of-week`). You can generate and validate these cron expressions in the [Claude Console](https://platform.claude.com/workspaces/default/agents/deployments).
* **Timezone:** IANA timezone identifier (for example, `"America/Los_Angeles"`).
* **DST:** Cron schedules use literal wall-clock matching, so `"0 20 * * *"` in `America/New_York` fires at 8:00 PM local time regardless of whether EST or EDT is in effect.

<Note>
  Wall-clock times that do not exist on a spring-forward day (such as 2 AM) do not fire. Wall-clock times that occur twice on a fall-back day fire twice. If missed or duplicate runs are unacceptable, schedule outside the 1–3 AM local window or use UTC.
</Note>
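
To check a candidate time before you schedule it, you can count how many real instants match it on a given date. This is a minimal sketch of literal wall-clock matching using the standard library; `matching_instants` is a hypothetical helper and does not reproduce the scheduler itself.

```python
from datetime import datetime, timezone
from zoneinfo import ZoneInfo


def matching_instants(wall_clock: datetime, tz_name: str) -> list:
    """Hypothetical helper: UTC instants that show `wall_clock` in the timezone."""
    tz = ZoneInfo(tz_name)
    instants = set()
    for fold in (0, 1):  # fold selects the first or second pass of a repeated time
        utc = wall_clock.replace(tzinfo=tz, fold=fold).astimezone(timezone.utc)
        # A skipped time does not survive the round trip back to local time.
        if utc.astimezone(tz).replace(tzinfo=None) == wall_clock:
            instants.add(utc)
    return sorted(instants)


ny = "America/New_York"
print(len(matching_instants(datetime(2026, 3, 8, 2, 30), ny)))  # 0 (spring forward)
print(len(matching_instants(datetime(2026, 11, 1, 1, 30), ny)))  # 2 (fall back)
print(len(matching_instants(datetime(2026, 11, 1, 20, 0), ny)))  # 1
```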

### Set a budget on each run

Pass the optional `budget` (csharp, go: `Budget`) object when you create or update the deployment. It takes the same shape as a [session budget](https://platform.claude.com/docs/en/managed-agents/budgets). The deployment copies the cap onto each session it starts, so the budget bounds every run separately rather than acting as a cumulative ceiling across runs: a deployment with a `"2000"` cap can spend up to about $20 USD on every run.
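
Because the cap applies per run, a rough ceiling on total spend is the cap times the number of runs. This sketch assumes `amount` is in cents, inferred from `"2000"` meaning about $20 USD; `approx_ceiling_usd` is a hypothetical helper.

```python
from decimal import Decimal

budget = {"type": "limit", "max_list_cost": {"amount": "2000", "currency": "USD"}}


def approx_ceiling_usd(budget: dict, runs: int) -> Decimal:
    """Hypothetical helper: approximate list-cost ceiling across `runs` runs."""
    cents = Decimal(budget["max_list_cost"]["amount"])  # Assumption: cents.
    return cents / 100 * runs


# A weekly schedule over 52 weeks.
print(approx_ceiling_usd(budget, runs=52))  # 1040
```

Treat the result as an estimate: the per-run cap is approximate, and manual runs add to the run count.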

A session started by the deployment behaves like any other budgeted session. It pauses with `budget_reached` when its own list cost [reaches the cap](https://platform.claude.com/docs/en/managed-agents/budgets#when-a-session-reaches-its-budget). Changing the deployment’s budget applies to runs started afterward. A session already running keeps the cap it started with, which you can [change through the session itself](https://platform.claude.com/docs/en/managed-agents/session-operations#updating-the-session-budget). You can remove a deployment’s budget with `"budget": null` (python: `budget=None`; typescript: `budget: null`; ruby: `budget: nil`; go: `Budget: param.NullStruct[anthropic.BetaManagedAgentsBudgetLimitParam]()`; java: `.budget(Optional.empty())`; csharp: `Budget = null`; php: `requestOptions: ['extraBodyParams' => ['budget' => null]]`; cli: `--budget null`; rust: `.budget(Nullable::Null)`). Unlike with a session, you can set one again later.

The following example sets a budget on an existing deployment:

<CodeGroup defaultLanguage="CLI">
  ```bash cURL
  curl --fail-with-body -sS "https://api.anthropic.com/v1/deployments/$DEPLOYMENT_ID?beta=true" \
    -H "x-api-key: $ANTHROPIC_API_KEY" \
    -H "anthropic-version: 2026-10-21" \
    -H "anthropic-beta: managed-agents-2026-04-01" \
    -H "content-type: application/json" \
    -d '{
      "budget": {
        "type": "limit",
        "max_list_cost": {"amount": "2000", "currency": "USD"}
      }
    }'
  ```

  <CodeGroupItem>
    ```bash CLI
    ant apply deployment.md
    ```

    <File filename="deployment.md">
      ```markdown
      ---
      name: Weekly compliance scan
      agent: agent_011CYm1BLqPXpQRk5khsSXrs
      environment_id: env_01595EKxaaTTGwwY3kyXdtbs
      schedule:
        type: cron
        expression: "0 20 * * 5"
        timezone: America/New_York
      budget:
        type: limit
        max_list_cost:
          amount: "2000"
          currency: USD
      ---

      Run the weekly compliance scan.
      ```
    </File>
  </CodeGroupItem>

  ```python Python
  updated_deployment = client.beta.deployments.update(
      deployment.id,
      budget={
          "type": "limit",
          "max_list_cost": {"amount": "2000", "currency": "USD"},
      },
  )
  print(updated_deployment.budget.max_list_cost.amount)  # 2000
  ```

  ```typescript TypeScript
  const updatedDeployment = await client.beta.deployments.update(deployment.id, {
    budget: {
      type: "limit",
      max_list_cost: { amount: "2000", currency: "USD" }
    }
  });
  console.log(updatedDeployment.budget?.max_list_cost.amount); // 2000
  ```

  ```csharp C#
  var updatedDeployment = await client.Beta.Deployments.Update(deployment.ID, new()
  {
      Budget = new()
      {
          MaxListCost = new() { Amount = "2000", Currency = BetaCurrency.Usd },
      },
  });
  Console.WriteLine(updatedDeployment.Budget?.MaxListCost.Amount);  // 2000
  ```

  ```go Go
  updatedDeployment, err := client.Beta.Deployments.Update(ctx, deployment.ID, anthropic.BetaDeploymentUpdateParams{
  	Budget: anthropic.BetaManagedAgentsBudgetLimitParam{
  		MaxListCost: anthropic.BetaMonetaryAmountParam{
  			Amount:   "2000",
  			Currency: anthropic.BetaCurrencyUsd,
  		},
  	},
  })
  if err != nil {
  	panic(err)
  }
  fmt.Println(updatedDeployment.Budget.MaxListCost.Amount) // 2000
  ```

  ```java Java
  var updatedDeployment = client.beta().deployments().update(
      deployment.id(),
      DeploymentUpdateParams.builder()
          .budget(BetaManagedAgentsBudgetLimit.builder()
              .maxListCost(BetaMonetaryAmount.builder()
                  .amount("2000")
                  .currency(BetaCurrency.USD)
                  .build())
              .build())
          .build()
  );
  IO.println(updatedDeployment.budget().orElseThrow().maxListCost().amount());  // 2000
  ```

  ```php PHP
  $updatedDeployment = $client->beta->deployments->update(
      $deployment->id,
      budget: [
          'type' => 'limit',
          'max_list_cost' => ['amount' => '2000', 'currency' => 'USD'],
      ],
  );
  echo "{$updatedDeployment->budget->maxListCost->amount}\n"; // 2000
  ```

  ```ruby Ruby
  updated_deployment = client.beta.deployments.update(
    deployment.id,
    budget: {
      type: "limit",
      max_list_cost: {amount: "2000", currency: "USD"}
    }
  )
  puts updated_deployment.budget.max_list_cost.amount # 2000
  ```

  ```rust Rust
  let max_list_cost = BetaMonetaryAmount::builder()
      .amount("2000")
      .currency(BetaCurrency::Usd)
      .build();
  let params = DeploymentUpdateParams::new(&deployment.id)
      .budget(BetaManagedAgentsBudget::limit(max_list_cost));
  let updated_deployment = client.beta().deployments().update(params).await?;

  if let Some(BetaManagedAgentsBudget::Limit(budget)) = updated_deployment.budget {
      println!("{}", budget.max_list_cost.amount); // 2000
  }
  ```
</CodeGroup>

### Run sessions with async tools

[Async tools](https://platform.claude.com/docs/en/managed-agents/async-tools) can add [runtime and token costs](https://platform.claude.com/docs/en/managed-agents/async-tools-run#cost-and-budgets) to each run. To run the deployment’s sessions with them, set `async_tools` (java, php: `asyncTools`; csharp, go: `AsyncTools`) to `{"type": "enabled"}` when you create or update the deployment. Each session copies the value when it starts, so a change applies from the next run. To turn them off, set `{"type": "disabled"}`. A request that sends `null` gets a 400 error.

The API [checks the agent’s models](https://platform.claude.com/docs/en/managed-agents/async-tools-errors#while-you-create-a-session) when you turn async tools on and when you change the agent while they’re on. If a model doesn’t support them, the request gets a 400 error.
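
A small wrapper can keep the value to the two accepted shapes, so a `null` never reaches the API. This sketch assumes `client` is a configured Python SDK client like the one in the other examples; `set_async_tools` is a hypothetical name.

```python
from typing import Any


def set_async_tools(client: Any, deployment_id: str, enabled: bool) -> Any:
    """Hypothetical helper: turn async tools on or off from the next run."""
    return client.beta.deployments.update(
        deployment_id,
        # Always send an explicit type; null is rejected with a 400 error.
        async_tools={"type": "enabled" if enabled else "disabled"},
    )
```

For example, `set_async_tools(client, deployment.id, enabled=False)` turns them off without affecting sessions that are already running.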

## Deployment runs

A deployment can fail to start a session for several reasons, such as an archived `environment` resource or rate-limited session creation. Each attempt generates a **deployment run** record, so you can track successes and failures independently of the session lifecycle.

A successful deployment run starts an active session and contains the associated `session_id` (java: `sessionId`; php: `sessionID`; csharp, go: `SessionID`). To follow a session’s lifecycle, track the session events through the [event stream](https://platform.claude.com/docs/en/managed-agents/events-and-streaming) or [webhooks](https://platform.claude.com/docs/en/managed-agents/webhooks). Deployment lifecycle changes and the outcome of each scheduled run are also delivered as webhook events, listed in the **Deployment events** and **Deployment run events** tabs of [Supported event types](https://platform.claude.com/docs/en/managed-agents/webhooks#supported-event-types).

List all deployment runs for a deployment as follows:

<CodeGroup>
  ```bash cURL
  curl --fail-with-body -sS "https://api.anthropic.com/v1/deployment_runs?beta=true&deployment_id=$DEPLOYMENT_ID" \
    -H "x-api-key: $ANTHROPIC_API_KEY" \
    -H "anthropic-version: 2026-10-21" \
    -H "anthropic-beta: managed-agents-2026-04-01"
  ```

  ```bash CLI
  ant beta:deployment-runs list --deployment-id "$DEPLOYMENT_ID"
  ```

  ```python Python
  for run in client.beta.deployment_runs.list(
      deployment_id=deployment.id,
  ):
      print(run.created_at, run.session_id or run.error.type)
  ```

  ```typescript TypeScript
  for await (const run of client.beta.deploymentRuns.list({
    deployment_id: deployment.id
  })) {
    console.log(run.created_at, run.session_id ?? run.error?.type);
  }
  ```

  ```csharp C#
  var runs = await client.Beta.DeploymentRuns.List(
      new() { DeploymentID = deployment.ID }
  );
  await foreach (var run in runs.Paginate())
  {
      var outcome = run.SessionID ?? run.Error!.Type.Raw();
      Console.WriteLine($"{run.CreatedAt} {outcome}");
  }
  ```

  ```go Go
  runs := client.Beta.DeploymentRuns.ListAutoPaging(ctx, anthropic.BetaDeploymentRunListParams{
  	DeploymentID: anthropic.String(deployment.ID),
  })
  for runs.Next() {
  	run := runs.Current()
  	if run.SessionID != "" {
  		fmt.Println(run.CreatedAt.Format(time.RFC3339), run.SessionID)
  	} else {
  		fmt.Println(run.CreatedAt.Format(time.RFC3339), run.Error.Type)
  	}
  }
  if err := runs.Err(); err != nil {
  	panic(err)
  }
  ```

  ```java Java
  for (var run : client.beta().deploymentRuns().list(
          DeploymentRunListParams.builder()
              .deploymentId(deployment.id())
              .build()).autoPager()) {
      IO.println(run.createdAt() + " "
          + run.sessionId().orElseGet(() -> run.error().orElseThrow().type().asString()));
  }
  ```

  ```php PHP
  foreach ($client->beta->deploymentRuns->list(
      deploymentID: $deployment->id,
  )->pagingEachItem() as $run) {
      $outcome = $run->sessionID ?? $run->error->type;
      echo "{$run->createdAt->format(DATE_ATOM)} {$outcome}\n";
  }
  ```

  ```ruby Ruby
  client.beta.deployment_runs.list(
    deployment_id: deployment.id
  ).auto_paging_each do
    puts "#{it.created_at} #{it.session_id || it.error.type}"
  end
  ```

  ```rust Rust
  let params = DeploymentRunListParams::new().deployment_id(&deployment.id);
  let mut runs = client.beta().deployment_runs().list(params).auto_pager();
  while let Some(run) = runs.try_next().await? {
      if let Some(session_id) = run.session_id {
          println!("{} {session_id}", run.created_at);
      } else if let Some(error) = run.error {
          println!("{} {}", run.created_at, error.kind());
      }
  }
  ```
</CodeGroup>

You can also filter the list to only the runs that have errors:

<CodeGroup>
  ```bash cURL
  curl --fail-with-body -sS "https://api.anthropic.com/v1/deployment_runs?beta=true&deployment_id=$DEPLOYMENT_ID&has_error=true" \
    -H "x-api-key: $ANTHROPIC_API_KEY" \
    -H "anthropic-version: 2026-10-21" \
    -H "anthropic-beta: managed-agents-2026-04-01"
  ```

  ```bash CLI
  ant beta:deployment-runs list --deployment-id "$DEPLOYMENT_ID" --has-error
  ```

  ```python Python
  for run in client.beta.deployment_runs.list(
      deployment_id=deployment.id,
      has_error=True,
  ):
      print(run.created_at, run.error.type, run.error.message)
  ```

  ```typescript TypeScript
  for await (const run of client.beta.deploymentRuns.list({
    deployment_id: deployment.id,
    has_error: true
  })) {
    console.log(run.created_at, run.error?.type, run.error?.message);
  }
  ```

  ```csharp C#
  var failedRuns = await client.Beta.DeploymentRuns.List(
      new() { DeploymentID = deployment.ID, HasError = true }
  );
  await foreach (var failedRun in failedRuns.Paginate())
  {
      var error = failedRun.Error!;
      var errorType = error.Type.Raw();
      Console.WriteLine($"{failedRun.CreatedAt} {errorType} {error.Message}");
  }
  ```

  ```go Go
  failedRuns := client.Beta.DeploymentRuns.ListAutoPaging(ctx, anthropic.BetaDeploymentRunListParams{
  	DeploymentID: anthropic.String(deployment.ID),
  	HasError:     anthropic.Bool(true),
  })
  for failedRuns.Next() {
  	failedRun := failedRuns.Current()
  	fmt.Println(failedRun.CreatedAt.Format(time.RFC3339), failedRun.Error.Type, failedRun.Error.Message)
  }
  if err := failedRuns.Err(); err != nil {
  	panic(err)
  }
  ```

  ```java Java
  for (var run : client.beta().deploymentRuns().list(
          DeploymentRunListParams.builder()
              .deploymentId(deployment.id())
              .hasError(true)
              .build()).autoPager()) {
      var error = run.error().orElseThrow();
      IO.println(run.createdAt() + " " + error.type().asString() + " " + error.message());
  }
  ```

  ```php PHP
  foreach ($client->beta->deploymentRuns->list(
      deploymentID: $deployment->id,
      hasError: true,
  )->pagingEachItem() as $run) {
      echo "{$run->createdAt->format(DATE_ATOM)} {$run->error->type} {$run->error->message}\n";
  }
  ```

  ```ruby Ruby
  client.beta.deployment_runs.list(
    deployment_id: deployment.id,
    has_error: true
  ).auto_paging_each do
    puts "#{it.created_at} #{it.error.type} #{it.error.message}"
  end
  ```

  ```rust Rust
  let params = DeploymentRunListParams::new()
      .deployment_id(&deployment.id)
      .has_error(true);
  let mut runs = client.beta().deployment_runs().list(params).auto_pager();
  while let Some(run) = runs.try_next().await? {
      if let Some(error) = run.error {
          let message = error.message().unwrap_or_default();
          println!("{} {} {message}", run.created_at, error.kind());
      }
  }
  ```
</CodeGroup>

A failed run includes an `error` with a `type` describing why session creation was rejected (for example, `environment_archived_error`, `agent_archived_error`, or `session_rate_limited_error`). See the [List Deployment Runs](https://platform.claude.com/docs/en/api/beta/deployment_runs/list) reference for all filter parameters and the response schema.

```json
{
  "type": "deployment_run",
  "id": "drun_01abc124",
  "deployment_id": "depl_01xyz",
  "trigger_context": { "type": "schedule", "scheduled_at": "2026-05-09T00:00:00Z" },
  "session_id": null,
  "error": {
    "type": "environment_archived_error",
    "message": "environment `env_01abc` is archived"
  },
  "agent": { "type": "agent", "id": "agent_01ghi789", "version": 3 },
  "created_at": "2026-05-09T00:00:01Z"
}
```
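
To spot recurring failures, you can group run records by outcome. This sketch works on runs parsed as dictionaries and assumes a successful run has a null or missing `error`; the `tally_outcomes` helper and the sample records are hypothetical.

```python
from collections import Counter


def tally_outcomes(runs: list) -> Counter:
    """Hypothetical helper: count runs by error type, or as "succeeded"."""
    return Counter(
        # Assumption: successful runs carry no error object.
        run["error"]["type"] if run.get("error") else "succeeded"
        for run in runs
    )


# Hypothetical sample records, trimmed to the fields used here.
runs = [
    {"session_id": "example-session", "error": None},
    {"session_id": None, "error": {"type": "session_rate_limited_error"}},
    {"session_id": None, "error": {"type": "environment_archived_error"}},
    {"session_id": None, "error": {"type": "session_rate_limited_error"}},
]

print(tally_outcomes(runs).most_common(1))  # [('session_rate_limited_error', 2)]
```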

To retrieve a single run by ID, call [`GET /v1/deployment_runs/{deployment_run_id}`](https://platform.claude.com/docs/en/api/beta/deployment_runs/retrieve). A [`deployment_run` webhook event](https://platform.claude.com/docs/en/managed-agents/webhooks#supported-event-types) carries the run ID as its `data.id`.
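
A webhook handler can use that ID to fetch the full run record, roughly as follows. The headers match the cURL examples on this page, and both function names are hypothetical. The sketch also assumes the event has already been verified and parsed.

```python
import json
import urllib.request


def build_run_request(event: dict, api_key: str) -> urllib.request.Request:
    """Hypothetical helper: GET request for the run named in a webhook event."""
    run_id = event["data"]["id"]
    return urllib.request.Request(
        f"https://api.anthropic.com/v1/deployment_runs/{run_id}",
        headers={
            "x-api-key": api_key,
            "anthropic-version": "2026-10-21",
            "anthropic-beta": "managed-agents-2026-04-01",
        },
    )


def fetch_run(event: dict, api_key: str) -> dict:
    """Hypothetical helper: send the request and parse the JSON response."""
    with urllib.request.urlopen(build_run_request(event, api_key)) as response:
        return json.load(response)
```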

## Managing deployment lifecycle

Each lifecycle change emits a [webhook event](https://platform.claude.com/docs/en/managed-agents/webhooks#supported-event-types), so you can react to a paused, unpaused, or archived deployment without polling; see the **Deployment events** tab.

**Pause** suppresses scheduled triggers from that point on; sessions already running from a prior deployment run continue. Manual runs through the `run` endpoint are still allowed while paused. Pausing sets `paused_reason` to `{"type": "manual"}`; unpausing clears it.

<CodeGroup>
  ```bash cURL
  curl --fail-with-body -sS -X POST "https://api.anthropic.com/v1/deployments/$DEPLOYMENT_ID/pause?beta=true" \
    -H "x-api-key: $ANTHROPIC_API_KEY" \
    -H "anthropic-version: 2026-10-21" \
    -H "anthropic-beta: managed-agents-2026-04-01"
  ```

  ```bash CLI
  ant beta:deployments pause --deployment-id "$DEPLOYMENT_ID"
  ```

  ```python Python
  client.beta.deployments.pause(deployment.id)
  ```

  ```typescript TypeScript
  await client.beta.deployments.pause(deployment.id);
  ```

  ```csharp C#
  await client.Beta.Deployments.Pause(deployment.ID);
  ```

  ```go Go
  if _, err := client.Beta.Deployments.Pause(ctx, deployment.ID, anthropic.BetaDeploymentPauseParams{}); err != nil {
  	panic(err)
  }
  ```

  ```java Java
  client.beta().deployments().pause(deployment.id());
  ```

  ```php PHP
  $client->beta->deployments->pause($deployment->id);
  ```

  ```ruby Ruby
  client.beta.deployments.pause(deployment.id)
  ```

  ```rust Rust
  client.beta().deployments().pause(&deployment.id).await?;
  ```
</CodeGroup>

**Unpause** resumes the schedule from the next scheduled occurrence. Missed triggers are not backfilled.

<CodeGroup>
  ```bash cURL
  curl --fail-with-body -sS -X POST "https://api.anthropic.com/v1/deployments/$DEPLOYMENT_ID/unpause?beta=true" \
    -H "x-api-key: $ANTHROPIC_API_KEY" \
    -H "anthropic-version: 2026-10-21" \
    -H "anthropic-beta: managed-agents-2026-04-01"
  ```

  ```bash CLI
  ant beta:deployments unpause --deployment-id "$DEPLOYMENT_ID"
  ```

  ```python Python
  client.beta.deployments.unpause(deployment.id)
  ```

  ```typescript TypeScript
  await client.beta.deployments.unpause(deployment.id);
  ```

  ```csharp C#
  await client.Beta.Deployments.Unpause(deployment.ID);
  ```

  ```go Go
  if _, err := client.Beta.Deployments.Unpause(ctx, deployment.ID, anthropic.BetaDeploymentUnpauseParams{}); err != nil {
  	panic(err)
  }
  ```

  ```java Java
  client.beta().deployments().unpause(deployment.id());
  ```

  ```php PHP
  $client->beta->deployments->unpause($deployment->id);
  ```

  ```ruby Ruby
  client.beta.deployments.unpause(deployment.id)
  ```

  ```rust Rust
  client.beta().deployments().unpause(&deployment.id).await?;
  ```
</CodeGroup>

**Archive**, unlike **pause**, is terminal: the schedule ends and the deployment cannot be modified.

<CodeGroup>
  ```bash cURL
  curl --fail-with-body -sS -X POST "https://api.anthropic.com/v1/deployments/$DEPLOYMENT_ID/archive?beta=true" \
    -H "x-api-key: $ANTHROPIC_API_KEY" \
    -H "anthropic-version: 2026-10-21" \
    -H "anthropic-beta: managed-agents-2026-04-01"
  ```

  ```bash CLI
  ant beta:deployments archive --deployment-id "$DEPLOYMENT_ID"
  ```

  ```python Python
  client.beta.deployments.archive(deployment.id)
  ```

  ```typescript TypeScript
  await client.beta.deployments.archive(deployment.id);
  ```

  ```csharp C#
  await client.Beta.Deployments.Archive(deployment.ID);
  ```

  ```go Go
  if _, err := client.Beta.Deployments.Archive(ctx, deployment.ID, anthropic.BetaDeploymentArchiveParams{}); err != nil {
  	panic(err)
  }
  ```

  ```java Java
  client.beta().deployments().archive(deployment.id());
  ```

  ```php PHP
  $client->beta->deployments->archive($deployment->id);
  ```

  ```ruby Ruby
  client.beta.deployments.archive(deployment.id)
  ```

  ```rust Rust
  client.beta().deployments().archive(&deployment.id).await?;
  ```
</CodeGroup>

On [Claude Models on Google Cloud (Anthropic managed)](https://platform.claude.com/docs/en/build-with-claude/claude-models-on-google-cloud/anthropic-managed#claude-managed-agents), a deployment keeps running after you revoke its creator’s Google Cloud access. To stop it, pause or archive it.

### Failure behavior

If session creation is rate-limited, the trigger immediately records a `session_rate_limited_error` run and does not retry; the deployment tries again at the next scheduled occurrence. The session itself handles rate limits on the API calls it makes.

If a deployment’s agent is archived, the same operation archives the deployment. If the agent is deleted, the next scheduled trigger detects the missing agent and archives the deployment. Neither records a deployment run. If the agent references an archived subagent, the next trigger records a failed run with `error.type: "agent_archived_error"` and pauses the deployment. Other unrecoverable session-creation errors, such as an archived environment or vault, behave the same way: the trigger records a failed run and pauses the deployment. The deployment’s `paused_reason.error.type` mirrors the failed run’s `error.type`.

If the deployment’s agent version, its advisor, or an agent that it lists uses a [retired model](https://platform.claude.com/docs/en/about-claude/model-deprecations), the next scheduled trigger fails. It records a run with `error.type: "unknown_error"` and pauses the deployment.

To move a deployment off an archived subagent or a retiring or retired model, follow these steps:

1. For an archived subagent, [update the agent](https://platform.claude.com/docs/en/api/beta/agents/update) to remove or replace the subagent. For a model, make the agent changes described in [When a model is retired](https://platform.claude.com/docs/en/managed-agents/migration#when-a-model-is-retired).
2. Move the deployment to the agent’s latest version: [update the deployment](https://platform.claude.com/docs/en/api/beta/deployments/update) and pass the same agent ID again in `agent` (csharp, go: `Agent`). A deployment runs one version of its agent and keeps it even when the agent changes.
3. If the deployment is paused, unpause it, as [Managing deployment lifecycle](https://platform.claude.com/docs/en/managed-agents/scheduled-deployments#managing-deployment-lifecycle) describes.

On Claude Platform on AWS, a retired model doesn’t pause the deployment, so complete steps 1 and 2. Until you do, the deployment stays active and each scheduled trigger records a `session_creation_rejected_error` run.
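
Steps 2 and 3 can be sketched as one function that you call after you update the agent. This sketch assumes that the Python SDK exposes `update` and `unpause` methods on `client.beta.deployments`, that both return the deployment, and that `paused_reason` is `None` when the deployment isn’t paused. The function name is hypothetical. Check the API reference for the exact signatures.

```python
def move_to_latest_agent_version(client, deployment_id: str, agent_id: str):
    """Hypothetical helper: repoint a deployment, then unpause it if needed."""
    # Step 2: pass the same agent ID again to pick up the agent's latest version.
    # Assumption: update() takes the deployment ID and an `agent` keyword argument.
    deployment = client.beta.deployments.update(deployment_id, agent=agent_id)

    # Step 3: unpause only if the deployment is paused.
    # Assumption: paused_reason is None on an active deployment, and unpause() exists.
    if deployment.paused_reason is not None:
        deployment = client.beta.deployments.unpause(deployment_id)

    return deployment
```

The function updates before it unpauses so that the next trigger doesn’t run the old agent version and fail again.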

If the deployment [runs sessions with async tools](https://platform.claude.com/docs/en/managed-agents/scheduled-deployments#run-sessions-with-async-tools) and a run’s session can’t use them, the run fails with `session_creation_rejected_error`. The deployment doesn’t pause. If its runs keep failing this way, [update the deployment](https://platform.claude.com/docs/en/api/beta/deployments/update) to turn async tools off.
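
This section names two causes of `session_creation_rejected_error`, so the error type alone doesn’t always identify the fix. The following sketch maps each error type in this section to the checks it suggests. The `suggest_checks` helper and its `on_aws` and `uses_async_tools` flags are hypothetical, and the mapping covers only the causes described here.

```python
def suggest_checks(
    error_type: str, on_aws: bool = False, uses_async_tools: bool = False
) -> list:
    """Hypothetical helper: list what to check for a failed run's error.type."""
    if error_type == "session_rate_limited_error":
        # The schedule tries again at its next occurrence.
        return ["wait for the next scheduled occurrence"]
    if error_type == "agent_archived_error":
        return ["remove or replace the archived subagent"]
    if error_type == "unknown_error":
        # A retired model is one documented cause; there might be others.
        return ["check for a retired model"]

    checks = []
    if error_type == "session_creation_rejected_error":
        # Both documented causes can apply, so collect every one that matches.
        if on_aws:
            checks.append("check for a retired model")
        if uses_async_tools:
            checks.append("consider turning async tools off")
    # Fall back to manual inspection when no documented cause matches.
    return checks or ["inspect the failed run"]


print(suggest_checks("session_creation_rejected_error", uses_async_tools=True))
# prints ['consider turning async tools off']
```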

## Trigger a manual run

To run a deployment outside its schedule, call the [`run` endpoint](https://platform.claude.com/docs/en/api/beta/deployments/run). The call creates a session immediately and records a deployment run with `trigger_context.type: "manual"`. Use a manual run to test a deployment before you commit to its schedule.

<CodeGroup>
  ```bash cURL
  curl --fail-with-body -sS -X POST "https://api.anthropic.com/v1/deployments/$DEPLOYMENT_ID/run?beta=true" \
    -H "x-api-key: $ANTHROPIC_API_KEY" \
    -H "anthropic-version: 2026-10-21" \
    -H "anthropic-beta: managed-agents-2026-04-01"
  ```

  ```bash CLI
  ant beta:deployments run --deployment-id "$DEPLOYMENT_ID"
  ```

  ```python Python
  run = client.beta.deployments.run(deployment.id)
  ```

  ```typescript TypeScript
  const run = await client.beta.deployments.run(deployment.id);
  ```

  ```csharp C#
  var manualRun = await client.Beta.Deployments.Run(deployment.ID);
  ```

  ```go Go
  manualRun, err := client.Beta.Deployments.Run(ctx, deployment.ID, anthropic.BetaDeploymentRunParams{})
  if err != nil {
  	panic(err)
  }
  ```

  ```java Java
  var run = client.beta().deployments().run(deployment.id());
  ```

  ```php PHP
  $run = $client->beta->deployments->run($deployment->id);
  ```

  ```ruby Ruby
  run = client.beta.deployments.run(deployment.id)
  ```

  ```rust Rust
  let run = client.beta().deployments().run(&deployment.id).await?;
  ```
</CodeGroup>
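
To use a manual run as a test, inspect the run it records. The following is a minimal sketch, assuming that the `run` endpoint’s JSON response is the deployment run and that `error` is absent or `null` when no error was recorded. The `check_manual_run` helper and the sample response are hypothetical.

```python
import json


def check_manual_run(body: str) -> dict:
    """Hypothetical helper: parse a run and raise if it isn't an error-free manual run."""
    run = json.loads(body)

    trigger_type = run["trigger_context"]["type"]
    if trigger_type != "manual":
        raise ValueError(f"expected a manual run, got {trigger_type}")

    # Assumption: error is absent or null when the run recorded no error.
    error = run.get("error")
    if error:
        raise RuntimeError(f"manual run failed: {error['type']}")
    return run


# Hypothetical response, trimmed to the fields the helper reads.
sample = '{"trigger_context": {"type": "manual"}, "error": null}'
print(check_manual_run(sample)["trigger_context"]["type"])  # prints manual
```

This check looks only at the run’s recorded error. To confirm that the agent completed its task, review the session itself.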

## Availability

Scheduled deployments are in beta on every model.

### API support

#### Claude API, [Claude Platform on AWS](https://platform.claude.com/docs/en/build-with-claude/claude-platform-on-aws), [Claude Models on Google Cloud (Anthropic managed)](https://platform.claude.com/docs/en/build-with-claude/claude-models-on-google-cloud/anthropic-managed)

| API | Status | Models |
| ----- | ----- | ----- |
| [Managed Agents](https://platform.claude.com/docs/en/managed-agents/overview) | Beta | [All models](https://platform.claude.com/docs/en/models/overview) |

### Required beta headers

[Beta headers overview](https://platform.claude.com/docs/en/api/beta-headers)

Beta headers allow you to access experimental features and new model capabilities before they become part of the standard API.

* `managed-agents-2026-04-01`

### Data handling

[Data handling overview](https://platform.claude.com/docs/en/manage-claude/api-and-data-retention#feature-eligibility)

| Item | Zero data retention | HIPAA |
| ----- | ----- | ----- |
| Status | Not eligible | Not eligible |
| Details | Not eligible for ZDR, except for self-hosted Managed Agents under Legacy ZDR. Sessions are stateful resources; transcripts persist until you delete them. [Learn more](https://platform.claude.com/docs/en/managed-agents/self-hosted-data-and-access#how-long-data-is-kept) | Not eligible for HIPAA. Applies to all Managed Agents sub-features. |

Applicable endpoints:

* `/v1/agents`
* `/v1/sessions`
* `/v1/environments`