---
title: Session threads
url: https://platform.claude.com/docs/en/managed-agents/session-threads
description: List, interrupt, and archive the threads of a multiagent session, read their events, and handle tool permissions across them.
featureMetadata:
  topic:
    title: Managed Agents
    url: https://platform.claude.com/docs/en/managed-agents/overview
  status: beta
  betaHeader: managed-agents-2026-04-01
  zdr:
    eligibility: not-eligible
    note: Not eligible for ZDR, except for self-hosted Managed Agents under Legacy ZDR. Sessions are stateful resources; transcripts persist until you delete them.
  supportedModels:
    - claude-fable-5-2
    - claude-mythos-5-2
    - claude-fable-5-1
    - claude-mythos-5-1
    - claude-fable-5
    - claude-mythos-5
    - claude-mythos-preview
    - claude-opus-5-6
    - claude-opus-5-5
    - claude-opus-5
    - claude-sonnet-5-6
    - claude-sonnet-5-5
    - claude-sonnet-5
    - claude-haiku-5-5
    - claude-haiku-4-5-20251001
    - claude-opus-4-8
    - claude-opus-4-7
    - claude-opus-4-6
    - claude-sonnet-4-6
    - claude-opus-4-5-20251101
  supportedPlatforms:
    Claude API: beta
    Amazon Bedrock: beta
    Claude Platform on AWS: beta
    Claude Models on Google Cloud (Anthropic managed): beta
---

In a [multiagent session](https://platform.claude.com/docs/en/managed-agents/multiagent-orchestration), each agent works in its own **session thread**. This page covers how to list, interrupt, and archive threads, which events they send, and how tool permissions work across them. A [workflow run](https://platform.claude.com/docs/en/managed-agents/workflow-runs) creates session threads too.

## Primary thread and session threads

The **session-level event stream** (`/v1/sessions/{session_id}/events/stream`) is the **primary thread**. It gives a condensed view of activity across all threads. You don’t see the full activity from [subagents](https://platform.claude.com/docs/en/managed-agents/multiagent-orchestration#delegate-to-subagents), but you do see the start and end of their work, and blocking events such as tool permission requests.

**Session threads** are where you examine a specific agent’s activity.

The session `status` (csharp, go: `Status`) aggregates all agent activity: if at least one thread is `running`, the session is `running` as well. A [workflow run](https://platform.claude.com/docs/en/managed-agents/workflow-runs) that’s running can keep the session `running` too, even while none of its threads is working. When no thread is working and a thread waits on your client, the session is `idle`; see [Know when the work is done](https://platform.claude.com/docs/en/managed-agents/workflow-runs#know-when-the-work-is-done).
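
These rules can be read as an ordered set of checks. The following is a minimal sketch of that ordering, not the server’s logic. The function name and the `waiting_on_client` and `run_is_running` arguments are the sketch’s own, not API fields, and the sketch covers only `running` and `idle`.

```python
def expected_session_status(
    threads: list[dict],
    waiting_on_client: bool = False,
    run_is_running: bool = False,
) -> str:
    """Illustrative model of how thread activity rolls up into session status."""
    # One working thread is enough to make the whole session running.
    if any(thread["status"] == "running" for thread in threads):
        return "running"
    # No thread is working and a thread waits on your client.
    if waiting_on_client:
        return "idle"
    # A running workflow run can keep the session running here.
    return "running" if run_is_running else "idle"
```

In your application, read the session’s `status` from the API instead of computing it.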

A [session budget](https://platform.claude.com/docs/en/managed-agents/budgets) is a single cap shared across all of a session’s threads. Each thread’s cost is priced at the model that served that thread, and when the session reaches the cap, threads pause independently of each other.
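
The following sketch shows the arithmetic of one shared cap with per-thread pricing. The model names, rates, token counts, and helper names are all hypothetical, and it assumes cost depends only on input and output tokens, which simplifies real billing.

```python
from dataclasses import dataclass


@dataclass
class ThreadUsage:
    """Hypothetical per-thread usage record."""
    model: str
    input_tokens: int
    output_tokens: int


def remaining_budget(
    cap: float, usage: list[ThreadUsage], rates: dict[str, tuple[float, float]]
) -> float:
    """Subtract every thread's cost, each at its own model's rate, from one cap."""
    spent = 0.0
    for thread in usage:
        input_rate, output_rate = rates[thread.model]  # per million tokens
        spent += (
            thread.input_tokens * input_rate + thread.output_tokens * output_rate
        ) / 1_000_000
    return cap - spent


# Hypothetical rates and usage, for illustration only.
rates = {"model-a": (2.0, 10.0), "model-b": (1.0, 4.0)}
usage = [
    ThreadUsage("model-a", 1_000_000, 100_000),  # costs 3.0
    ThreadUsage("model-b", 500_000, 250_000),  # costs 1.5
]
print(remaining_budget(5.0, usage, rates))  # 0.5
```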

<Note>
  A session can have at most 25 child threads at a time. Idle threads count until you archive them, and the primary thread doesn’t count. The primary thread’s agent can call multiple copies of a single subagent, creating multiple threads associated with one `agent`. [Advisor consultation threads](https://platform.claude.com/docs/en/managed-agents/multiagent-orchestration#give-the-session-an-advisor) are exempt from this limit. So are a [workflow run](https://platform.claude.com/docs/en/managed-agents/workflow-runs)’s threads.
</Note>
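
You can estimate how much room is left under the limit from the session’s thread list. This is a minimal sketch over JSON-shaped thread objects. The helper name is hypothetical, and it assumes that listed threads include `archived_at` and that any other unarchived child thread counts toward the limit.

```python
MAX_CHILD_THREADS = 25


def free_child_slots(threads: list[dict]) -> int:
    """Estimate how many more child threads the session can hold."""
    used = sum(
        1
        for thread in threads
        if thread.get("parent_thread_id") is not None  # skip the primary thread
        and thread.get("workflow_run_id") is None  # run threads are exempt
        and thread["agent"]["type"] != "advisor"  # advisor threads are exempt
        and thread.get("archived_at") is None  # assumed field; archiving frees a slot
    )
    return max(0, MAX_CHILD_THREADS - used)
```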

## List threads

List all threads associated with a session as follows:

<CodeGroup>
  ```bash cURL
  curl -fsS "https://api.anthropic.com/v1/sessions/$SESSION_ID/threads" \
    -H "x-api-key: $ANTHROPIC_API_KEY" \
    -H "anthropic-version: 2026-10-21" \
    -H "anthropic-beta: managed-agents-2026-04-01"
  ```

  ```bash CLI
  ant beta:sessions:threads list --session-id "$SESSION_ID"
  ```

  ```python Python
  for thread in client.beta.sessions.threads.list(session.id):
      agent = thread.agent
      label = agent.type if agent.type == "advisor" else agent.name
      print(f"[{label}] {thread.status}")
  ```

  ```typescript TypeScript
  for await (const thread of client.beta.sessions.threads.list(session.id)) {
    const label = thread.agent.type === "advisor" ? thread.agent.type : thread.agent.name;
    console.log(`[${label}] ${thread.status}`);
  }
  ```

  ```csharp C#
  await foreach (var sessionThread in (await client.Beta.Sessions.Threads.List(session.ID)).Paginate())
  {
      var label = sessionThread.Agent.Name ?? sessionThread.Agent.Type.Raw();
      Console.WriteLine($"[{label}] {sessionThread.Status.Raw()}");
  }
  ```

  ```go Go
  threads := client.Beta.Sessions.Threads.ListAutoPaging(ctx, session.ID, anthropic.BetaSessionThreadListParams{})
  for threads.Next() {
  	thread := threads.Current()
  	label := cmp.Or(thread.Agent.Name, thread.Agent.Type)
  	fmt.Printf("[%s] %s\n", label, thread.Status)
  }
  if err := threads.Err(); err != nil {
  	panic(err)
  }
  ```

  ```java Java
  for (var thread : client.beta().sessions().threads().list(session.id()).autoPager()) {
      var agent = thread.agent();
      var label = agent.isAgent() ? agent.asAgent().name() : agent.type().asString();
      IO.println("[" + label + "] " + thread.status());
  }
  ```

  ```php PHP
  foreach ($client->beta->sessions->threads->list($session->id)->pagingEachItem() as $thread) {
      $label = $thread->agent instanceof \Anthropic\Beta\Agents\BetaManagedAgentsAdvisor
          ? $thread->agent->type
          : $thread->agent->name;
      echo "[{$label}] {$thread->status}\n";
  }
  ```

  ```ruby Ruby
  client.beta.sessions.threads.list(session.id).auto_paging_each do |thread|
    agent = thread.agent
    label = agent.type == :advisor ? agent.type : agent.name
    puts "[#{label}] #{thread.status}"
  end
  ```

  ```rust Rust
  let mut threads = client
      .beta()
      .sessions()
      .threads()
      .list(&session.id)
      .auto_pager();
  while let Some(thread) = threads.try_next().await? {
      let label = thread.agent.name().unwrap_or(thread.agent.kind());
      println!("[{label}] {}", thread.status);
  }
  ```
</CodeGroup>

The full list includes the primary thread. `parent_thread_id` (java: `parentThreadId`; php: `parentThreadID`; csharp, go: `ParentThreadID`) is `null` (python, rust: `None`; ruby: `nil`; java: `Optional.empty()`; go: `""`) for the primary thread. Every other thread is a child thread. `workflow_run_id` (java: `workflowRunId`; php: `workflowRunID`; csharp, go: `WorkflowRunID`) is `null` (python, rust: `None`; ruby: `nil`; java: `Optional.empty()`; go: `""`) except on [a run’s threads](https://platform.claude.com/docs/en/managed-agents/workflow-runs#a-runs-threads).
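
Together with the agent’s `type`, these two fields are enough to tell the kinds of thread apart. The following minimal sketch groups JSON-shaped thread objects by kind; the function names and the group labels are hypothetical.

```python
from collections import defaultdict


def thread_kind(thread: dict) -> str:
    """Return a hypothetical label for the role a thread plays in the session."""
    if thread.get("parent_thread_id") is None:
        return "primary"  # only the primary thread has no parent
    if thread.get("workflow_run_id") is not None:
        return "run"  # set only on a workflow run's threads
    if thread["agent"]["type"] == "advisor":
        return "advisor"
    return "subagent"


def group_thread_ids(threads: list[dict]) -> dict[str, list[str]]:
    """Map each label to the IDs of the threads that carry it."""
    groups: dict[str, list[str]] = defaultdict(list)
    for thread in threads:
        groups[thread_kind(thread)].append(thread["id"])
    return dict(groups)
```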

To list only threads that have certain statuses, add `statuses[]` to the request, and repeat it to give more than one status, as in `?statuses[]=running&statuses[]=idle`. Leave it out to return threads of every status.
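
If you build the request URL yourself, repeat the key once per status. This is a minimal sketch that uses only the standard library; the helper name is hypothetical.

```python
from collections.abc import Sequence
from urllib.parse import urlencode


def threads_url(session_id: str, statuses: Sequence[str] = ()) -> str:
    """Build the list-threads URL, with one statuses[] pair per status."""
    url = f"https://api.anthropic.com/v1/sessions/{session_id}/threads"
    if not statuses:
        return url  # no filter: threads of every status
    # safe="[]" leaves the brackets unescaped instead of percent-encoding them.
    query = urlencode([("statuses[]", status) for status in statuses], safe="[]")
    return f"{url}?{query}"
```

With cURL, pass `-g` (`--globoff`) so that the square brackets aren’t treated as a URL glob pattern.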

## Interrupt a session thread

Send `user.interrupt` with `session_thread_id` (java: `sessionThreadId`; php: `sessionThreadID`; csharp, go: `SessionThreadID`) to stop a specific thread. Omitting `session_thread_id` (java: `sessionThreadId`; php: `sessionThreadID`; csharp, go: `SessionThreadID`) interrupts every non-archived thread in the session, including the primary. In a session with dynamic workflows, an interrupt doesn’t end any run, and an interrupt that names a run’s thread stops nothing. An interrupt closes the pending tool calls of other child threads, but don’t rely on it to close those of a run’s thread. See [Interrupt a session with runs open](https://platform.claude.com/docs/en/managed-agents/workflow-runs#interrupt-a-session-with-runs-open).

<CodeGroup>
  ```bash cURL
  curl -fsS "https://api.anthropic.com/v1/sessions/$SESSION_ID/events?beta=true" \
    -H "x-api-key: $ANTHROPIC_API_KEY" \
    -H "anthropic-version: 2026-10-21" \
    -H "anthropic-beta: managed-agents-2026-04-01" \
    -H "content-type: application/json" \
    -d '{
      "events": [
        {"type": "user.interrupt", "session_thread_id": "'"$THREAD_ID"'"}
      ]
    }'
  ```

  ```bash CLI
  ant beta:sessions:events send \
    --session-id "$SESSION_ID" \
    --event "{type: user.interrupt, session_thread_id: $THREAD_ID}"
  ```

  ```python Python
  client.beta.sessions.events.send(
      session.id,
      events=[{"type": "user.interrupt", "session_thread_id": thread.id}],
  )
  ```

  ```typescript TypeScript
  await client.beta.sessions.events.send(session.id, {
    events: [{ type: "user.interrupt", session_thread_id: thread.id }]
  });
  ```

  ```csharp C#
  await client.Beta.Sessions.Events.Send(session.ID, new()
  {
      Events = [new BetaManagedAgentsUserInterruptEventParams { SessionThreadID = thread.ID }],
  });
  ```

  ```go Go
  if _, err := client.Beta.Sessions.Events.Send(ctx, session.ID, anthropic.BetaSessionEventSendParams{
  	Events: []anthropic.BetaManagedAgentsEventParamsUnion{{
  		OfUserInterrupt: &anthropic.BetaManagedAgentsUserInterruptEventParams{
  			SessionThreadID: anthropic.String(thread.ID),
  		},
  	}},
  }); err != nil {
  	panic(err)
  }
  ```

  ```java Java
  client.beta().sessions().events().send(
      session.id(),
      EventSendParams.builder()
          .addEvent(BetaManagedAgentsUserInterruptEventParams.builder()
              .sessionThreadId(thread.id())
              .build())
          .build());
  ```

  ```php PHP
  $client->beta->sessions->events->send(
      $session->id,
      events: [
          ['type' => 'user.interrupt', 'session_thread_id' => $thread->id],
      ],
  );
  ```

  ```ruby Ruby
  client.beta.sessions.events.send_(
    session.id,
    events: [{type: "user.interrupt", session_thread_id: thread.id}]
  )
  ```

  ```rust Rust
  let interrupt =
      BetaManagedAgentsUserInterruptEventParams::new().session_thread_id(&thread.id);
  let params = EventSendParams::builder()
      .session_id(&session.id)
      .add_event(interrupt)
      .build();
  client.beta().sessions().events().send(params).await?;
  ```
</CodeGroup>

The effect of an interrupt depends on the state of the thread it names:

* **Blocked on `requires_action`:** On a subagent’s thread, the interrupt closes each pending tool call with an error tool result (“Tool execution was interrupted before completion. Please retry.”) and re-emits `session.thread_status_idle` with `stop_reason: end_turn` directly, without sampling the model.
* **Idle with `end_turn` or `budget_reached`:** On a child thread, the interrupt is a no-op.
* **Terminated:** The request returns a 400 error.

An interrupted child doesn’t send the primary thread’s agent the report it normally sends when a turn ends. While that agent waits on the child, it doesn’t start another turn until something else reaches it, such as a `user.message` or another thread’s report.
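
A client can check these cases before it sends an interrupt. The following is a minimal sketch for child threads. The function name and return labels are hypothetical, and it assumes you track each thread’s status and the `type` of its latest `stop_reason`.

```python
from typing import Optional


def interrupt_effect(
    status: str, stop_reason: Optional[str] = None, is_run_thread: bool = False
) -> str:
    """Predict what user.interrupt does to a child thread (hypothetical labels)."""
    if status == "terminated":
        return "error_400"  # the API rejects the request
    if is_run_thread:
        return "no_op"  # naming a workflow run's thread stops nothing
    if status == "running":
        return "stops_thread"
    if stop_reason == "requires_action":
        return "closes_pending_tool_calls"
    if stop_reason in ("end_turn", "budget_reached"):
        return "no_op"
    return "unknown"  # a state this page doesn't describe
```

A thread’s state can change between your check and the request, so still handle the 400 error.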

## Archive a session thread

Optionally archive a session thread when it has completed its work. Archiving a thread frees its place under the 25-child-thread limit. The server archives a [workflow run](https://platform.claude.com/docs/en/managed-agents/workflow-runs)’s threads itself. You don’t need to archive them, and you can’t while the run is open.

<CodeGroup>
  ```bash cURL
  curl -fsS -X POST "https://api.anthropic.com/v1/sessions/$SESSION_ID/threads/$THREAD_ID/archive" \
    -H "x-api-key: $ANTHROPIC_API_KEY" \
    -H "anthropic-version: 2026-10-21" \
    -H "anthropic-beta: managed-agents-2026-04-01"
  ```

  ```bash CLI
  ant beta:sessions:threads archive \
    --session-id "$SESSION_ID" \
    --thread-id "$THREAD_ID"
  ```

  ```python Python
  archived = client.beta.sessions.threads.archive(thread.id, session_id=session.id)
  print(archived.status, archived.archived_at)
  ```

  ```typescript TypeScript
  const archived = await client.beta.sessions.threads.archive(thread.id, {
    session_id: session.id
  });
  console.log(archived.status, archived.archived_at);
  ```

  ```csharp C#
  var archived = await client.Beta.Sessions.Threads.Archive(thread.ID, new() { SessionID = session.ID });
  Console.WriteLine($"{archived.Status} {archived.ArchivedAt}");
  ```

  ```go Go
  archived, err := client.Beta.Sessions.Threads.Archive(ctx, thread.ID, anthropic.BetaSessionThreadArchiveParams{
  	SessionID: session.ID,
  })
  if err != nil {
  	panic(err)
  }
  fmt.Println(archived.Status, archived.ArchivedAt)
  ```

  ```java Java
  var archived = client.beta().sessions().threads().archive(
      thread.id(),
      ThreadArchiveParams.builder()
          .sessionId(session.id())
          .build());
  IO.println(archived.status() + " " + archived.archivedAt().orElseThrow());
  ```

  ```php PHP
  $archived = $client->beta->sessions->threads->archive($thread->id, sessionID: $session->id);
  echo "{$archived->status} {$archived->archivedAt->format(DATE_ATOM)}\n";
  ```

  ```ruby Ruby
  archived = client.beta.sessions.threads.archive(thread.id, session_id: session.id)
  puts "#{archived.status} #{archived.archived_at}"
  ```

  ```rust Rust
  let params = ThreadArchiveParams::builder()
      .session_id(&session.id)
      .thread_id(&thread.id)
      .build();
  let archived = client.beta().sessions().threads().archive(params).await?;
  println!("{} {:?}", archived.status, archived.archived_at);
  ```
</CodeGroup>

Archiving succeeds only if the thread is `idle`. A thread that waits on `requires_action` counts as idle, so you can archive it directly. To archive a running thread, interrupt it first:

<CodeGroup>
  ```bash cURL
  # Interrupt the thread, then archive it
  curl -fsS "https://api.anthropic.com/v1/sessions/$SESSION_ID/events?beta=true" \
    -H "x-api-key: $ANTHROPIC_API_KEY" \
    -H "anthropic-version: 2026-10-21" \
    -H "anthropic-beta: managed-agents-2026-04-01" \
    -H "content-type: application/json" \
    -d '{
      "events": [
        {"type": "user.interrupt", "session_thread_id": "'"$THREAD_ID"'"}
      ]
    }'

  curl -fsS -X POST "https://api.anthropic.com/v1/sessions/$SESSION_ID/threads/$THREAD_ID/archive" \
    -H "x-api-key: $ANTHROPIC_API_KEY" \
    -H "anthropic-version: 2026-10-21" \
    -H "anthropic-beta: managed-agents-2026-04-01"
  ```

  ```bash CLI
  ant beta:sessions:events send \
    --session-id "$SESSION_ID" \
    --event "{type: user.interrupt, session_thread_id: $THREAD_ID}"

  ant beta:sessions:threads archive \
    --session-id "$SESSION_ID" \
    --thread-id "$THREAD_ID"
  ```

  ```python Python
  client.beta.sessions.events.send(
      session.id,
      events=[{"type": "user.interrupt", "session_thread_id": thread.id}],
  )
  archived = client.beta.sessions.threads.archive(thread.id, session_id=session.id)
  print(archived.status, archived.archived_at)
  ```

  ```typescript TypeScript
  await client.beta.sessions.events.send(session.id, {
    events: [{ type: "user.interrupt", session_thread_id: thread.id }]
  });
  const archived = await client.beta.sessions.threads.archive(thread.id, {
    session_id: session.id
  });
  console.log(archived.status, archived.archived_at);
  ```

  ```csharp C#
  await client.Beta.Sessions.Events.Send(session.ID, new()
  {
      Events = [new BetaManagedAgentsUserInterruptEventParams { SessionThreadID = thread.ID }],
  });
  var archived = await client.Beta.Sessions.Threads.Archive(thread.ID, new() { SessionID = session.ID });
  Console.WriteLine($"{archived.Status} {archived.ArchivedAt}");
  ```

  ```go Go
  if _, err := client.Beta.Sessions.Events.Send(ctx, session.ID, anthropic.BetaSessionEventSendParams{
  	Events: []anthropic.BetaManagedAgentsEventParamsUnion{{
  		OfUserInterrupt: &anthropic.BetaManagedAgentsUserInterruptEventParams{
  			SessionThreadID: anthropic.String(thread.ID),
  		},
  	}},
  }); err != nil {
  	panic(err)
  }

  archived, err := client.Beta.Sessions.Threads.Archive(ctx, thread.ID, anthropic.BetaSessionThreadArchiveParams{
  	SessionID: session.ID,
  })
  if err != nil {
  	panic(err)
  }
  fmt.Println(archived.Status, archived.ArchivedAt)
  ```

  ```java Java
  client.beta().sessions().events().send(
      session.id(),
      EventSendParams.builder()
          .addEvent(BetaManagedAgentsUserInterruptEventParams.builder()
              .sessionThreadId(thread.id())
              .build())
          .build());

  var archived = client.beta().sessions().threads().archive(
      thread.id(),
      ThreadArchiveParams.builder()
          .sessionId(session.id())
          .build());
  IO.println(archived.status() + " " + archived.archivedAt().orElseThrow());
  ```

  ```php PHP
  $client->beta->sessions->events->send(
      $session->id,
      events: [['type' => 'user.interrupt', 'session_thread_id' => $thread->id]],
  );
  $archived = $client->beta->sessions->threads->archive($thread->id, sessionID: $session->id);
  echo "{$archived->status} {$archived->archivedAt->format(DATE_ATOM)}\n";
  ```

  ```ruby Ruby
  client.beta.sessions.events.send_(
    session.id,
    events: [{type: "user.interrupt", session_thread_id: thread.id}]
  )
  archived = client.beta.sessions.threads.archive(thread.id, session_id: session.id)
  puts "#{archived.status} #{archived.archived_at}"
  ```

  ```rust Rust
  let interrupt =
      BetaManagedAgentsUserInterruptEventParams::new().session_thread_id(&thread.id);
  let params = EventSendParams::builder()
      .session_id(&session.id)
      .add_event(interrupt)
      .build();
  client.beta().sessions().events().send(params).await?;

  let params = ThreadArchiveParams::builder()
      .session_id(&session.id)
      .thread_id(&thread.id)
      .build();
  let archived = client.beta().sessions().threads().archive(params).await?;
  println!("{} {:?}", archived.status, archived.archived_at);
  ```
</CodeGroup>
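
If the thread doesn’t become `idle` the moment the interrupt request returns, an immediate archive call could fail. One option is to poll the thread list until the thread is idle. This minimal sketch uses only the SDK calls shown on this page; the helper name and the `timeout` and `interval` values are the example’s own.

```python
import time


def interrupt_and_archive(client, session_id, thread_id, timeout=30.0, interval=1.0):
    """Interrupt a thread, wait until it's idle, then archive it."""
    client.beta.sessions.events.send(
        session_id,
        events=[{"type": "user.interrupt", "session_thread_id": thread_id}],
    )
    deadline = time.monotonic() + timeout  # hypothetical default of 30 seconds
    while True:
        threads = client.beta.sessions.threads.list(session_id)
        status = next((t.status for t in threads if t.id == thread_id), None)
        if status == "idle":
            return client.beta.sessions.threads.archive(thread_id, session_id=session_id)
        # The thread isn't in the session's thread list.
        if status is None:
            raise RuntimeError(f"thread {thread_id} can't be archived (status: {status})")
        if time.monotonic() >= deadline:
            raise TimeoutError(f"thread {thread_id} is still {status}")
        time.sleep(interval)
```

Waiting for the thread’s `session.thread_status_idle` event on an open stream avoids the polling, at the cost of keeping a connection open.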

## Primary thread events

These events surface multiagent activity on the primary thread at `/v1/sessions/{session_id}/events/stream`. Message-direction events are named relative to the thread whose stream they appear on: `agent.thread_message_received` means a message arrived on this thread from another thread, and `agent.thread_message_sent` means this thread sent one. The task that the primary thread’s agent delegates, for example, arrives on the child’s own stream as an `agent.thread_message_received` event.

| Type | Description |
| ----- | ----- |
| `session.thread_created` | A thread was created. Includes `session_thread_id` (java: `sessionThreadId`; php: `sessionThreadID`; csharp, go: `SessionThreadID`) and `agent_name` (java, php: `agentName`; csharp, go: `AgentName`). |
| `session.thread_status_running` | A thread started activity. |
| `session.thread_status_idle` | The agent associated with the thread is awaiting input. Includes a `stop_reason` (java, php: `stopReason`; csharp, go: `StopReason`) indicating why the agent stopped. |
| `session.thread_status_terminated` | A thread terminated and accepts no further input, for example, because it was archived or encountered an unrecoverable error. An advisor thread also terminates when its consultation ends. |
| `agent.thread_message_received` | On the primary thread, a subagent sent the primary thread’s agent a report or question. Includes `from_session_thread_id` (java: `fromSessionThreadId`; php: `fromSessionThreadID`; csharp, go: `FromSessionThreadID`), `from_agent_name` (java, php: `fromAgentName`; csharp, go: `FromAgentName`), and `content` (csharp, go: `Content`). |
| `agent.thread_message_sent` | On the primary thread, the primary thread’s agent sent a subagent a task or follow-up message. Includes `to_session_thread_id` (java: `toSessionThreadId`; php: `toSessionThreadID`; csharp, go: `ToSessionThreadID`), `to_agent_name` (java, php: `toAgentName`; csharp, go: `ToAgentName`), and `content` (csharp, go: `Content`). |

Advisor consultations emit these same thread events under the reserved name `anthropic.advisor`. The name appears as `agent_name` (java, php: `agentName`; csharp, go: `AgentName`) on the thread lifecycle events and as `from_agent_name` (java, php: `fromAgentName`; csharp, go: `FromAgentName`) on the advice delivery. See [Give the session an advisor](https://platform.claude.com/docs/en/managed-agents/multiagent-orchestration#give-the-session-an-advisor) for the sequence.

A [workflow run](https://platform.claude.com/docs/en/managed-agents/workflow-runs)’s threads show on the primary stream as follows:

* **Lifecycle events:** Each run thread sends `session.thread_created`, with the run’s `workflow_run_id` (java: `workflowRunId`; php: `workflowRunID`; csharp, go: `WorkflowRunID`), and its `session.thread_status_running`, `session.thread_status_idle`, and `session.thread_status_terminated` events.
* **Message events:** A run thread’s prompt, an `agent.thread_message_received` event, stays on its own stream.
* **Run events:** `workflow_run.*` events also arrive on this stream; see [Run events](https://platform.claude.com/docs/en/managed-agents/workflow-runs#run-events).
* **Tool calls that wait on you:** The server cross-posts a run thread’s tool calls that need your client to this stream, as for any child thread. See [Tool permissions and custom tools](https://platform.claude.com/docs/en/managed-agents/session-threads#tool-permissions-and-custom-tools).
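
The lifecycle events on the primary stream are enough to keep a local view of each thread’s state. This is a minimal sketch over JSON-shaped events. The function name and the `created` label are hypothetical, and it assumes every `session.thread_status_*` event includes `session_thread_id`.

```python
STATUS_BY_EVENT = {
    "session.thread_status_running": "running",
    "session.thread_status_idle": "idle",
    "session.thread_status_terminated": "terminated",
}


def apply_event(threads: dict[str, dict], event: dict) -> None:
    """Update a thread-ID-keyed table in place from one primary-stream event."""
    event_type = event["type"]
    if event_type == "session.thread_created":
        threads[event["session_thread_id"]] = {
            "agent_name": event["agent_name"],
            "workflow_run_id": event.get("workflow_run_id"),  # None for non-run threads
            "status": "created",  # hypothetical label until a status event arrives
        }
    elif event_type in STATUS_BY_EVENT:
        # setdefault covers threads created before you connected to the stream.
        entry = threads.setdefault(event["session_thread_id"], {})  # assumed field
        entry["status"] = STATUS_BY_EVENT[event_type]
        entry["stop_reason"] = event.get("stop_reason")  # present on idle events
    # Message and workflow_run.* events don't change this table.
```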

## Session thread events

The primary thread receives critical events, such as thread lifecycle changes and requests that block on your client. To investigate a specific agent’s reasoning and tool calls, stream or list the events of that agent’s session thread.

Each session thread has its own event stream at `/v1/sessions/{session_id}/threads/{thread_id}/stream`. It accepts the same `event_deltas[]` parameter as the session-level stream, so you can preview a subagent’s text as the model generates it. A connection previews only the thread it’s reading: a child thread’s previews never appear on the session-level stream, so to watch a subagent live, open its own thread stream. See [Preview session thread events](https://platform.claude.com/docs/en/managed-agents/event-deltas#preview-session-thread-events) for opting in, accumulating, and reconciling previews.

In a workflow run, the server runs a workflow: a program that the primary thread’s agent writes. On each of the run’s threads, the first `agent.thread_message_received` is the prompt that the workflow wrote. Its `from_session_thread_id` (java: `fromSessionThreadId`; php: `fromSessionThreadID`; csharp, go: `FromSessionThreadID`) is the primary thread’s ID, and the API doesn’t set its `from_agent_name` (java, php: `fromAgentName`; csharp, go: `FromAgentName`). The API doesn’t guarantee the prompt’s text, so don’t parse it. The thread’s `session.thread_status_terminated` event, on the primary thread’s stream, tells you the thread is done. No event records the result it returned to the workflow.

A thread’s stream doesn’t replay earlier events. Right after `session.thread_created`, the event list of a run’s thread can also be empty, because the server writes the thread’s first event after it sends `session.thread_created`. To avoid missing events, open the thread’s stream first, then list the thread’s events, and skip each streamed event whose `id` (csharp, go: `ID`) the list already returned.
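
The stream-first, list-second order can be sketched as a single generator. It uses the Python SDK calls shown on this page. The helper name is hypothetical, and it assumes every streamed event has an `id`, so it’s meant for a stream opened without `event_deltas[]`.

```python
def thread_events(client, session_id, thread_id):
    """Yield a thread's past events, then its live events, without duplicates."""
    events = client.beta.sessions.threads.events
    # Open the stream first so nothing written during the list call is missed.
    with events.stream(thread_id, session_id=session_id) as stream:
        seen = set()
        for event in events.list(thread_id, session_id=session_id):
            seen.add(event.id)
            yield event
        for event in stream:
            # Assumption: every streamed event has an id.
            if event.id not in seen:
                yield event
```

Listing first would leave a gap: an event written between the list call and the stream connection would appear in neither.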

<Tabs>
  <Tab title="Stream session thread events">
    <CodeGroup>
      ```bash cURL
      curl -fsSN "https://api.anthropic.com/v1/sessions/$SESSION_ID/threads/$THREAD_ID/stream?beta=true" \
        -H "x-api-key: $ANTHROPIC_API_KEY" \
        -H "anthropic-version: 2026-10-21" \
        -H "anthropic-beta: managed-agents-2026-04-01"
      ```

      ```bash CLI
      ant beta:sessions:threads:events stream \
        --session-id "$SESSION_ID" \
        --thread-id "$THREAD_ID"
      ```

      ```python Python
      with client.beta.sessions.threads.events.stream(
          thread.id,
          session_id=session.id,
      ) as stream:
          for event in stream:
              match event.type:
                  case "agent.message":
                      for block in event.content:
                          if block.type == "text":
                              print(block.text, end="")
                  case "session.thread_status_idle":
                      break
      ```

      ```typescript TypeScript
      const stream = await client.beta.sessions.threads.events.stream(thread.id, {
        session_id: session.id
      });

      loop: for await (const event of stream) {
        switch (event.type) {
          case "agent.message":
            for (const block of event.content) {
              if (block.type === "text") {
                process.stdout.write(block.text);
              }
            }
            break;
          case "session.thread_status_idle":
            break loop;
        }
      }
      ```

      ```csharp C#
      await foreach (var evt in client.Beta.Sessions.Threads.Events.StreamStreaming(thread.ID, new() { SessionID = session.ID }))
      {
          if (evt.Value is BetaManagedAgentsAgentMessageEvent message)
          {
              foreach (var block in message.Content)
              {
                  if (block.Value is BetaManagedAgentsTextBlock textBlock)
                  {
                      Console.Write(textBlock.Text);
                  }
              }
          }
          else if (evt.Value is BetaManagedAgentsSessionThreadStatusIdleEvent)
          {
              break;
          }
      }
      ```

      ```go Go
      	stream := client.Beta.Sessions.Threads.Events.StreamEvents(ctx, thread.ID, anthropic.BetaSessionThreadEventStreamParams{
      		SessionID: session.ID,
      	})
      	defer stream.Close()

      loop:
      	for stream.Next() {
      		event := stream.Current()
      		switch event.Type {
      		case "agent.message":
      			for _, block := range event.AsAgentMessage().Content {
      				if block.Type == "text" {
      					fmt.Print(block.Text)
      				}
      			}
      		case "session.thread_status_idle":
      			break loop
      		}
      	}
      	if err := stream.Err(); err != nil {
      		panic(err)
      	}
      ```

      ```java Java
      try (var streamResponse = client.beta().sessions().threads().events().streamStreaming(
          thread.id(),
          EventStreamParams.builder()
              .sessionId(session.id())
              .build()
      )) {
          loop:
          for (var event : streamResponse) {
              switch (event.type().value()) {
                  case AGENT_MESSAGE -> {
                      for (var block : event.asAgentMessage().content()) {
                          block.text().ifPresent(textBlock -> IO.print(textBlock.text()));
                      }
                  }
                  case SESSION_THREAD_STATUS_IDLE -> {
                      break loop;
                  }
              }
          }
      }
      ```

      ```php PHP
      $stream = $client->beta->sessions->threads->events->streamStream(
          $thread->id,
          sessionID: $session->id,
      );

      foreach ($stream as $event) {
          switch (true) {
              case $event instanceof \Anthropic\Beta\Sessions\Events\ManagedAgentsAgentMessageEvent:
                  foreach ($event->content as $block) {
                      if ($block instanceof \Anthropic\Beta\Sessions\Events\ManagedAgentsTextBlock) {
                          echo $block->text;
                      }
                  }
                  break;
              case $event instanceof \Anthropic\Beta\Sessions\Events\ManagedAgentsSessionThreadStatusIdleEvent:
                  break 2;
          }
      }
      ```

      ```ruby Ruby
      client.beta.sessions.threads.events.stream_events(thread.id, session_id: session.id).each do |event|
        case event
        when Anthropic::Beta::Sessions::BetaManagedAgentsAgentMessageEvent
          event.content.each do |block|
            print block.text if block.is_a?(Anthropic::Beta::Sessions::BetaManagedAgentsTextBlock)
          end
        when Anthropic::Beta::Sessions::BetaManagedAgentsSessionThreadStatusIdleEvent
          break
        end
      end
      ```

      ```rust Rust
      use anthropic::types::beta::sessions::{
          events::BetaManagedAgentsAgentMessageContentBlock as Block,
          threads::BetaManagedAgentsStreamSessionThreadEvents as Event,
      };

      let events = client.beta().sessions().threads().events();
      let params = EventStreamParams::builder()
          .session_id(&session.id)
          .thread_id(&thread.id)
          .build();
      let mut stream = events.stream(params).await?;
      while let Some(event) = stream.try_next().await? {
          match event {
              Event::AgentMessage(event) => {
                  for block in event.content {
                      if let Block::Text(block) = block {
                          print!("{}", block.text);
                      }
                  }
              }
              Event::SessionThreadStatusIdle(_) => break,
              _ => {}
          }
      }
      ```
    </CodeGroup>
  </Tab>

  <Tab title="List session thread events">
    List a session thread’s past events to get its complete history.

    <CodeGroup>
      ```bash cURL
      curl -fsS "https://api.anthropic.com/v1/sessions/$SESSION_ID/threads/$THREAD_ID/events" \
        -H "x-api-key: $ANTHROPIC_API_KEY" \
        -H "anthropic-version: 2026-10-21" \
        -H "anthropic-beta: managed-agents-2026-04-01"
      ```

      ```bash CLI
      ant beta:sessions:threads:events list \
        --session-id "$SESSION_ID" \
        --thread-id "$THREAD_ID"
      ```

      ```python Python
      for event in client.beta.sessions.threads.events.list(
          thread.id,
          session_id=session.id,
      ):
          print(f"[{event.type}] {event.processed_at}")
      ```

      ```typescript TypeScript
      for await (const event of client.beta.sessions.threads.events.list(thread.id, {
        session_id: session.id
      })) {
        console.log(`[${event.type}] ${event.processed_at}`);
      }
      ```

      ```csharp C#
      var page = await client.Beta.Sessions.Threads.Events.List(thread.ID, new() { SessionID = session.ID });
      await foreach (var evt in page.Paginate())
      {
          Console.WriteLine($"[{evt.Type.Raw()}] {evt.ProcessedAt}");
      }
      ```

      ```go Go
      pager := client.Beta.Sessions.Threads.Events.ListAutoPaging(ctx, thread.ID, anthropic.BetaSessionThreadEventListParams{
      	SessionID: session.ID,
      })
      for pager.Next() {
      	event := pager.Current()
      	fmt.Printf("[%s] %s\n", event.Type, event.ProcessedAt)
      }
      if err := pager.Err(); err != nil {
      	panic(err)
      }
      ```

      ```java Java
      for (var event : client.beta().sessions().threads().events().list(
              thread.id(),
              EventListParams.builder()
                  .sessionId(session.id())
                  .build()
      ).autoPager()) {
          var processedAt = event.processedAt().map(OffsetDateTime::toString).orElse("pending");
          IO.println("[" + event.type().asString() + "] " + processedAt);
      }
      ```

      ```php PHP
      foreach (
          $client->beta->sessions->threads->events->list(
              $thread->id,
              sessionID: $session->id,
          )->pagingEachItem() as $event
      ) {
          echo "[{$event->type}] {$event->processedAt->format(DATE_RFC3339)}\n";
      }
      ```

      ```ruby Ruby
      client.beta.sessions.threads.events.list(
        thread.id,
        session_id: session.id
      ).auto_paging_each do |event|
        puts "[#{event.type}] #{event.processed_at}"
      end
      ```

      ```rust Rust
      let events = client.beta().sessions().threads().events();
      let params = EventListParams::builder()
          .session_id(&session.id)
          .thread_id(&thread.id)
          .build();
      let mut history = events.list(params).auto_pager();
      while let Some(event) = history.try_next().await? {
          println!("[{}] {:?}", event.kind(), event.processed_at());
      }
      ```
    </CodeGroup>
  </Tab>
</Tabs>

## Tool permissions and custom tools

A subagent sometimes needs something from your client, such as [permission](https://platform.claude.com/docs/en/managed-agents/events-and-streaming#tool-confirmation) to run a tool call or the [result of a custom tool](https://platform.claude.com/docs/en/managed-agents/events-and-streaming#handling-custom-tool-calls). When it does, the event is cross-posted to the **primary thread**, and `session_thread_id` identifies the session thread it came from. A tool call needs your permission under `always_ask`, or under [`auto`](https://platform.claude.com/docs/en/managed-agents/permission-policies#let-the-server-evaluate-each-call-with-auto) when the server reaches no determination.

For example, this cross-posted event reports that the `code-reviewer` subagent is idle and waiting on your client:

```json
{
  "type": "session.thread_status_idle",
  "id": "sevt_01ABC...",
  "session_thread_id": "sthr_01DEF...",
  "agent_name": "code-reviewer",
  "stop_reason": {
    "type": "requires_action",
    "event_ids": ["sevt_01XYZ..."]
  }
}
```
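A minimal sketch of reading an event with this shape, assuming you have already decoded it into a plain dictionary. It pairs each blocking event ID with the thread that raised it. The `pending_actions` helper and the sample IDs are hypothetical, not part of the SDK.

```python
def pending_actions(event: dict) -> list[tuple[str, str]]:
    """Hypothetical helper: return (thread ID, blocking event ID) pairs."""
    if event.get("type") != "session.thread_status_idle":
        return []
    stop_reason = event.get("stop_reason") or {}
    # Only a requires_action stop lists events that wait on your client.
    if stop_reason.get("type") != "requires_action":
        return []
    thread_id = event["session_thread_id"]
    return [(thread_id, event_id) for event_id in stop_reason["event_ids"]]


# Hypothetical IDs, for illustration only.
idle_event = {
    "type": "session.thread_status_idle",
    "id": "sevt_example_idle",
    "session_thread_id": "sthr_example",
    "agent_name": "code-reviewer",
    "stop_reason": {"type": "requires_action", "event_ids": ["sevt_example_call"]},
}

print(pending_actions(idle_event))  # [('sthr_example', 'sevt_example_call')]
```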

To respond, post `user.tool_confirmation` with `tool_use_id`, or `user.custom_tool_result` with `custom_tool_use_id`. The server routes the response to the correct thread automatically. The response can appear on both the primary thread and the subagent’s thread with different `id` values. To match the two copies, compare `type` and `tool_use_id` (or `custom_tool_use_id`), not `id`.

Some SDKs spell these fields differently:

| Field | Java | PHP | C#, Go |
| ----- | ----- | ----- | ----- |
| `tool_use_id` | `toolUseId` | `toolUseID` | `ToolUseID` |
| `custom_tool_use_id` | `customToolUseId` | `customToolUseID` | `CustomToolUseID` |
| `id` | `id` | `id` | `ID` |
| `type` | `type` | `type` | `Type` |
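One way to apply this matching rule, sketched under the assumption that events from both threads are plain dictionaries: key each response on its `type` and call ID, then keep the first copy of each key. The `merge_responses` helper and the sample IDs are hypothetical.

```python
# Which field holds the call ID for each response type.
CALL_ID_FIELD = {
    "user.tool_confirmation": "tool_use_id",
    "user.custom_tool_result": "custom_tool_use_id",
}


def merge_responses(*streams: list[dict]) -> list[dict]:
    """Hypothetical helper: keep one copy of each response across streams."""
    seen: dict[tuple[str, str], dict] = {}
    for stream in streams:
        for event in stream:
            field = CALL_ID_FIELD.get(event["type"])
            if field is None:
                continue  # Not a response event.
            # The key leaves out "id", which can differ between the two copies.
            seen.setdefault((event["type"], event[field]), event)
    return list(seen.values())


# Hypothetical IDs: one confirmation, seen on both threads.
primary = [{"type": "user.tool_confirmation", "id": "sevt_a", "tool_use_id": "sevt_call"}]
subagent = [{"type": "user.tool_confirmation", "id": "sevt_b", "tool_use_id": "sevt_call"}]

print(len(merge_responses(primary, subagent)))  # 1
```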

The session goes `idle` only when no thread is `running`, so `session.status_idle` can arrive long after a subagent’s call. You don’t have to wait for it: act on each call’s outcome as soon as the cross-posted `agent.custom_tool_use` event arrives. See [Act on the outcome of each call](https://platform.claude.com/docs/en/managed-agents/permission-policies#act-on-the-outcome-of-each-call).
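A minimal sketch of this ordering, assuming events arrive as plain dictionaries. The loop hands each `agent.custom_tool_use` event to a callback as soon as it is read, before any idle event shows up. The `dispatch_calls` function, the `handle_call` callback, and the simulated stream are hypothetical.

```python
from collections.abc import Callable, Iterable, Iterator


def dispatch_calls(events: Iterable[dict], handle_call: Callable[[dict], None]) -> None:
    """Hypothetical helper: act on each custom tool call as it arrives."""
    for event in events:
        if event["type"] == "agent.custom_tool_use":
            handle_call(event)  # No waiting for session.status_idle.


log: list[str] = []


def simulated_stream() -> Iterator[dict]:
    """Hypothetical stand-in for the primary thread's event stream."""
    for event in [
        {"type": "agent.custom_tool_use", "id": "sevt_example_call"},
        {"type": "session.thread_status_idle", "id": "sevt_example_thread_idle"},
        {"type": "session.status_idle", "id": "sevt_example_session_idle"},
    ]:
        log.append(f"received {event['type']}")
        yield event


dispatch_calls(simulated_stream(), lambda call: log.append(f"handled {call['id']}"))
print("\n".join(log))
# received agent.custom_tool_use
# handled sevt_example_call
# received session.thread_status_idle
# received session.status_idle
```

In a real client, `handle_call` is where your logic for each call’s outcome would go.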

Under `auto`, your `user.message` events can lead the server to allow a call it would otherwise deny. Nothing in a subagent’s thread counts as your intent. Your client posts no messages there, and the messages that the primary thread’s agent sends the subagent don’t count. When the server denies a call under `auto`, nothing is cross-posted: the event and the error tool result appear only on the subagent’s own [thread stream](https://platform.claude.com/docs/en/managed-agents/session-threads#session-thread-events), and the subagent keeps running.
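Because these denials never reach the primary thread, an audit has to read each subagent’s own events. This sketch assumes you have already fetched each thread’s events as plain dictionaries, and that a denied call carries an `evaluated_permission` value of `deny`. The `denied_calls` helper and the sample IDs are hypothetical.

```python
def denied_calls(events_by_thread: dict[str, list[dict]]) -> list[tuple[str, str]]:
    """Hypothetical helper: return (thread ID, event ID) for each denied call."""
    return [
        (thread_id, event["id"])
        for thread_id, events in events_by_thread.items()
        for event in events
        # Assumption: "deny" is the value the server records for a denied call.
        if event.get("evaluated_permission") == "deny"
    ]


# Hypothetical histories: the denial appears only on the subagent's thread.
histories = {
    "primary": [{"type": "session.thread_status_idle", "id": "sevt_idle"}],
    "sthr_reviewer": [
        {"type": "agent.tool_use", "id": "sevt_blocked", "evaluated_permission": "deny"},
    ],
}

print(denied_calls(histories))  # [('sthr_reviewer', 'sevt_blocked')]
```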

The following example goes inside the event loop of the [tool confirmation handler](https://platform.claude.com/docs/en/managed-agents/events-and-streaming#tool-confirmation). For each ID in `stop_reason.event_ids`, it sends a `user.tool_confirmation` that allows the call. Use it only in a session that has no custom tools and doesn’t run in a self-hosted sandbox. It treats every listed ID as a permission request, but `stop_reason.event_ids` can also list custom tool calls, whose results you send with `user.custom_tool_result`.

<CodeGroup exclude="shell:cURL, shell:CLI">
  <CodeGroupItem language="cURL">
    This workflow needs more logic than a single shell command. Use the [Anthropic SDK](https://platform.claude.com/docs/en/cli-sdks-libraries/overview) to run it.
  </CodeGroupItem>

  <CodeGroupItem language="CLI">
    This workflow needs more logic than a single shell command. Use the [Anthropic SDK](https://platform.claude.com/docs/en/cli-sdks-libraries/overview) to run it.
  </CodeGroupItem>

  ```python Python
  for event_id in stop.event_ids:
      client.beta.sessions.events.send(
          session.id,
          events=[
              {
                  "type": "user.tool_confirmation",
                  "tool_use_id": event_id,
                  "result": "allow",
              }
          ],
      )
  ```

  ```typescript TypeScript
  for (const eventId of stop.event_ids) {
    await client.beta.sessions.events.send(session.id, {
      events: [
        {
          type: "user.tool_confirmation",
          tool_use_id: eventId,
          result: "allow"
        }
      ]
    });
  }
  ```

  ```csharp C#
  foreach (var eventId in requiresAction.EventIds)
  {
      await client.Beta.Sessions.Events.Send(session.ID, new()
      {
          Events =
          [
              new BetaManagedAgentsUserToolConfirmationEventParams
              {
                  ToolUseID = eventId,
                  Result = BetaManagedAgentsUserToolConfirmationEventParamsResult.Allow,
              },
          ],
      });
  }
  ```

  ```go Go
  for _, eventID := range stopReason.EventIDs {
  	params := anthropic.BetaManagedAgentsUserToolConfirmationEventParams{
  		ToolUseID: eventID,
  		Result:    anthropic.BetaManagedAgentsUserToolConfirmationEventParamsResultAllow,
  	}
  	if _, err := client.Beta.Sessions.Events.Send(ctx, session.ID, anthropic.BetaSessionEventSendParams{
  		Events: []anthropic.BetaManagedAgentsEventParamsUnion{{OfUserToolConfirmation: &params}},
  	}); err != nil {
  		panic(err)
  	}
  }
  ```

  ```java Java
  for (var eventId : pendingToolUseIds) {
      client.beta().sessions().events().send(
          session.id(),
          EventSendParams.builder()
              .addEvent(BetaManagedAgentsUserToolConfirmationEventParams.builder()
                  .toolUseId(eventId)
                  .result(BetaManagedAgentsUserToolConfirmationEventParams.Result.ALLOW)
                  .build())
              .build()
      );
  }
  ```

  ```php PHP
  foreach ($event->stopReason->eventIDs as $eventId) {
      $client->beta->sessions->events->send($session->id, events: [[
          'type' => 'user.tool_confirmation',
          'tool_use_id' => $eventId,
          'result' => 'allow',
      ]]);
  }
  ```

  ```ruby Ruby
  event_ids.each do |event_id|
    client.beta.sessions.events.send_(session.id, events: [{
      type: "user.tool_confirmation",
      tool_use_id: event_id,
      result: "allow"
    }])
  end
  ```

  ```rust Rust
  for event_id in stop.event_ids {
      let allow = BetaManagedAgentsUserToolConfirmationResult::Allow;
      let confirmation =
          BetaManagedAgentsEventParams::user_tool_confirmation(event_id, allow);
      let params = EventSendParams::builder()
          .session_id(&session.id)
          .events([confirmation])
          .build();
      client.beta().sessions().events().send(params).await?;
  }
  ```
</CodeGroup>

The previous pattern answers the calls that an idle event lists, which makes it sensitive to event order. On the primary stream, a subagent’s `session.thread_status_idle` event can arrive before the `agent.tool_use`, `agent.mcp_tool_use`, or `agent.custom_tool_use` events that its `stop_reason.event_ids` lists. A `user.tool_confirmation` for a call whose event hasn’t arrived yet can return a 400 error. To avoid that, wait for each call’s own event to arrive on the primary stream, and answer the call then if its [`evaluated_permission`](https://platform.claude.com/docs/en/managed-agents/permission-policies#see-how-each-call-was-evaluated) value is `ask`. The field is `evaluatedPermission` in Java and PHP, and `EvaluatedPermission` in C# and Go.
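A minimal sketch of this per-call approach, assuming events are plain dictionaries. It ignores the idle event and builds a `user.tool_confirmation` only when a call’s own event arrives with `ask`. The `confirmation_for` helper, the `approve` callback, and the sample IDs are hypothetical, `deny` as the rejecting `result` value is an assumption, and custom tool calls are left out for brevity.

```python
from collections.abc import Callable
from typing import Optional

# Custom tool calls are left out of this sketch.
CALL_TYPES = {"agent.tool_use", "agent.mcp_tool_use"}


def confirmation_for(event: dict, approve: Callable[[dict], bool]) -> Optional[dict]:
    """Hypothetical helper: build a confirmation if this call is waiting on you."""
    if event["type"] not in CALL_TYPES or event.get("evaluated_permission") != "ask":
        return None
    return {
        "type": "user.tool_confirmation",
        "tool_use_id": event["id"],
        # Assumption: "deny" is the value that rejects the call.
        "result": "allow" if approve(event) else "deny",
    }


# Hypothetical stream in which the idle event arrives before the call it lists.
stream = [
    {
        "type": "session.thread_status_idle",
        "id": "sevt_idle",
        "stop_reason": {"type": "requires_action", "event_ids": ["sevt_call"]},
    },
    {"type": "agent.tool_use", "id": "sevt_call", "evaluated_permission": "ask"},
]

to_send = []
for event in stream:
    reply = confirmation_for(event, approve=lambda call: True)
    if reply is not None:
        to_send.append(reply)  # In a real client, send the event here.

print(to_send)
```

Each confirmation is built from the call’s own event, so it can’t be sent before that event has arrived.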

## Availability

Session threads are in beta on every model.

### API support

* **[Managed Agents](https://platform.claude.com/docs/en/managed-agents/overview)**: Always on.

#### Claude API, [Amazon Bedrock](https://platform.claude.com/docs/en/build-with-claude/claude-in-amazon-bedrock), [Claude Platform on AWS](https://platform.claude.com/docs/en/build-with-claude/claude-platform-on-aws), [Claude Models on Google Cloud (Anthropic managed)](https://platform.claude.com/docs/en/build-with-claude/claude-models-on-google-cloud/anthropic-managed)

| API | Status | Models |
| ----- | ----- | ----- |
| [Managed Agents](https://platform.claude.com/docs/en/managed-agents/overview) | Beta | [All models](https://platform.claude.com/docs/en/models/overview) |

### Required beta headers

[Beta headers overview](https://platform.claude.com/docs/en/api/beta-headers)

Beta headers give you access to experimental features and new model capabilities before they become part of the standard API. Session threads require the following header value:

* `managed-agents-2026-04-01`
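If you call the Claude API over raw HTTP, the value goes in the `anthropic-beta` request header. This sketch builds, but doesn’t send, a request for the primary thread’s event stream. It uses the `api.anthropic.com` host and API version `2026-10-21`, so it may not apply to the other platforms. The `stream_request` helper and the session ID are hypothetical.

```python
import os
import urllib.request


def stream_request(session_id: str, api_key: str) -> urllib.request.Request:
    """Hypothetical helper: build a request for the primary thread's stream."""
    # Claude API host and API version.
    return urllib.request.Request(
        f"https://api.anthropic.com/v1/sessions/{session_id}/events/stream",
        headers={
            "x-api-key": api_key,
            "anthropic-version": "2026-10-21",
            "anthropic-beta": "managed-agents-2026-04-01",
        },
    )


# Hypothetical session ID. The request is built but not sent.
request = stream_request("example_session", os.environ.get("ANTHROPIC_API_KEY", ""))
print(request.full_url)
```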

### Data handling

[Data handling overview](https://platform.claude.com/docs/en/manage-claude/api-and-data-retention#feature-eligibility)

| Item | Zero data retention | HIPAA |
| ----- | ----- | ----- |
| Status | Not eligible | Not eligible |
| Details | Not eligible for ZDR, except for self-hosted Managed Agents under Legacy ZDR. Sessions are stateful resources; transcripts persist until you delete them. [Learn more](https://platform.claude.com/docs/en/managed-agents/self-hosted-data-and-access#how-long-data-is-kept) | Not eligible for HIPAA. Applies to all Managed Agents sub-features. |

Applicable endpoints:

* `/v1/agents`
* `/v1/sessions`
* `/v1/environments`