---
title: Workflow runs
url: https://platform.claude.com/docs/en/managed-agents/workflow-runs
description: "Follow an agent's workflow runs: their states and events, when the work is done, requests while a run is open, budgets, and limits."
featureMetadata:
  topic:
    title: Managed Agents
    url: https://platform.claude.com/docs/en/managed-agents/overview
  status: beta
  betaHeader: managed-agents-2026-04-01
  zdr:
    eligibility: not-eligible
    note: Not eligible for ZDR, except for self-hosted Managed Agents under Legacy ZDR. Sessions are stateful resources; transcripts persist until you delete them.
  supportedModels:
    - claude-fable-5-2
    - claude-mythos-5-2
    - claude-fable-5-1
    - claude-mythos-5-1
    - claude-fable-5
    - claude-mythos-5
    - claude-mythos-preview
    - claude-opus-5-6
    - claude-opus-5-5
    - claude-opus-5
    - claude-sonnet-5-6
    - claude-sonnet-5-5
    - claude-sonnet-5
    - claude-haiku-5-5
    - claude-haiku-4-5-20251001
    - claude-opus-4-8
    - claude-opus-4-7
    - claude-opus-4-6
    - claude-sonnet-4-6
    - claude-opus-4-5-20251101
  supportedPlatforms:
    Claude API: beta
    Claude Platform on AWS: beta
    Claude Models on Google Cloud (Anthropic managed): beta
---

A **workflow** is a program that an agent writes to run many agents and combine what they return. A **workflow run** is the execution of one workflow. **[Dynamic workflows](https://platform.claude.com/docs/en/managed-agents/multiagent-orchestration#dynamic-workflows)** is the feature that lets an agent write workflows and start runs. You turn it on or off with the `workflows` (csharp, go: `Workflows`) setting in the agent’s `multiagent` (csharp, go: `Multiagent`) block.

The server runs a workflow in the background. Its agents work in [session threads](https://platform.claude.com/docs/en/managed-agents/session-threads) that the server creates as the workflow needs them. You follow runs on the session’s [event stream](https://platform.claude.com/docs/en/managed-agents/events-and-streaming). To stop a run, ask the agent to stop it (see [Interrupt a session with runs open](https://platform.claude.com/docs/en/managed-agents/workflow-runs#interrupt-a-session-with-runs-open)).

## How dynamic workflows work

The agent that the session runs writes each workflow for the work that you describe. The workflow runs other agents, collects what each one returns, and combines the results. That way, the agent can take on a task that is too large for one conversation, such as a review of hundreds of documents. While a run is open, the agent can keep working, check on the run, or end its turn.

<Frame>
  ![Layers of a workflow run: the run, its two phases, and the agent threads in each. Results pass from one phase to the next.](https://platform.claude.com/docs/images/workflow-anatomy.svg)

  * Who does the work
    * Agent on the primary thread
    * Workflow run
      * The server runs the workflow in the background
      * Phases of the run
        * Phase: Read the contracts
          * Agent threads in this phase
            * Agent thread
            * Agent thread
            * Agent thread
          * Agents work at the same time
        * Phase: Reconcile the findings
          * Agent threads in this phase
            * Agent thread
          * An agent works with the results
          * The program chooses what runs here and can repeat a step
  * What happens, in order
    * The agent writes a workflow (a program) and starts a run
      * From the agent to the workflow run
    * The program passes the results on
      * From the first phase to the second phase
    * Inside the second phase, the program can repeat a step
    * When the run ends, the agent reads what the run did
      * From the workflow run to the agent
</Frame>

The diagram shows one example. Each workflow that the agent writes has its own phases and agents. A run has these layers:

* **Workflow run:** The server runs the workflow in the background, as one workflow run. A session can have several runs open at the same time.
* **Phases:** A workflow can divide its work into phases. A phase is a named stage of the run, such as “Read the contracts.” You follow a run’s progress by its phase events.
* **Agent threads:** In a phase, the program runs agents. Each agent works in its own [session thread](https://platform.claude.com/docs/en/managed-agents/session-threads), on a prompt that the program wrote. An agent in a run is either an inline agent, which the program defines itself, or a [predefined agent](https://platform.claude.com/docs/en/managed-agents/multiagent-orchestration#predefined-and-inline-agents), which you add to the `predefined_agents` (java, php: `predefinedAgents`; csharp, go: `PredefinedAgents`) list of `workflows` (csharp, go: `Workflows`). For what each thread shows, see [A run’s threads](https://platform.claude.com/docs/en/managed-agents/workflow-runs#a-runs-threads).

The program can do the following:

* **Run agents at the same time:** The program can run many agents at the same time, which is called fanning out. In the diagram, three agents read contracts in the first phase.
* **Pass results from one agent to another:** Each agent returns its result to the program. The program can pass that result on to another agent. In the diagram, the agent in the second phase works with what the first three returned. A run’s agents also work with the same files, in the session’s sandbox.
* **Take the next step by itself:** An agent’s result goes to the program, not to the agent that the session runs. The program determines which agents run next, and it writes their prompts.
* **Repeat and choose:** Inside a phase, the program can repeat work and choose its next step from what an agent returned. For example, it can have a draft revised until a review passes or a set number of rounds is used up. In the diagram, the program can repeat a step inside the second phase.
* **Handle a failed agent:** When one of the run’s agents fails, the server usually runs that agent once more, on a new thread, while the other agents keep working. If the agent fails again, the program can handle the failure or let the failure end the run. A run whose program handles a failure can still end `completed`, so tell the agent that the session runs to report what failed.
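
You don’t write workflows yourself, but a minimal sketch can make these patterns concrete. The following Python only models the control flow, and it leaves out the server’s retry of a failed agent. `run_agent`, `workflow`, `passes_review`, and the file names are hypothetical.

```python
import asyncio
from typing import Callable


async def run_agent(prompt: str) -> str:
    """Hypothetical stand-in for one agent thread that returns a result."""
    await asyncio.sleep(0)
    if "corrupt" in prompt:
        raise RuntimeError(f"agent failed on: {prompt}")
    return f"done: {prompt}"


async def workflow(
    contracts: list[str],
    passes_review: Callable[[str], bool],
    max_rounds: int = 3,
) -> dict:
    # Phase 1: fan out. return_exceptions keeps one failure from ending the run.
    results = await asyncio.gather(
        *(run_agent(f"read {name}") for name in contracts),
        return_exceptions=True,
    )
    findings = [r for r in results if not isinstance(r, Exception)]
    failed = [c for c, r in zip(contracts, results) if isinstance(r, Exception)]

    # Phase 2: pass the findings on, then revise until the review passes
    # or the rounds are used up.
    draft = await run_agent("reconcile " + "; ".join(findings))
    rounds = 0
    while not passes_review(draft) and rounds < max_rounds:
        draft = await run_agent(f"revise {draft}")
        rounds += 1
    return {"draft": draft, "failed": failed, "rounds": rounds}


# Hypothetical review that passes after one revision.
report = asyncio.run(
    workflow(["a.pdf", "corrupt.pdf", "c.pdf"], lambda draft: "revise" in draft)
)
print(report["failed"], report["rounds"])  # ['corrupt.pdf'] 1
```

The sketch returns normally even though one agent failed, which is why a finished run doesn’t prove that all of its work succeeded.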

When the run ends, the agent that the session runs gets a turn to read what the run did. It can then answer you or start another run. [Run events](https://platform.claude.com/docs/en/managed-agents/workflow-runs#run-events) lists the cases where that turn comes later or doesn’t come.

You can guide how a run does the work, for example, how it splits the work and what it does when an agent fails. See [Tell the agent when to use a run](https://platform.claude.com/docs/en/managed-agents/multiagent-orchestration#tell-the-agent-when-to-use-a-run).

There’s no approval step before a run starts: the agent starts a run in the same turn that it writes the workflow. To review a plan first, tell the agent to describe the run and wait for your approval. As a run starts, `workflow_run.created` shows its name, description, and phases. If a run starts that you didn’t approve, ask the agent to stop it (see [Interrupt a session with runs open](https://platform.claude.com/docs/en/managed-agents/workflow-runs#interrupt-a-session-with-runs-open)).
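
A minimal sketch of that check, assuming events are plain dictionaries and that your client keeps its own `plan_approved` flag. `stop_request`, the flag, and the message wording are hypothetical. The function only builds the `user.message`; you still have to send it.

```python
from typing import Optional


def stop_request(event: dict, plan_approved: bool) -> Optional[dict]:
    """Hypothetical helper: build a stop request for an unapproved run."""
    if event["type"] != "workflow_run.created" or plan_approved:
        return None
    # The wording is an example.
    text = (
        f"Stop the workflow run {event['workflow_run_id']} "
        f"({event['name']}). I haven't approved it."
    )
    return {"type": "user.message", "content": [{"type": "text", "text": text}]}


# Placeholder event with only the fields this helper reads.
created = {
    "type": "workflow_run.created",
    "workflow_run_id": "wrun_example",
    "name": "Find change-of-control clauses",
}
request = stop_request(created, plan_approved=False)
```

The run has already started by the time this check fires, so it limits unapproved work instead of preventing it.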

## How a run moves through its states

<Frame>
  ![Workflow run states: running, idle, and ended, and what moves a run from one to another.](https://platform.claude.com/docs/images/workflow-run-states.svg)

  A run starts in Running when the agent starts it, or in Idle when the agent starts it after the budget is reached. A running run moves to Idle when the budget is reached, and an idle run moves back to Running when the budget is raised or removed. A running run moves to Ended when the workflow finishes, the agent stops it, it fails, its lifetime passes, or the session is archived. An idle run can end too, for example when the agent stops it or the session is archived.
</Frame>

A run starts as running or as idle. A running run becomes idle when it pauses, for example, when the session reaches its budget. Raising or removing the budget resumes the run, unless an interrupt also paused it. A running run ends when its workflow completes, the agent stops it, it fails, its lifetime passes, or the session is archived. An idle run can end too, for example, when the agent stops it or the session is archived.

A run is **open** from its `workflow_run.created` event until its `workflow_run.status_ended` event, whether it’s running or idle. A run is idle while it’s paused, for example, at the session’s budget.

A run has a [lifetime limit](https://platform.claude.com/docs/en/managed-agents/workflow-runs#limits), which the agent can set when it starts the run. Time that a run spends waiting on your client counts toward that lifetime. So does time spent paused, so a run that stays paused can end with `timeout_error`.

[Run events](https://platform.claude.com/docs/en/managed-agents/workflow-runs#run-events) report a run’s start, its phases, and its end. A pause at the budget also sends an event, but a pause after an interrupt might not. Every `workflow_run.*` event includes `workflow_run_id` (java: `workflowRunId`; php: `workflowRunID`; csharp, go: `WorkflowRunID`), which is `null` (python, rust: `None`; ruby: `nil`; java: `Optional.empty()`; go: `""`) only on a `workflow_run.error` when no run was created.
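
One way to track these states on your client is a small lookup from event type to state. This is a sketch that assumes events are plain dictionaries. The helper names and the `created` label, for a run that hasn’t reported a status yet, are hypothetical.

```python
# "created" is this sketch's own label for a run with no status event yet.
STATE_BY_EVENT = {
    "workflow_run.created": "created",
    "workflow_run.status_running": "running",
    "workflow_run.status_idle": "idle",
    "workflow_run.status_ended": "ended",
}


def apply_event(states: dict[str, str], event: dict) -> None:
    """Hypothetical helper: record the last state reported for a run."""
    state = STATE_BY_EVENT.get(event["type"])
    if state is None:
        # Includes workflow_run.error, which doesn't end a run.
        return
    states[event["workflow_run_id"]] = state


def open_run_ids(states: dict[str, str]) -> set[str]:
    """A run is open until it has ended, whether it's running or idle."""
    return {run_id for run_id, state in states.items() if state != "ended"}


states: dict[str, str] = {}
for event in [  # Placeholder events and IDs.
    {"type": "workflow_run.created", "workflow_run_id": "wrun_a"},
    {"type": "workflow_run.status_running", "workflow_run_id": "wrun_a"},
    {"type": "workflow_run.error", "workflow_run_id": None},
    {"type": "workflow_run.status_idle", "workflow_run_id": "wrun_a"},
]:
    apply_event(states, event)

print(states, open_run_ids(states))  # {'wrun_a': 'idle'} {'wrun_a'}
```

Because an interrupt can pause a run without an event, rely on the open set for decisions, and use `running` or `idle` only for display.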

## Run events

Run events arrive on the session’s event stream, which is the primary thread’s stream. Listing the session’s events also returns them. Run events don’t [trigger webhooks](https://platform.claude.com/docs/en/managed-agents/webhooks). Status events from the run’s threads arrive on the same stream, and each names its thread in `session_thread_id` (java: `sessionThreadId`; php: `sessionThreadID`; csharp, go: `SessionThreadID`). A thread belongs to a run if its `session.thread_created` event has that run’s `workflow_run_id` (java: `workflowRunId`; php: `workflowRunID`; csharp, go: `WorkflowRunID`).
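
To attribute a thread’s status events to a run, you can build the mapping as threads are created. This sketch assumes events are plain dictionaries and that `session.thread_created` names its thread in `session_thread_id`, like the status events do. `threads_by_run` and the IDs are hypothetical.

```python
from collections import defaultdict


def threads_by_run(events: list[dict]) -> dict[str, list[str]]:
    """Hypothetical helper: map each run ID to the threads it created."""
    grouped: dict[str, list[str]] = defaultdict(list)
    for event in events:
        if event["type"] != "session.thread_created":
            continue
        run_id = event.get("workflow_run_id")
        if run_id is not None:  # None: the thread isn't part of a run.
            # Assumption: the thread's ID is in session_thread_id.
            grouped[run_id].append(event["session_thread_id"])
    return dict(grouped)


def created(thread_id: str, run_id) -> dict:
    """Build a placeholder event with only the fields used above."""
    return {
        "type": "session.thread_created",
        "session_thread_id": thread_id,
        "workflow_run_id": run_id,
    }


grouped = threads_by_run(
    [created("t1", "wrun_a"), created("t2", None), created("t3", "wrun_a")]
)
print(grouped)  # {'wrun_a': ['t1', 't3']}
```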

| Event | When it arrives | What to do |
| ----- | ----- | ----- |
| `workflow_run.created` | The agent started a run. Includes the run’s ID (`wrun_…`) in `workflow_run_id` (java: `workflowRunId`; php: `workflowRunID`; csharp, go: `WorkflowRunID`), and the run’s `name` (csharp, go: `Name`) and `description` (csharp, go: `Description`). Also includes `phases` (csharp, go: `Phases`), the phases the workflow declares, each with an `id` (csharp, go: `ID`), a `name` (csharp, go: `Name`), and a `description` (csharp, go: `Description`). A `description` (csharp, go: `Description`) is `null` (python, rust: `None`; ruby: `nil`; java: `Optional.empty()`; go: `""`) when the workflow gives none. `phases` (csharp, go: `Phases`) is always present and can be empty. The run’s and phases’ `name` (csharp, go: `Name`) and `description` (csharp, go: `Description`) are text the model wrote, so they can repeat words from your request. A run’s `name` (csharp, go: `Name`) can also be one the server assigned. | Track the run as open. Show its `name` (csharp, go: `Name`) and its progress against `phases` (csharp, go: `Phases`). |
| `workflow_run.status_running` | The run started its work, which can be a while after `workflow_run.created`, or it resumed after a pause at the budget. A resume after an interrupt might not send it. A run that starts idle might get `workflow_run.status_idle` first. | Show the run as running. |
| `workflow_run.status_idle` | The run paused, for example, at the session’s budget. The event doesn’t say why. A pause after an interrupt might not send it. | To continue, see [Cost and budgets](https://platform.claude.com/docs/en/managed-agents/workflow-runs#cost-and-budgets) or [Interrupt a session with runs open](https://platform.claude.com/docs/en/managed-agents/workflow-runs#interrupt-a-session-with-runs-open). |
| `workflow_run.phase_started`, `workflow_run.phase_ended` | The workflow entered or left a phase, or the run’s end closed a phase that was still open. The end event doesn’t say whether the phase’s work completed. Both events include `workflow_run_phase_id` (java: `workflowRunPhaseId`; php: `workflowRunPhaseID`; csharp, go: `WorkflowRunPhaseID`). The end event also has `phase_started_id` (java: `phaseStartedId`; php: `phaseStartedID`; csharp, go: `PhaseStartedID`), the `id` (csharp, go: `ID`) of the start event it closes. Neither has the phase’s name: look it up by `workflow_run_phase_id` (java: `workflowRunPhaseId`; php: `workflowRunPhaseID`; csharp, go: `WorkflowRunPhaseID`) in the `phases` (csharp, go: `Phases`) of `workflow_run.created`. | Update progress. Phases normally run one at a time, in the order of `phases` (csharp, go: `Phases`), each at most once, but the API doesn’t guarantee this. Match a phase’s end to its start by `phase_started_id` (java: `phaseStartedId`; php: `phaseStartedID`; csharp, go: `PhaseStartedID`). Handle more than one open phase, a phase that isn’t in `phases` (csharp, go: `Phases`), and a listed phase that never starts, even in a run that completes. Every phase that starts also ends before the run’s `workflow_run.status_ended`. |
| `workflow_run.status_ended` | The run ended. Always the last of the run’s `workflow_run.*` events. Includes `result` (csharp, go: `Result`). | Read `result` (csharp, go: `Result`) (next table). The agent then gets a turn to read how the run ended. At the budget, or while the primary thread waits on your client, that turn comes later. After an interrupt, that turn might not come: send a `user.message`, or read `result` (csharp, go: `Result`) yourself. After an archive or termination, it doesn’t come. |
| `workflow_run.error` | The server reports an error in a run, or it refused to start one. A run that ends in `error` gets this event, with the same error, before its `workflow_run.status_ended`. Includes `error` (csharp, go: `Error`): a `type` (csharp, go: `Type`) and a `message` (csharp, go: `Message`) that is safe to log. `workflow_run_id` (java: `workflowRunId`; php: `workflowRunID`; csharp, go: `WorkflowRunID`) is `null` (python, rust: `None`; ruby: `nil`; java: `Optional.empty()`; go: `""`) when no run was created. | Log it, but don’t treat it as the run’s end. If `workflow_run_id` (java: `workflowRunId`; php: `workflowRunID`; csharp, go: `WorkflowRunID`) is `null` (python, rust: `None`; ruby: `nil`; java: `Optional.empty()`; go: `""`), no run started. Otherwise, keep tracking the run until its `workflow_run.status_ended`. |

With [async tools](https://platform.claude.com/docs/en/managed-agents/async-tools), the agent can read how a run ended while a call waits on your client.

The `result` of a `workflow_run.status_ended` event says how the run ended:

| `result` | Meaning |
| ----- | ----- |
| `{"type": "completed"}` | The workflow finished running. The result doesn’t say whether the work passed. A run can end `completed` even though work on its threads failed, or a thread couldn’t be created. To find failed work, read the events of each of the [run’s threads](https://platform.claude.com/docs/en/managed-agents/workflow-runs#a-runs-threads). |
| `{"type": "stopped"}` | The agent stopped the run, or the session was archived. The event doesn’t say which. Don’t treat these as the only causes. |
| `error` with `timeout_error` | The run reached its [lifetime limit](https://platform.claude.com/docs/en/managed-agents/workflow-runs#limits), which the agent can set. |
| `error` with `program_error` | The workflow failed: its code failed, or it broke a rule for workflows other than a limit. This error also occurs when one of the run’s threads failed or couldn’t be created, and the workflow let that end the run. |
| `error` with `thread_limit_error` | The run went over its [limit on the agents that a workflow starts](https://platform.claude.com/docs/en/managed-agents/workflow-runs#limits). |
| `error` with `unknown_error` | The server couldn’t continue the run, or the run went over one of the server’s other limits on workflows. |

An error result looks like `{"type": "error", "error": {"type": "timeout_error", "message": "..."}}`, where `message` is safe to log. Treat an unrecognized `result.type` as a run that ended some other way, and an unrecognized `error.type` as an error. When something the session depends on fails, such as the model, an MCP server, credentials, or billing, the failing thread’s stream gets a `session.error`. That doesn’t end a run by itself. But if it makes one of the run’s threads fail, and the workflow lets that end the run, the run ends with `program_error`.
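
A minimal sketch of reading `result` with those fallbacks, assuming it’s a plain dictionary. `describe_result` and the label text are hypothetical.

```python
# Labels are this sketch's own wording for the documented error types.
ERROR_LABELS = {
    "timeout_error": "lifetime limit reached",
    "program_error": "workflow failed",
    "thread_limit_error": "too many agents started",
    "unknown_error": "server couldn't continue",
}


def describe_result(result: dict) -> str:
    """Hypothetical helper: summarize how a run ended, for a log line."""
    kind = result.get("type")
    if kind == "completed":
        # The workflow finished. Work on its threads might still have failed.
        return "completed"
    if kind == "stopped":
        return "stopped"
    if kind == "error":
        error = result["error"]
        # An unrecognized error.type is still an error.
        label = ERROR_LABELS.get(error["type"], "error")
        return f"{label}: {error['message']}"
    # An unrecognized result.type: the run ended some other way.
    return "ended some other way"


timeout = {"type": "error", "error": {"type": "timeout_error", "message": "..."}}
print(describe_result(timeout))  # lifetime limit reached: ...
```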

For example, you ask the [contract-review agent](https://platform.claude.com/docs/en/managed-agents/multiagent-orchestration#turn-on-dynamic-workflows) which of 300 contracts have a change-of-control clause, and the agent starts a run:

1. `workflow_run.created` names the run “Find change-of-control clauses” and lists the phases “Read the contracts” and “Reconcile the findings” in `phases` (csharp, go: `Phases`). Then `workflow_run.status_running` follows.
2. Phase events mark each phase, and each thread the run creates sends `session.thread_created` with the run’s `workflow_run_id` (java: `workflowRunId`; php: `workflowRunID`; csharp, go: `WorkflowRunID`).
3. `workflow_run.status_ended` arrives with `result: {"type": "completed"}`.
4. The agent answers, “41 of the 300 contracts have one,” and `session.status_idle` arrives with `end_turn`.

The run’s first event lists its phases:

```json
{
  "type": "workflow_run.created",
  "id": "sevt_01abc...",
  "workflow_run_id": "wrun_01J8XkN5uT3vHpLqRfWdY2",
  "name": "Find change-of-control clauses",
  "description": "Reads each contract and lists those that have the clause.",
  "phases": [
    {
      "id": "wrph_01Kd3a1f3",
      "name": "Read the contracts",
      "description": "Reads each contract for the clause."
    },
    { "id": "wrph_01Kd3b7c9", "name": "Reconcile the findings", "description": null }
  ],
  "processed_at": "2026-10-09T14:01:45Z"
}
```

Each phase event names its phase by `workflow_run_phase_id`. That value normally matches an `id` in `phases`, but the API doesn’t guarantee it:

```json
{
  "type": "workflow_run.phase_started",
  "id": "sevt_01def...",
  "workflow_run_id": "wrun_01J8XkN5uT3vHpLqRfWdY2",
  "workflow_run_phase_id": "wrph_01Kd3a1f3",
  "processed_at": "2026-10-09T14:01:46Z"
}
```

The run’s last event reports how it ended:

```json
{
  "type": "workflow_run.status_ended",
  "id": "sevt_01ghi...",
  "workflow_run_id": "wrun_01J8XkN5uT3vHpLqRfWdY2",
  "result": { "type": "completed" },
  "processed_at": "2026-10-09T14:09:12Z"
}
```
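
A sketch of phase tracking for events like these, assuming they’re plain dictionaries. It keys open phases by the start event’s `id`, so it allows several open phases, and it falls back to the phase ID when `phases` doesn’t list the phase. `PhaseTracker` and the short IDs are hypothetical.

```python
class PhaseTracker:
    """Hypothetical helper: tracks which phases are open."""

    def __init__(self) -> None:
        self.names: dict[tuple[str, str], str] = {}  # (run ID, phase ID) -> name
        self.open: dict[str, str] = {}  # start event ID -> phase label

    def handle(self, event: dict) -> None:
        kind = event["type"]
        if kind == "workflow_run.created":
            for phase in event["phases"]:
                self.names[event["workflow_run_id"], phase["id"]] = phase["name"]
        elif kind == "workflow_run.phase_started":
            phase_id = event["workflow_run_phase_id"]
            key = (event["workflow_run_id"], phase_id)
            # Use the ID as the label for a phase that phases doesn't list.
            self.open[event["id"]] = self.names.get(key, phase_id)
        elif kind == "workflow_run.phase_ended":
            # Match the end to its start event, not to the phase ID.
            self.open.pop(event["phase_started_id"], None)


tracker = PhaseTracker()
for event in [  # Placeholder events with only the fields used above.
    {
        "type": "workflow_run.created",
        "workflow_run_id": "wrun_a",
        "phases": [{"id": "wrph_1", "name": "Read the contracts"}],
    },
    {
        "type": "workflow_run.phase_started",
        "id": "sevt_1",
        "workflow_run_id": "wrun_a",
        "workflow_run_phase_id": "wrph_1",
    },
    {
        "type": "workflow_run.phase_started",
        "id": "sevt_2",
        "workflow_run_id": "wrun_a",
        "workflow_run_phase_id": "wrph_unlisted",
    },
    {"type": "workflow_run.phase_ended", "phase_started_id": "sevt_1"},
]:
    tracker.handle(event)

print(tracker.open)  # {'sevt_2': 'wrph_unlisted'}
```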

## A run’s threads

Each agent in a run works in its own [session thread](https://platform.claude.com/docs/en/managed-agents/session-threads), which the server creates as the workflow needs it. You can list, read, and stream a run’s threads like any child thread, and answer their tool calls from the primary stream. To stop them, ask the agent to stop the run (see [Interrupt a session with runs open](https://platform.claude.com/docs/en/managed-agents/workflow-runs#interrupt-a-session-with-runs-open)).

* **Grouping:** A run’s thread has the run’s `workflow_run_id` (java: `workflowRunId`; php: `workflowRunID`; csharp, go: `WorkflowRunID`), as does the `session.thread_created` event that announces it. Other threads, and the `session.thread_created` events that announce them, have `workflow_run_id` (java: `workflowRunId`; php: `workflowRunID`; csharp, go: `WorkflowRunID`) set to `null` (python, rust: `None`; ruby: `nil`; java: `Optional.empty()`; go: `""`).
* **Agent:** `agent` (csharp, go: `Agent`) shows the agent the thread runs.
  * For an agent you added to the [`predefined_agents` (java, php: `predefinedAgents`; csharp, go: `PredefinedAgents`) list of `workflows` (csharp, go: `Workflows`)](https://platform.claude.com/docs/en/managed-agents/multiagent-orchestration#turn-on-dynamic-workflows) in `multiagent` (csharp, go: `Multiagent`), `agent` (csharp, go: `Agent`) has that agent’s `id` (csharp, go: `ID`) and `version` (csharp, go: `Version`). The thread of a subagent you listed shows them too.
  * For an agent the workflow defines (an inline agent), `agent` (csharp, go: `Agent`) has `type` `inline` and no `id` (csharp, go: `ID`) or `version` (csharp, go: `Version`). An inline agent has the system prompt the workflow wrote, not that of the session agent (the agent the session runs). It also has the name and description the workflow gave it, and the server assigns a name if the workflow gave none. It uses the session agent’s model. Its tools, MCP servers, and skills are a subset of the session agent’s. It normally gets all of them, but the API doesn’t guarantee that. Its tools keep their permission policies.
* **What the threads share:** A run’s threads work in the session’s sandbox, so every thread works with the same files. That includes the files of a memory store the session mounts. An agent the workflow defines uses its MCP servers with the credentials the session resolves for them. Each thread has its own conversation history.
* **Events:** A run thread’s `session.thread_created`, `session.thread_status_running`, `session.thread_status_idle`, and `session.thread_status_terminated` events also arrive on the primary stream (see [Run events](https://platform.claude.com/docs/en/managed-agents/workflow-runs#run-events)). Its message events stay on its own stream. The server sends its thread webhooks as for any child thread. For what the thread’s own stream records, see [Session thread events](https://platform.claude.com/docs/en/managed-agents/session-threads#session-thread-events).
* **Phases:** No event or field says which phase a thread works in, and threads of one run can have the same `agent_name` (java, php: `agentName`; csharp, go: `AgentName`). Follow a run’s progress by its phase events, and tell its threads apart by `session_thread_id` (java: `sessionThreadId`; php: `sessionThreadID`; csharp, go: `SessionThreadID`).
* **Archiving:** The server archives each thread no later than the end of its run. It can archive one sooner, once the thread returns its result or the run finishes with it. If the thread is still running or waiting on your client at that point, the server stops it first. An archived thread stays in the thread list, with status `terminated`. You don’t need to archive a run’s threads yourself.
* **Tools:** A run can create more than one thread for the same piece of work, so make the tools your agents call idempotent: calling one twice with the same input must be safe.
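
One way to make a custom tool safe to call twice is to remember its result by tool name and input. This is a sketch under the assumption that the same input means the same work, which might not hold for your tools. `run_once`, `file_ticket`, and the in-memory cache are hypothetical.

```python
import hashlib
import json
from typing import Callable

# Assumption: in-memory only. A real client would likely need durable storage.
_results: dict[str, str] = {}


def run_once(name: str, tool_input: dict, tool: Callable[[dict], str]) -> str:
    """Hypothetical helper: run the tool once per distinct name and input."""
    # Sorted keys give the same text for the same input, in any key order.
    payload = json.dumps([name, tool_input], sort_keys=True)
    key = hashlib.sha256(payload.encode()).hexdigest()
    if key not in _results:
        _results[key] = tool(tool_input)
    return _results[key]


tickets: list[dict] = []


def file_ticket(tool_input: dict) -> str:
    """Hypothetical tool with a side effect."""
    tickets.append(tool_input)
    return f"ticket {len(tickets)}"


first = run_once("file_ticket", {"contract": "a.pdf", "flag": True}, file_ticket)
second = run_once("file_ticket", {"flag": True, "contract": "a.pdf"}, file_ticket)
print(first, second, len(tickets))  # ticket 1 ticket 1 1
```

The key leaves out the event ID on purpose: a second thread that repeats the work sends its own event. The sketch isn’t safe for concurrent calls without a lock.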

<Tip>
  You can ask the agent for the workflow that it wrote for your request. Wait until the run has ended and the session is `idle`. Then send a `user.message` that asks the agent to print that workflow word for word, and not to start another run.

  ```text wrap
  Print the workflow that you started the run with, word for word, in one code block. Do not start another run.
  ```
</Tip>
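
A minimal sketch of sending that request only at the right time, assuming your client already tracks open runs and the session’s status. `workflow_request` and its parameters are hypothetical. It builds the event without sending it.

```python
from typing import Optional

PROMPT = (
    "Print the workflow that you started the run with, word for word, "
    "in one code block. Do not start another run."
)


def workflow_request(open_runs: set[str], session_status: str) -> Optional[dict]:
    """Hypothetical helper: return the user.message, or None if it's too early."""
    if open_runs or session_status != "idle":
        return None
    return {"type": "user.message", "content": [{"type": "text", "text": PROMPT}]}


message = workflow_request(set(), "idle")
```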

## Know when the work is done

While a run is running, expect the session to stay `running`, even when none of its threads is working. The session goes `idle` with `requires_action` when no thread is working and a thread waits on your client. An idle status alone doesn’t mean that the work is done. The work is done when both of these are true:

1. Every run you’ve seen created has its `workflow_run.status_ended`.
2. After that, a `session.status_idle` arrives with `stop_reason` (java, php: `stopReason`; csharp, go: `StopReason`) `end_turn`, and your own request, such as an interrupt, didn’t cause it. After you interrupt, count only an idle that comes after your next `user.message` or `user.define_outcome`.

Watch for these cases:

* **Paused runs:** A paused run doesn’t keep the session `running`, so the session can go idle while the run is still open. At the budget, for example, the session goes idle with `budget_reached`. The work isn’t done until the run ends.
* **Another run:** The agent can start a new run when it reads a result, so check both conditions again at each idle.
* **Outcomes:** If you [defined an outcome](https://platform.claude.com/docs/en/managed-agents/define-outcomes), no evaluation starts while a run is open, whether it’s running or idle. The turn in which the agent reads the run’s result can start one.
* **`retries_exhausted`:** The agent’s turn failed on an error: retries ran out, or the error can’t be retried, such as a billing failure. A run might still be running when this idle comes. If a run ended and the agent hasn’t read its result yet, the server starts a new turn with no input from you. The session goes `running` again, so wait for the next idle. If the session stays idle, read the `session.error` that came before it and fix the cause. Then send a `user.message`, or read each run’s `result` (csharp, go: `Result`) yourself.
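
The two conditions can be sketched as a small tracker. It assumes events are plain dictionaries, fed in order, including your own `user.message` and `user.define_outcome` events. It also assumes your client calls `note_interrupt` when it interrupts the session. `DoneTracker` and its methods are hypothetical.

```python
class DoneTracker:
    """Hypothetical helper: decides whether an event means the work is done."""

    def __init__(self) -> None:
        self.open_runs: set[str] = set()
        self.interrupted = False

    def note_interrupt(self) -> None:
        """Call this when your client interrupts the session."""
        self.interrupted = True

    def feed(self, event: dict) -> bool:
        kind = event["type"]
        if kind == "workflow_run.created":
            self.open_runs.add(event["workflow_run_id"])
        elif kind == "workflow_run.status_ended":
            self.open_runs.discard(event["workflow_run_id"])
        elif kind in ("user.message", "user.define_outcome"):
            # Assumption: your own events are fed in order with the rest.
            self.interrupted = False
        elif kind == "session.status_idle":
            return (
                event["stop_reason"]["type"] == "end_turn"
                and not self.open_runs
                and not self.interrupted
            )
        return False


idle = {"type": "session.status_idle", "stop_reason": {"type": "end_turn"}}
tracker = DoneTracker()
answers = [
    tracker.feed(event)
    for event in [  # Placeholder events and IDs.
        {"type": "workflow_run.created", "workflow_run_id": "wrun_a"},
        idle,  # A run is still open.
        {"type": "workflow_run.status_ended", "workflow_run_id": "wrun_a"},
        idle,  # No run is open.
    ]
]
print(answers)  # [False, False, False, True]
```

The tracker never reports done for `budget_reached` or `retries_exhausted`, so handle those stop reasons separately.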

## Follow a run

This sample follows a session from your message to the agent’s answer. It opens the stream and sends the message. Then it does the following:

* **Tracks each run** from its `workflow_run.created` to its `workflow_run.status_ended`, and prints each phase as it starts.

* **Answers custom tool calls** when each `agent.custom_tool_use` arrives. A run’s thread can wait on your client while the session stays `running`. The sample runs only allowed calls. For an `ask` call, it sends your decision first and runs the tool only if you approved the call. If your agent’s built-in or MCP tools [ask for confirmation](https://platform.claude.com/docs/en/managed-agents/events-and-streaming#tool-confirmation), add a branch that answers each `agent.tool_use` or `agent.mcp_tool_use` whose `evaluated_permission` (java, php: `evaluatedPermission`; csharp, go: `EvaluatedPermission`) is `ask`. The sample has none because a branch that allows every call would make `always_ask` behave like `always_allow`.

* **Stops** when the [work is done](https://platform.claude.com/docs/en/managed-agents/workflow-runs#know-when-the-work-is-done): no run is open, and the session goes idle with `end_turn`. It also stops in these cases:

  * The session terminates.
  * The session goes idle with any stop reason other than `end_turn` or `requires_action`, such as `budget_reached`, `retries_exhausted`, or `refusal`. The sample prints the reason and stops, so handle those in your own code. It stops on `retries_exhausted` even when the server is about to start a new turn by itself.

* **Keeps waiting** on `requires_action`, and on `end_turn` while a run is open.

This sample handles one call at a time, so other calls wait while someone approves one. If the call closes during that wait, for example, after an interrupt or because the server archived its thread, the sample still runs the tool.
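
If you need the confirmation branch for built-in or MCP tools, it might look like this sketch. It assumes those events have `id`, `name`, and `input` fields, like `agent.custom_tool_use` does, and that they’re plain dictionaries. `confirmation_for` and `decide` are hypothetical, and `decide` should ask a person or apply a real policy.

```python
from typing import Callable, Optional


def confirmation_for(
    event: dict, decide: Callable[[str, dict], bool]
) -> Optional[dict]:
    """Hypothetical helper: build the answer to a call that asks first."""
    if event["type"] not in ("agent.tool_use", "agent.mcp_tool_use"):
        return None
    if event.get("evaluated_permission") != "ask":
        return None
    # Assumption: the event has id, name, and input fields.
    allowed = decide(event["name"], event["input"])
    return {
        "type": "user.tool_confirmation",
        "tool_use_id": event["id"],
        "result": "allow" if allowed else "deny",
    }


# Placeholder event, and a policy that denies every call.
call = {
    "type": "agent.tool_use",
    "id": "sevt_1",
    "name": "example_tool",
    "input": {},
    "evaluated_permission": "ask",
}
answer = confirmation_for(call, lambda name, tool_input: False)
print(answer["result"])  # deny
```

The full sample, without that branch, follows.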

<CodeGroup exclude="shell">
  <CodeGroupItem language="cURL">
    This workflow needs more logic than a single shell command. Use the [Anthropic SDK](https://platform.claude.com/docs/en/cli-sdks-libraries/overview) to run it.
  </CodeGroupItem>

  <CodeGroupItem language="CLI">
    This workflow needs more logic than a single shell command. Use the [Anthropic SDK](https://platform.claude.com/docs/en/cli-sdks-libraries/overview) to run it.
  </CodeGroupItem>

  ```python Python
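  import anthropic

  client = anthropic.Anthropic()
  # Your application defines session_id, approved_by_user, and call_tool.

  open_runs: dict[str, str] = {}  # workflow_run_id -> run name
  phase_names: dict[tuple[str, str], str] = {}  # (run ID, phase ID) -> phase name

  # Open the stream before sending, so no early event is missed.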
  with client.beta.sessions.events.stream(session_id) as stream:
      client.beta.sessions.events.send(
          session_id,
          events=[
              {
                  "type": "user.message",
                  "content": [
                      {
                          "type": "text",
                          "text": "Which contracts in /contracts have a change-of-control clause?",
                      },
                  ],
              },
          ],
      )

      for event in stream:
          match event.type:
              case "workflow_run.created":
                  open_runs[event.workflow_run_id] = event.name
                  for phase in event.phases:
                      phase_names[event.workflow_run_id, phase.id] = phase.name
                  print(f"Run started: {event.name}")
              case "workflow_run.phase_started":
                  phase_id = event.workflow_run_phase_id
                  key = (event.workflow_run_id, phase_id)
                  print(f"  Phase: {phase_names.get(key, phase_id)}")
              case "workflow_run.status_ended":
                  name = open_runs.pop(event.workflow_run_id, event.workflow_run_id)
                  print(f"Run ended: {name} ({event.result.type})")
              case "agent.custom_tool_use":
                  # Answer on arrival.
                  try:
                      match event.evaluated_permission:
                          case "allow":
                              allowed = True
                          case "ask":
                              allowed = approved_by_user(event.name, event.input)
                              client.beta.sessions.events.send(
                                  session_id,
                                  events=[
                                      {
                                          "type": "user.tool_confirmation",
                                          "tool_use_id": event.id,
                                          "result": "allow" if allowed else "deny",
                                      },
                                  ],
                              )
                          case _:
                              allowed = False
                      # Run only allowed calls.
                      if allowed:
                          result = call_tool(event.name, event.input)
                          client.beta.sessions.events.send(
                              session_id,
                              events=[
                                  {
                                      "type": "user.custom_tool_result",
                                      "custom_tool_use_id": event.id,
                                      "content": [{"type": "text", "text": result}],
                                  },
                              ],
                          )
                  except anthropic.BadRequestError as error:
                      # A late result can be refused.
                      print(f"  Answer to {event.name} refused: {error.message}")
              case "session.status_idle":
                  stop_reason = event.stop_reason
                  match stop_reason.type:
                      case "end_turn":
                          if not open_runs:
                              break
                      # requires_action: keep reading.
                      case "requires_action":
                          pass
                      # Any other stop reason: print it and stop.
                      case _:
                          print(f"Session idle: {stop_reason.type}")
                          break
              case "session.status_terminated":
                  break
  ```

  ```typescript TypeScript
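  import Anthropic from "@anthropic-ai/sdk";

  const client = new Anthropic();
  // Your application defines sessionId, approvedByUser, and callTool.

  const openRuns = new Map<string, string>(); // workflow_run_id -> run name
  const phaseNames = new Map<string, string>(); // "run ID:phase ID" -> phase name

  // Open the stream before sending, so no early event is missed.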
  const stream = await client.beta.sessions.events.stream(sessionId);
  await client.beta.sessions.events.send(sessionId, {
    events: [
      {
        type: "user.message",
        content: [
          {
            type: "text",
            text: "Which contracts in /contracts have a change-of-control clause?"
          }
        ]
      }
    ]
  });

  events: for await (const event of stream) {
    switch (event.type) {
      case "workflow_run.created":
        openRuns.set(event.workflow_run_id, event.name);
        for (const phase of event.phases) {
          phaseNames.set(`${event.workflow_run_id}:${phase.id}`, phase.name);
        }
        console.log(`Run started: ${event.name}`);
        break;
      case "workflow_run.phase_started": {
        const phaseId = event.workflow_run_phase_id;
        const phaseName = phaseNames.get(`${event.workflow_run_id}:${phaseId}`);
        console.log(`  Phase: ${phaseName ?? phaseId}`);
        break;
      }
      case "workflow_run.status_ended": {
        const name = openRuns.get(event.workflow_run_id) ?? event.workflow_run_id;
        openRuns.delete(event.workflow_run_id);
        console.log(`Run ended: ${name} (${event.result.type})`);
        break;
      }
      case "agent.custom_tool_use": {
        // Answer on arrival.
        try {
          let allowed = false;
          switch (event.evaluated_permission) {
            case "allow":
              allowed = true;
              break;
            case "ask":
              allowed = await approvedByUser(event.name, event.input);
              await client.beta.sessions.events.send(sessionId, {
                events: [
                  {
                    type: "user.tool_confirmation",
                    tool_use_id: event.id,
                    result: allowed ? "allow" : "deny"
                  }
                ]
              });
              break;
          }
          // Run only allowed calls.
          if (allowed) {
            const result = await callTool(event.name, event.input);
            await client.beta.sessions.events.send(sessionId, {
              events: [
                {
                  type: "user.custom_tool_result",
                  custom_tool_use_id: event.id,
                  content: [{ type: "text", text: result }]
                }
              ]
            });
          }
        } catch (error) {
          // The server can return 400 for a result once it has archived the call's thread.
          if (!(error instanceof Anthropic.BadRequestError)) {
            throw error;
          }
          console.log(`  Answer to ${event.name} refused: ${error.message}`);
        }
        break;
      }
      case "session.status_idle":
        switch (event.stop_reason.type) {
          case "end_turn":
            if (openRuns.size === 0) {
              break events;
            }
            break;
          // An idle with requires_action waits on your client, so keep reading.
          case "requires_action":
            break;
          // Any other stop reason: print it and stop.
          default:
            console.log(`Session idle: ${event.stop_reason.type}`);
            break events;
        }
        break;
      case "session.status_terminated":
        break events;
    }
  }
  ```

  ```csharp C#
  var openRuns = new Dictionary<string, string>(); // workflow_run_id -> run name
  var phaseNames = new Dictionary<(string, string), string>(); // (run ID, phase ID) -> phase name

  // Open the stream before sending. The raw-response call opens the stream now.
  // The plain call would wait for the first read.
  using var stream = await client.Beta.Sessions.Events.WithRawResponse.StreamStreaming(sessionId);
  await client.Beta.Sessions.Events.Send(sessionId, new()
  {
      Events =
      [
          new BetaManagedAgentsUserMessageEventParams
          {
              Content =
              [
                  new BetaManagedAgentsTextBlock
                  {
                      Text = "Which contracts in /contracts have a change-of-control clause?",
                  },
              ],
          },
      ],
  });

  await foreach (var streamEvent in stream.Enumerate())
  {
      if (streamEvent.Value is BetaManagedAgentsWorkflowRunCreatedEvent created)
      {
          openRuns[created.WorkflowRunID] = created.Name;
          foreach (var listed in created.Phases)
          {
              phaseNames[(created.WorkflowRunID, listed.ID)] = listed.Name;
          }
          Console.WriteLine($"Run started: {created.Name}");
      }
      else if (streamEvent.Value is BetaManagedAgentsWorkflowRunPhaseStartedEvent phase)
      {
          var phaseId = phase.WorkflowRunPhaseID;
          var key = (phase.WorkflowRunID, phaseId);
          Console.WriteLine($"  Phase: {phaseNames.GetValueOrDefault(key, phaseId)}");
      }
      else if (streamEvent.Value is BetaManagedAgentsWorkflowRunStatusEndedEvent ended)
      {
          var name = openRuns.GetValueOrDefault(ended.WorkflowRunID, ended.WorkflowRunID);
          openRuns.Remove(ended.WorkflowRunID);
          var outcome = ended.Result.Value switch
          {
              BetaManagedAgentsWorkflowRunResultCompleted => "completed",
              BetaManagedAgentsWorkflowRunResultStopped => "stopped",
              BetaManagedAgentsWorkflowRunResultError => "error",
              _ => "ended",
          };
          Console.WriteLine($"Run ended: {name} ({outcome})");
      }
      else if (streamEvent.Value is BetaManagedAgentsAgentCustomToolUseEvent toolUse)
      {
          // Answer on arrival.
          try
          {
              var allowed = false;
              switch (toolUse.EvaluatedPermission?.Value())
              {
                  case BetaManagedAgentsAgentEvaluatedPermission.Allow:
                      allowed = true;
                      break;
                  case BetaManagedAgentsAgentEvaluatedPermission.Ask:
                      allowed = await ApprovedByUser(toolUse.Name, toolUse.Input);
                      await client.Beta.Sessions.Events.Send(sessionId, new()
                      {
                          Events =
                          [
                              new BetaManagedAgentsUserToolConfirmationEventParams
                              {
                                  ToolUseID = toolUse.ID,
                                  Result = allowed
                                      ? BetaManagedAgentsUserToolConfirmationEventParamsResult.Allow
                                      : BetaManagedAgentsUserToolConfirmationEventParamsResult.Deny,
                              },
                          ],
                      });
                      break;
              }
              // Run only allowed calls.
              if (allowed)
              {
                  var result = await CallTool(toolUse.Name, toolUse.Input);
                  await client.Beta.Sessions.Events.Send(sessionId, new()
                  {
                      Events =
                      [
                          new BetaManagedAgentsUserCustomToolResultEventParams
                          {
                              CustomToolUseID = toolUse.ID,
                              Content = [new BetaManagedAgentsTextBlock { Text = result }],
                          },
                      ],
                  });
              }
          }
          catch (AnthropicBadRequestException error)
          {
              // The server can return 400 for a result once it has archived the call's thread.
              Console.WriteLine($"  Answer to {toolUse.Name} refused: {error.Message}");
          }
      }
      else if (streamEvent.Value is BetaManagedAgentsSessionStatusIdleEvent idle)
      {
          var finished = idle.StopReason?.Value is BetaManagedAgentsSessionEndTurn;
          if (openRuns.Count == 0 && finished)
          {
              break;
          }
          // An idle with requires_action waits on your client, so keep reading.
          // Any other stop reason: print it and stop.
          if (!finished && idle.StopReason?.Value is not BetaManagedAgentsSessionRequiresAction)
          {
              var reason = idle.StopReason?.Type.Raw();
              Console.WriteLine($"Session idle: {reason}");
              break;
          }
      }
      else if (streamEvent.Value is BetaManagedAgentsSessionStatusTerminatedEvent)
      {
          break;
      }
  }
  ```

  ```go Go
  	openRuns := map[string]string{}      // workflow_run_id -> run name
  	phaseNames := map[[2]string]string{} // {run ID, phase ID} -> phase name

  	// Open the stream before sending.
  	stream := client.Beta.Sessions.Events.StreamEvents(ctx, sessionID, anthropic.BetaSessionEventStreamParams{})
  	defer stream.Close()

  	if _, err := client.Beta.Sessions.Events.Send(ctx, sessionID, anthropic.BetaSessionEventSendParams{
  		Events: []anthropic.BetaManagedAgentsEventParamsUnion{{
  			OfUserMessage: &anthropic.BetaManagedAgentsUserMessageEventParams{
  				Content: []anthropic.BetaManagedAgentsUserMessageEventParamsContentUnion{{
  					OfText: &anthropic.BetaManagedAgentsTextBlockParam{
  						Text: "Which contracts in /contracts have a change-of-control clause?",
  					},
  				}},
  			},
  		}},
  	}); err != nil {
  		panic(err)
  	}

  events:
  	for stream.Next() {
  		switch event := stream.Current().AsAny().(type) {
  		case anthropic.BetaManagedAgentsWorkflowRunCreatedEvent:
  			openRuns[event.WorkflowRunID] = event.Name
  			for _, phase := range event.Phases {
  				phaseNames[[2]string{event.WorkflowRunID, phase.ID}] = phase.Name
  			}
  			fmt.Printf("Run started: %s\n", event.Name)
  		case anthropic.BetaManagedAgentsWorkflowRunPhaseStartedEvent:
  			phaseName, ok := phaseNames[[2]string{event.WorkflowRunID, event.WorkflowRunPhaseID}]
  			if !ok {
  				phaseName = event.WorkflowRunPhaseID
  			}
  			fmt.Printf("  Phase: %s\n", phaseName)
  		case anthropic.BetaManagedAgentsWorkflowRunStatusEndedEvent:
  			name, ok := openRuns[event.WorkflowRunID]
  			if !ok {
  				name = event.WorkflowRunID
  			}
  			delete(openRuns, event.WorkflowRunID)
  			fmt.Printf("Run ended: %s (%s)\n", name, event.Result.Type)
  		case anthropic.BetaManagedAgentsAgentCustomToolUseEvent:
  			// Answer on arrival.
  			var err error
  			allowed := false
  			switch event.EvaluatedPermission {
  			case anthropic.BetaManagedAgentsAgentEvaluatedPermissionAllow:
  				allowed = true
  			case anthropic.BetaManagedAgentsAgentEvaluatedPermissionAsk:
  				allowed = approvedByUser(event.Name, event.Input)
  				decision := anthropic.BetaManagedAgentsUserToolConfirmationEventParamsResultDeny
  				if allowed {
  					decision = anthropic.BetaManagedAgentsUserToolConfirmationEventParamsResultAllow
  				}
  				_, err = client.Beta.Sessions.Events.Send(ctx, sessionID, anthropic.BetaSessionEventSendParams{
  					Events: []anthropic.BetaManagedAgentsEventParamsUnion{{
  						OfUserToolConfirmation: &anthropic.BetaManagedAgentsUserToolConfirmationEventParams{
  							ToolUseID: event.ID,
  							Result:    decision,
  						},
  					}},
  				})
  			}
  			// Run only allowed calls.
  			if allowed && err == nil {
  				result := callTool(event.Name, event.Input)
  				_, err = client.Beta.Sessions.Events.Send(ctx, sessionID, anthropic.BetaSessionEventSendParams{
  					Events: []anthropic.BetaManagedAgentsEventParamsUnion{{
  						OfUserCustomToolResult: &anthropic.BetaManagedAgentsUserCustomToolResultEventParams{
  							CustomToolUseID: event.ID,
  							Content: []anthropic.BetaManagedAgentsUserCustomToolResultEventParamsContentUnion{{
  								OfText: &anthropic.BetaManagedAgentsTextBlockParam{
  									Text: result,
  								},
  							}},
  						},
  					}},
  				})
  			}
  			if err != nil {
  				// The server can return 400 for a result once it has archived the call's thread.
  				var apiErr *anthropic.Error
  				if !errors.As(err, &apiErr) || apiErr.StatusCode != http.StatusBadRequest {
  					panic(err)
  				}
  				fmt.Printf("  Answer to %s refused: %v\n", event.Name, err)
  			}
  		case anthropic.BetaManagedAgentsSessionStatusIdleEvent:
  			switch event.StopReason.AsAny().(type) {
  			case anthropic.BetaManagedAgentsSessionEndTurn:
  				if len(openRuns) == 0 {
  					break events
  				}
  			// An idle with requires_action waits on your client, so keep reading.
  			case anthropic.BetaManagedAgentsSessionRequiresAction:
  			// Any other stop reason: print it and stop.
  			default:
  				fmt.Printf("Session idle: %s\n", event.StopReason.Type)
  				break events
  			}
  		case anthropic.BetaManagedAgentsSessionStatusTerminatedEvent:
  			break events
  		}
  	}
  	if err := stream.Err(); err != nil {
  		panic(err)
  	}
  ```

  ```java Java
  var openRuns = new HashMap<String, String>(); // workflow_run_id -> run name
  var phaseNames = new HashMap<String, String>(); // "run ID:phase ID" -> phase name

  // Open the stream before sending.
  try (var stream = client.beta().sessions().events().streamStreaming(sessionId)) {
      client.beta().sessions().events().send(
          sessionId,
          EventSendParams.builder()
              .addEvent(BetaManagedAgentsUserMessageEventParams.builder()
                  .addTextContent("Which contracts in /contracts have a change-of-control clause?")
                  .build())
              .build()
      );

      events:
      for (var event : stream) {
          switch (event.type().value()) {
              case WORKFLOW_RUN_CREATED -> {
                  var created = event.asWorkflowRunCreated();
                  openRuns.put(created.workflowRunId(), created.name());
                  created.phases().forEach(phase ->
                      phaseNames.put(created.workflowRunId() + ":" + phase.id(), phase.name()));
                  IO.println("Run started: " + created.name());
              }
              case WORKFLOW_RUN_PHASE_STARTED -> {
                  var started = event.asWorkflowRunPhaseStarted();
                  var phaseId = started.workflowRunPhaseId();
                  var key = started.workflowRunId() + ":" + phaseId;
                  IO.println("  Phase: " + phaseNames.getOrDefault(key, phaseId));
              }
              case WORKFLOW_RUN_STATUS_ENDED -> {
                  var ended = event.asWorkflowRunStatusEnded();
                  var name = openRuns.getOrDefault(ended.workflowRunId(), ended.workflowRunId());
                  openRuns.remove(ended.workflowRunId());
                  var result = ended.result();
                  var outcome = switch (result.type().value()) {
                      case COMPLETED -> "completed";
                      case STOPPED -> "stopped";
                      case ERROR -> "error";
                      default -> "ended";
                  };
                  IO.println("Run ended: " + name + " (" + outcome + ")");
              }
              case AGENT_CUSTOM_TOOL_USE -> {
                  // Answer on arrival.
                  var toolUse = event.asAgentCustomToolUse();
                  var permission = toolUse.evaluatedPermission().orElse(null);
                  if (permission == null) {
                      continue;
                  }
                  try {
                      var allowed = false;
                      switch (permission.value()) {
                          case ALLOW -> allowed = true;
                          case ASK -> {
                              allowed = approvedByUser(toolUse.name(), toolUse.input());
                              client.beta().sessions().events().send(
                                  sessionId,
                                  EventSendParams.builder()
                                      .addEvent(BetaManagedAgentsUserToolConfirmationEventParams.builder()
                                          .toolUseId(toolUse.id())
                                          .result(allowed
                                              ? BetaManagedAgentsUserToolConfirmationEventParams.Result.ALLOW
                                              : BetaManagedAgentsUserToolConfirmationEventParams.Result.DENY)
                                          .build())
                                      .build());
                          }
                          default -> {}
                      }
                      // Run only allowed calls.
                      if (allowed) {
                          var result = callTool(toolUse.name(), toolUse.input());
                          client.beta().sessions().events().send(
                              sessionId,
                              EventSendParams.builder()
                                  .addEvent(BetaManagedAgentsUserCustomToolResultEventParams.builder()
                                      .customToolUseId(toolUse.id())
                                      .addTextContent(result)
                                      .build())
                                  .build());
                      }
                  } catch (BadRequestException e) {
                      // The server can return 400 for a result once it has archived the call's thread.
                      IO.println("  Answer to " + toolUse.name() + " refused: " + e.getMessage());
                  }
              }
              case SESSION_STATUS_IDLE -> {
                  var stopReason = event.asSessionStatusIdle().stopReason();
                  switch (stopReason.type().value()) {
                      case END_TURN -> {
                          if (openRuns.isEmpty()) {
                              break events;
                          }
                      }
                      // An idle with requires_action waits on your client, so keep reading.
                      case REQUIRES_ACTION -> {}
                      // Any other stop reason: print it and stop.
                      default -> {
                          IO.println("Session idle: " + stopReason.type().asString());
                          break events;
                      }
                  }
              }
              case SESSION_STATUS_TERMINATED -> {
                  break events;
              }
              default -> {}
          }
      }
  }
  ```

  ```php PHP
  $openRuns = []; // workflow_run_id => run name
  $phaseNames = []; // run ID => [phase ID => phase name]

  // Open the stream before sending.
  $stream = $client->beta->sessions->events->streamStream($sessionId);
  $client->beta->sessions->events->send(
      $sessionId,
      events: [
          [
              'type' => 'user.message',
              'content' => [
                  ['type' => 'text', 'text' => 'Which contracts in /contracts have a change-of-control clause?'],
              ],
          ],
      ],
  );

  foreach ($stream as $event) {
      switch (true) {
          case $event instanceof \Anthropic\Beta\Sessions\Events\ManagedAgentsWorkflowRunCreatedEvent:
              $openRuns[$event->workflowRunID] = $event->name;
              foreach ($event->phases as $phase) {
                  $phaseNames[$event->workflowRunID][$phase->id] = $phase->name;
              }
              echo "Run started: {$event->name}", PHP_EOL;
              break;
          case $event instanceof \Anthropic\Beta\Sessions\Events\ManagedAgentsWorkflowRunPhaseStartedEvent:
              $phaseId = $event->workflowRunPhaseID;
              echo '  Phase: ', $phaseNames[$event->workflowRunID][$phaseId] ?? $phaseId, PHP_EOL;
              break;
          case $event instanceof \Anthropic\Beta\Sessions\Events\ManagedAgentsWorkflowRunStatusEndedEvent:
              $name = $openRuns[$event->workflowRunID] ?? $event->workflowRunID;
              unset($openRuns[$event->workflowRunID]);
              echo "Run ended: {$name} ({$event->result->type})", PHP_EOL;
              break;
          case $event instanceof \Anthropic\Beta\Sessions\Events\ManagedAgentsAgentCustomToolUseEvent:
              // Answer on arrival.
              try {
                  $allowed = false;
                  switch ($event->evaluatedPermission ?? null) {
                      case 'allow':
                          $allowed = true;
                          break;
                      case 'ask':
                          $allowed = approvedByUser($event->name, $event->input);
                          $client->beta->sessions->events->send(
                              $sessionId,
                              events: [
                                  [
                                      'type' => 'user.tool_confirmation',
                                      'tool_use_id' => $event->id,
                                      'result' => $allowed ? 'allow' : 'deny',
                                  ],
                              ],
                          );
                          break;
                  }
                  // Run only allowed calls.
                  if ($allowed) {
                      $result = callTool($event->name, $event->input);
                      $client->beta->sessions->events->send(
                          $sessionId,
                          events: [
                              [
                                  'type' => 'user.custom_tool_result',
                                  'custom_tool_use_id' => $event->id,
                                  'content' => [['type' => 'text', 'text' => $result]],
                              ],
                          ],
                      );
                  }
              } catch (\Anthropic\Core\Exceptions\BadRequestException $error) {
                  // The server can return 400 for a result once it has archived the call's thread.
                  echo "  Answer to {$event->name} refused: {$error->getMessage()}", PHP_EOL;
              }
              break;
          case $event instanceof \Anthropic\Beta\Sessions\Events\ManagedAgentsSessionStatusIdleEvent:
              switch ($event->stopReason->type) {
                  case 'end_turn':
                      if (!$openRuns) {
                          break 3; // Break foreach loop
                      }
                      break;
                  // An idle with requires_action waits on your client, so keep reading.
                  case 'requires_action':
                      break;
                  // Any other stop reason: print it and stop.
                  default:
                      echo "Session idle: {$event->stopReason->type}", PHP_EOL;
                      break 3; // Break foreach loop
              }
              break;
          case $event instanceof \Anthropic\Beta\Sessions\Events\ManagedAgentsSessionStatusTerminatedEvent:
              break 2; // Break foreach loop
      }
  }
  $stream->close();
  ```

  ```ruby Ruby
  open_runs = {} # workflow_run_id => run name
  phase_names = {} # [run ID, phase ID] => phase name

  # Open the stream before sending.
  stream = client.beta.sessions.events.stream_events(session_id)

  client.beta.sessions.events.send_(
    session_id,
    events: [{
      type: "user.message",
      content: [{ type: "text", text: "Which contracts in /contracts have a change-of-control clause?" }]
    }]
  )

  stream.each do |event|
    case event
    when Anthropic::Beta::Sessions::BetaManagedAgentsWorkflowRunCreatedEvent
      open_runs[event.workflow_run_id] = event.name
      event.phases.each { |phase| phase_names[[event.workflow_run_id, phase.id]] = phase.name }
      puts "Run started: #{event.name}"
    when Anthropic::Beta::Sessions::BetaManagedAgentsWorkflowRunPhaseStartedEvent
      phase_id = event.workflow_run_phase_id
      puts "  Phase: #{phase_names.fetch([event.workflow_run_id, phase_id], phase_id)}"
    when Anthropic::Beta::Sessions::BetaManagedAgentsWorkflowRunStatusEndedEvent
      name = open_runs.delete(event.workflow_run_id) || event.workflow_run_id
      puts "Run ended: #{name} (#{event.result.type})"
    when Anthropic::Beta::Sessions::BetaManagedAgentsAgentCustomToolUseEvent
      # Answer on arrival.
      begin
        allowed = false
        case event.evaluated_permission
        when :allow
          allowed = true
        when :ask
          allowed = approved_by_user.call(event.name, event.input)
          client.beta.sessions.events.send_(
            session_id,
            events: [{
              type: "user.tool_confirmation",
              tool_use_id: event.id,
              result: allowed ? "allow" : "deny"
            }]
          )
        end
        # Run only allowed calls.
        if allowed
          result = call_tool.call(event.name, event.input)
          client.beta.sessions.events.send_(
            session_id,
            events: [{
              type: "user.custom_tool_result",
              custom_tool_use_id: event.id,
              content: [{ type: "text", text: result }]
            }]
          )
        end
      rescue Anthropic::Errors::BadRequestError => error
        # The server can return 400 for a result once it has archived the call's thread.
        puts "  Answer to #{event.name} refused: #{error.message}"
      end
    when Anthropic::Beta::Sessions::BetaManagedAgentsSessionStatusIdleEvent
      stop_reason = event.stop_reason
      case stop_reason.type
      when :end_turn
        break if open_runs.empty?
      when :requires_action
        # An idle with requires_action waits on your client, so keep reading.
      else
        # Any other stop reason: print it and stop.
        puts "Session idle: #{stop_reason.type}"
        break
      end
    when Anthropic::Beta::Sessions::BetaManagedAgentsSessionStatusTerminatedEvent
      break
    end
  end
  ```

  ```rust Rust
  use std::{collections::HashMap, env};

  use anthropic::{
      ApiErrorKind, CallError, Client,
      types::beta::sessions::events::{
          BetaManagedAgentsAgentEvaluatedPermission as Permission, BetaManagedAgentsEventParams,
          BetaManagedAgentsSessionStatusIdleEventStopReason as StopReason,
          BetaManagedAgentsStreamSessionEvents as Event,
          BetaManagedAgentsUserToolConfirmationResult as Confirmation, EventSendParams,
      },
  };

  fn call_tool(name: &str, _input: &serde_json::Value) -> String {
      format!("<{name} result>")
  }

  fn approved_by_user(_name: &str, _input: &serde_json::Value) -> bool {
      false // ask your user here
  }

  #[tokio::main]
  async fn main() -> anyhow::Result<()> {
      let client = Client::from_env()?;
      let session_id = env::var("SESSION_ID")?;

      let mut open_runs = HashMap::new(); // workflow_run_id -> run name
      let mut phase_names = HashMap::new(); // (run ID, phase ID) -> phase name

      // Open the stream first, then send the user message.
      let events = client.beta().sessions().events();
      let mut stream = events.stream(&session_id).await?;

      let send = |event| {
          let params = EventSendParams::builder()
              .session_id(&session_id)
              .events([event])
              .build();
          events.send(params)
      };
      let question = "Which contracts in /contracts have a change-of-control clause?";
      send(BetaManagedAgentsEventParams::user_message(question)).await?;

      while let Some(event) = stream.try_next().await? {
          match event {
              Event::WorkflowRunCreated(run) => {
                  println!("Run started: {}", run.name);
                  for phase in run.phases {
                      phase_names.insert((run.workflow_run_id.clone(), phase.id), phase.name);
                  }
                  open_runs.insert(run.workflow_run_id, run.name);
              }
              Event::WorkflowRunPhaseStarted(phase) => {
                  let key = (phase.workflow_run_id, phase.workflow_run_phase_id);
                  println!("  Phase: {}", phase_names.get(&key).unwrap_or(&key.1));
              }
              Event::WorkflowRunStatusEnded(run) => {
                  let name = open_runs
                      .remove(&run.workflow_run_id)
                      .unwrap_or(run.workflow_run_id);
                  println!("Run ended: {name} ({})", run.result.kind());
              }
              Event::AgentCustomToolUse(call) => {
                  // Answer on arrival.
                  let answered = async {
                      let allowed = match call.evaluated_permission {
                          Some(Permission::Allow) => true,
                          Some(Permission::Ask) => {
                              let approved = approved_by_user(&call.name, &call.input);
                              let answer = if approved {
                                  Confirmation::Allow
                              } else {
                                  Confirmation::Deny
                              };
                              let confirmation = BetaManagedAgentsEventParams::user_tool_confirmation(
                                  &call.id, answer,
                              );
                              send(confirmation).await?;
                              approved
                          }
                          _ => false,
                      };
                      // Run only allowed calls.
                      if allowed {
                          let output = call_tool(&call.name, &call.input);
                          let result =
                              BetaManagedAgentsEventParams::user_custom_tool_result(call.id, output);
                          send(result).await?;
                      }
                      Ok::<_, CallError>(())
                  };
                  match answered.await {
                      Ok(()) => {}
                      // The server can return 400 for a result once it has archived the call's thread.
                      Err(CallError::Api(error)) if error.kind() == ApiErrorKind::BadRequest => {
                          println!("  Answer to {} refused: {error}", call.name);
                      }
                      Err(error) => return Err(error.into()),
                  }
              }
              Event::SessionStatusIdle(idle) => match idle.stop_reason {
                  // Done when every run has ended and the agent has finished its turn.
                  StopReason::EndTurn(_) if open_runs.is_empty() => break,
                  // An idle with requires_action waits on your client, so keep reading.
                  StopReason::EndTurn(_) | StopReason::RequiresAction(_) => {}
                  // On any other stop reason, print it and stop.
                  other => {
                      println!("Session idle: {}", other.kind());
                      break;
                  }
              },
              Event::SessionStatusTerminated(_) => break,
              _ => {}
          }
      }

      Ok(())
  }
  ```
</CodeGroup>
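
The examples above share one rule for when to stop reading the stream. The following is a minimal sketch of that rule on its own, so you can check it without a live session. It assumes events are plain dictionaries with the field names used above; `should_stop` and the run ID `run-a` are hypothetical.

```python
def should_stop(event: dict, open_runs: set) -> bool:
    """Hypothetical helper: update open_runs, then say whether to stop reading."""
    kind = event["type"]
    if kind == "workflow_run.created":
        open_runs.add(event["workflow_run_id"])
    elif kind == "workflow_run.status_ended":
        open_runs.discard(event["workflow_run_id"])
    elif kind == "session.status_idle":
        reason = event["stop_reason"]["type"]
        if reason == "end_turn":
            # Done only when no run is still open.
            return not open_runs
        # requires_action waits on your client; any other reason stops the loop.
        return reason != "requires_action"
    elif kind == "session.status_terminated":
        return True
    return False


# Hypothetical sequence: the agent ends its turn while a run is still open.
events = [
    {"type": "workflow_run.created", "workflow_run_id": "run-a"},
    {"type": "session.status_idle", "stop_reason": {"type": "end_turn"}},
    {"type": "workflow_run.status_ended", "workflow_run_id": "run-a"},
    {"type": "session.status_idle", "stop_reason": {"type": "end_turn"}},
]
open_runs = set()
decisions = [should_stop(event, open_runs) for event in events]
print(decisions)  # [False, False, False, True]
```

The first `end_turn` doesn’t stop the loop, because `run-a` is still open.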

## Interrupt a session with runs open

Send [`user.interrupt`](https://platform.claude.com/docs/en/managed-agents/events-and-streaming#interrupt-the-agent) with no `session_thread_id` (java: `sessionThreadId`; php: `sessionThreadID`; csharp, go: `SessionThreadID`), or with the primary thread’s ID. The interrupt stops the agent’s turn but doesn’t end any run. The session’s runs might pause or keep running, and their events might not show which. Time spent paused still counts toward a run’s lifetime, so the run can end with `timeout_error` while it’s paused.
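
As a minimal sketch, both forms of the interrupt event can be built like this. It assumes the event needs no fields beyond the two named above; `interrupt_event` and the ID `primary-thread-id` are hypothetical.

```python
from typing import Optional


def interrupt_event(primary_thread_id: Optional[str] = None) -> dict:
    """Hypothetical helper: build a user.interrupt event for the primary thread."""
    # Assumption: "type" and "session_thread_id" are the only fields needed.
    event = {"type": "user.interrupt"}
    if primary_thread_id is not None:
        # Naming the primary thread is optional; omit the key otherwise.
        event["session_thread_id"] = primary_thread_id
    return event


print(interrupt_event())  # {'type': 'user.interrupt'}
print(interrupt_event("primary-thread-id"))  # hypothetical ID
```

Send the result in the `events` list, the same way as a `user.message`.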

* **Waiting tool calls:** After the interrupt, tool calls from a run’s threads might still wait on your client. Answer each one. To cancel a call that asks for confirmation, deny it. To cancel an allowed custom tool call, send a result with `is_error` (java, php: `isError`; csharp, go: `IsError`) set to `true` and text in `content` (csharp, go: `Content`) that says why. While the session is `idle` with `requires_action`, a `user.message` returns 400, so answer the calls first. A session with async tools can accept the message: see [Send a message while calls are open](https://platform.claude.com/docs/en/managed-agents/async-tools-manage#send-a-message-while-calls-are-open).
* **Stopping the runs:** Send a `user.message` asking the agent to stop its runs. A stopped run ends with `result` (csharp, go: `Result`) set to `{"type": "stopped"}`. While the session is `idle` with `budget_reached`, a `user.message` returns 400 until you raise or remove the budget. Raising or removing the budget also resumes the runs that it paused, unless the interrupt paused them too.
* **Continuing the runs:** Send a `user.message` asking the agent to continue its runs. After an interrupt, the runs might wait for this message. If the session is `idle` with `budget_reached`, raise or remove the budget first.
* **Run results:** A run that ends after the interrupt still sends `workflow_run.status_ended`.
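
The cleanup after an interrupt can be sketched as two steps: cancel each waiting call, then check whether anything blocks the next `user.message`. `cancel_event`, `message_blocker`, their parameters, and the call IDs are hypothetical. The sketch assumes a session without async tools, and it assumes that an `ask` call you already approved is canceled like an allowed call.

```python
from typing import Optional


def cancel_event(call: dict, reason: str, already_approved: bool = False) -> dict:
    """Hypothetical helper: build the event that cancels one waiting custom tool call."""
    permission = call.get("evaluated_permission")
    if permission == "ask" and not already_approved:
        # The call still asks for confirmation, so deny it.
        return {
            "type": "user.tool_confirmation",
            "tool_use_id": call["id"],
            "result": "deny",
        }
    # Assumption: an approved "ask" call is canceled like an allowed call.
    if permission in ("allow", "ask"):
        # Send an error result whose text says why the call was canceled.
        return {
            "type": "user.custom_tool_result",
            "custom_tool_use_id": call["id"],
            "is_error": True,
            "content": [{"type": "text", "text": reason}],
        }
    raise ValueError(f"no cancel rule for permission {permission!r}")


def message_blocker(status: str, stop_reason: Optional[str]) -> Optional[str]:
    """Hypothetical helper: what to do before a user.message, or None if nothing."""
    # Assumption: the session doesn't use async tools.
    if status == "idle" and stop_reason == "requires_action":
        return "answer the waiting tool calls"
    if status == "idle" and stop_reason == "budget_reached":
        return "raise or remove the budget"
    return None


# Hypothetical waiting calls.
waiting = [
    {"id": "call-1", "evaluated_permission": "ask"},
    {"id": "call-2", "evaluated_permission": "allow"},
]
cancels = [cancel_event(call, "Canceled after interrupt.") for call in waiting]
print([event["type"] for event in cancels])
# ['user.tool_confirmation', 'user.custom_tool_result']
print(message_blocker("idle", "budget_reached"))  # raise or remove the budget
```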

## While a run is open

| Request | While a run is open | What to do |
| ----- | ----- | ----- |
| Archive or delete the session | Might succeed or might return 400, whatever the session’s status. The error’s `error.details.error_code` can be `"workflow_run_open"`. | Ask the agent to stop its runs, or wait until each run has ended. Then send the request once the session is `idle`. A paused run ends by itself only when its lifetime passes. An archive that succeeds ends each open run with `{"type": "stopped"}`. After an archive, the stream doesn’t deliver a run’s `workflow_run.status_ended` or the `workflow_run.phase_ended` of a phase that was still open. List the session’s events to read them. After a delete that succeeds, no `workflow_run` event reports the end of the session’s runs. |
| Archive one of a run’s threads | Returns 400 with `error.details.error_code: "workflow_run_open"` while the run is open (running or idle), unless the server has already archived the thread. | Nothing. The server archives a run’s threads. |
| Update the session’s `agent` (csharp, go: `Agent`) | Returns 400 with `error.details.error_code: "workflow_run_open"` while any run is open, even a paused one. Updating the underlying agent is still accepted, and the session keeps its own copy. A request that also sends other fields, such as `budget` (csharp, go: `Budget`), is rejected whole. | Wait until every run has its `workflow_run.status_ended`, or ask the agent to stop its runs. |
| Answer a tool call or tool confirmation from a run’s thread | Allowed. It arrives on the primary stream, and its `session_thread_id` (java: `sessionThreadId`; php: `sessionThreadID`; csharp, go: `SessionThreadID`) names the thread. | Answer as soon as the event arrives, passing the event’s `id` (csharp, go: `ID`) as `tool_use_id` (java: `toolUseId`; php: `toolUseID`; csharp, go: `ToolUseID`) or `custom_tool_use_id` (java: `customToolUseId`; php: `customToolUseID`; csharp, go: `CustomToolUseID`). Don’t wait for `session.status_idle`: the session can stay `running` while the run’s other threads work. Once the server has archived the thread, a tool result for one of its calls has no effect, and it can return 400. When a tool result returns 400, find the call’s thread in the thread list. If its status is `terminated`, the result came too late, so drop it. Send each tool result in a request of its own, because the server refuses a whole request when it refuses one of its events. A tool confirmation that comes too late returns 200, which doesn’t mean that the tool ran. |
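
The table’s guidance on tool results can be sketched as a loop that sends one result per request and drops a result that came too late. This is a minimal sketch: `send_results`, `ApiError`, `send_event`, and `list_threads` are hypothetical stand-ins for your own client code, and it assumes each thread in the list has `id` and `status` fields.

```python
class ApiError(Exception):
    """Hypothetical error type that carries the HTTP status code."""

    def __init__(self, status: int):
        super().__init__(f"HTTP {status}")
        self.status = status


def send_results(pending, send_event, list_threads) -> dict:
    """Send each (thread_id, event) pair in its own request.

    send_event and list_threads are hypothetical callables that wrap your client.
    """
    outcomes = {}
    for thread_id, event in pending:
        call_id = event["custom_tool_use_id"]
        try:
            # One event per request, so one refusal can't reject the others.
            send_event(event)
            outcomes[call_id] = "sent"
        except ApiError as err:
            if err.status != 400:
                raise
            # Assumed thread fields: "id" and "status".
            statuses = {t["id"]: t["status"] for t in list_threads()}
            if statuses.get(thread_id) != "terminated":
                raise  # a 400 for some other reason
            outcomes[call_id] = "dropped"  # the result came too late
    return outcomes
```

An outcome of `"sent"` means only that the server accepted the request. A result for a thread that the server has already archived has no effect even when it doesn’t return 400.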

### Rebuild run state after you reconnect

Rebuild each run’s state from the session’s events. The stream doesn’t replay what you missed: a new connection delivers only events emitted after it opened. No endpoint lists runs, either.

Instead, list the events with a `types` (curl: `types[]`; cli: `--type`; csharp, go: `Types`) filter, one entry for each event type, as in [List past events](https://platform.claude.com/docs/en/managed-agents/events-and-streaming#list-past-events). Pass each response’s `next_page` (ruby: `next_page_`; java, php: `nextPage`; csharp, go: `NextPage`) as `page` (cli: `--page`; csharp, go: `Page`) until `next_page` (ruby: `next_page_`; java, php: `nextPage`; csharp, go: `NextPage`) is `null` (python, rust: `None`; ruby: `nil`; java: `Optional.empty()`; go: `""`) or missing.

`workflow_run.created`, `workflow_run.status_running`, `workflow_run.status_idle`, and `workflow_run.status_ended` give each run’s state, except that a run paused after an interrupt might still show as running. A run with no status event yet hasn’t started running. `workflow_run.phase_started` and `workflow_run.phase_ended` give each run’s progress.
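
One way to do this is to page through the events and fold them into a record for each run. This is a minimal sketch: `fetch_page`, `list_all`, and `rebuild_runs` are hypothetical. It assumes each response holds its events in `data`, each event names its run in `workflow_run_id`, and events arrive oldest first.

```python
STATES = {
    "workflow_run.created": "created",
    "workflow_run.status_running": "running",
    "workflow_run.status_idle": "idle",
    "workflow_run.status_ended": "ended",
}


def list_all(fetch_page):
    """Yield every event. fetch_page is a hypothetical wrapper around the list call."""
    page = None
    while True:
        response = fetch_page(page)
        yield from response["data"]  # assumed field name
        page = response.get("next_page")
        if not page:  # null or missing: this was the last page
            return


def rebuild_runs(events) -> dict:
    """Fold events, assumed oldest first, into one record for each run."""
    runs = {}
    for event in events:
        run = runs.setdefault(
            event["workflow_run_id"],  # assumed field name
            {"state": "created", "phases_started": 0, "phases_ended": 0},
        )
        kind = event["type"]
        if kind in STATES:
            run["state"] = STATES[kind]  # the latest status event wins
        elif kind == "workflow_run.phase_started":
            run["phases_started"] += 1
        elif kind == "workflow_run.phase_ended":
            run["phases_ended"] += 1
    return runs
```

Call it as `rebuild_runs(list_all(fetch_page))`. After an interrupt, treat a state of `"running"` as possibly paused.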

## Cost and budgets

A run’s model requests count toward the [session’s budget](https://platform.claude.com/docs/en/managed-agents/budgets). A run has no price of its own. The tokens its agents use are billed like the session’s other tokens, at each model’s rates. For all of a session’s charges, see [Claude Managed Agents pricing](https://platform.claude.com/docs/en/about-claude/pricing#claude-managed-agents-pricing).

* **One run’s usage:** List the session’s threads and add up the token counts in `usage` (csharp, go: `Usage`) of the threads with the run’s `workflow_run_id` (java: `workflowRunId`; php: `workflowRunID`; csharp, go: `WorkflowRunID`). The list includes archived threads, whose status is `terminated`, so a finished run’s threads are counted. Pass each response’s `next_page` (ruby: `next_page_`; java, php: `nextPage`; csharp, go: `NextPage`) as `page` (cli: `--page`; csharp, go: `Page`) until `next_page` (ruby: `next_page_`; java, php: `nextPage`; csharp, go: `NextPage`) is `null` (python, rust: `None`; ruby: `nil`; java: `Optional.empty()`; go: `""`) or missing, and skip a thread with no `usage` (csharp, go: `Usage`). If you add up the threads’ `list_cost` (java, php: `listCost`; csharp, go: `ListCost`) instead, the total leaves out session runtime, and each figure is rounded separately.
* **At the budget:** Every open run pauses, and the session reports `idle` with `budget_reached`, or with `requires_action` if a tool call is also waiting. Each thread completes the model request it already started, so a run can exceed the budget by one request for each working thread. Raising or removing the budget resumes the runs it paused, unless an interrupt also paused them. If the session’s usage includes a model with no list price, only removing the budget resumes them; see [Models without a list price](https://platform.claude.com/docs/en/managed-agents/budgets#models-without-a-list-price). A paused run’s lifetime keeps counting down, so the run can end with `timeout_error` while it’s paused.
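
Adding up one run’s usage can be sketched as a filter over the paged thread list. This is a minimal sketch: `fetch_threads` and `run_usage` are hypothetical. It assumes each response holds its threads in `data`, and that `usage` has `input_tokens` and `output_tokens` counts. Extend `TOKEN_FIELDS` to match the counts that your responses contain.

```python
# Assumed token count fields inside each thread's "usage".
TOKEN_FIELDS = ("input_tokens", "output_tokens")


def run_usage(fetch_threads, run_id: str) -> dict:
    """Sum token counts for one run's threads, including archived ones.

    fetch_threads is a hypothetical wrapper around the list-threads call.
    """
    totals = dict.fromkeys(TOKEN_FIELDS, 0)
    page = None
    while True:
        response = fetch_threads(page)
        for thread in response["data"]:  # assumed field name
            usage = thread.get("usage")
            # Skip other runs' threads and threads with no usage.
            if thread.get("workflow_run_id") != run_id or not usage:
                continue
            for field in TOKEN_FIELDS:
                totals[field] += usage.get(field) or 0
        page = response.get("next_page")
        if not page:  # null or missing: this was the last page
            return totals
```

The sketch doesn’t filter on `status`, so `terminated` threads from a finished run are counted.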

## Limits

| Limit | Value | At the limit |
| ----- | ----- | ----- |
| Threads working at once in one run | 64 | The run creates no more threads until one finishes. The API doesn’t guarantee this number. |
| Agents a workflow starts over the run’s whole life | 1,000 | When the workflow asks for more, the server doesn’t start another agent, and the run ends with `thread_limit_error`. The server can run a failed agent again on a new thread, so a run might have more than 1,000 threads. |
| Run lifetime | 24 hours by default, or the lifetime the agent sets | The run ends with `timeout_error`. No event says what lifetime the agent set. |
| Runs open at once in a session | 10 by default | The server refuses to start another run. The agent’s tool call gets an error, and you get a `workflow_run.error` whose `error.type` is `max_workflow_runs_error`. Idle runs count toward the limit. |
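
Because idle runs count toward the open-run limit, a run holds its slot from `workflow_run.created` until `workflow_run.status_ended`. The following is a minimal sketch for estimating the room left before you ask the agent for another run. The helper names are hypothetical, and it assumes each event names its run in `workflow_run_id` and that the default limit of 10 applies.

```python
def open_runs(events) -> set:
    """Return the IDs of runs that were created and haven't ended (hypothetical helper)."""
    created, ended = set(), set()
    for event in events:
        # "workflow_run_id" is an assumed field name on these events.
        if event["type"] == "workflow_run.created":
            created.add(event["workflow_run_id"])
        elif event["type"] == "workflow_run.status_ended":
            ended.add(event["workflow_run_id"])
    # Idle runs stay in the result because only status_ended removes a run.
    return created - ended


def free_slots(events, limit: int = 10) -> int:
    """Estimate how many more runs can start, assuming the default limit."""
    return max(0, limit - len(open_runs(events)))


events = [
    {"type": "workflow_run.created", "workflow_run_id": "run_a"},
    {"type": "workflow_run.status_idle", "workflow_run_id": "run_a"},
    {"type": "workflow_run.created", "workflow_run_id": "run_b"},
    {"type": "workflow_run.status_ended", "workflow_run_id": "run_b"},
]
print(free_slots(events))  # 9
```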

The server shortens a run’s or phase’s `name` (csharp, go: `Name`) to 64 characters and its `description` (csharp, go: `Description`) to 256. The server also enforces limits and rules for workflows that aren’t listed here. When a workflow breaks one, what you see depends on when the server finds the problem:

| What happens | What you see |
| ----- | ----- |
| The workflow is over one of the other limits when the agent starts the run | The server refuses the start. You get a `workflow_run.error`, and no run. |
| The run goes over one of the other limits later | You get a `workflow_run.error`, and then the run can end with `unknown_error`. |
| After the run starts, the server finds that the workflow breaks a rule other than a limit | You get a `workflow_run.error`, and then the run can end with `program_error`. |

A session can start any number of runs over its life. These rules also apply to runs:

* **Starting runs:** Only the agent on the session’s primary thread starts runs. An agent working in a run’s thread can’t start a run of its own, so runs don’t nest.
* **Ending runs:** No event you send ends a run; archiving the session can.
* **A run’s threads:** You can’t [stop a thread by its ID](https://platform.claude.com/docs/en/managed-agents/session-threads#interrupt-a-session-thread), and you can’t archive a thread while its run is open.
* **Thread limit:** A run’s threads are exempt from the session’s [child-thread limit](https://platform.claude.com/docs/en/managed-agents/session-threads#primary-thread-and-session-threads).
* **Visibility:** You don’t see the workflow’s code, but you can ask the agent for the workflow, as the tip in [A run’s threads](https://platform.claude.com/docs/en/managed-agents/workflow-runs#a-runs-threads) describes. You also don’t see the tool calls the agent makes to start and manage runs, or the result each thread returns to the workflow.

### Rate limits

A run’s work counts toward rate limits that your organization already has.

| What | Counts toward | What to do |
| ----- | ----- | ----- |
| Your client’s requests to retrieve or list the session, its threads, and their events | The read limit for [Managed Agents endpoints](https://platform.claude.com/docs/en/managed-agents/reference#rate-limits) | Follow a run on the session’s event stream instead of polling. |
| Model requests from a run’s threads | Your [Messages API rate limits](https://platform.claude.com/docs/en/api/rate-limits) for the model each thread uses, along with your other traffic | Leave room for a run in those limits, or [request higher limits](https://platform.claude.com/docs/en/api/rate-limits#requesting-higher-limits). |

A thread’s own stream can get a `session.error` when one of its model requests is rate limited or the model is overloaded. The error’s type is `model_rate_limited_error` or `model_overloaded_error`:

* If its `retry_status.type` is `retrying`, the server is retrying the request, and the thread is still working.
* If it’s `exhausted`, the thread has failed. If the workflow lets that failure end the run, the run ends with `program_error`, which doesn’t name the cause. Read the failed threads’ events to find it.
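
Because `program_error` doesn’t name the cause, you can scan each of the run’s threads for an error whose retries ran out. This is a minimal sketch: `failed_threads` and its input, a mapping from thread ID to that thread’s events, are hypothetical. It assumes a `session.error` event nests `type` and `retry_status` under an `error` field.

```python
CAPACITY_ERRORS = {"model_rate_limited_error", "model_overloaded_error"}


def failed_threads(events_by_thread: dict) -> dict:
    """Map each thread that ran out of retries to its error type (hypothetical helper)."""
    failed = {}
    for thread_id, thread_events in events_by_thread.items():
        for event in thread_events:
            if event["type"] != "session.error":
                continue
            error = event["error"]  # assumed nesting
            if error["type"] not in CAPACITY_ERRORS:
                continue
            # "retrying" means the thread is still working, and
            # "exhausted" means the thread has failed.
            if error["retry_status"]["type"] == "exhausted":
                failed[thread_id] = error["type"]
    return failed
```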

The server also limits how much work your organization’s sessions do in total each minute. A thread that reaches this limit stops, with a `session.error` on its own stream whose message names a rate limit. Wait a minute before you ask the agent to continue. With async tools, the server instead retries a tool call that reaches this limit. See [how scripts run with async tools](https://platform.claude.com/docs/en/managed-agents/async-tools-rules#how-scripts-run).

## Availability

Dynamic workflows are in beta on every model.

### API support

#### Claude API, [Claude Platform on AWS](https://platform.claude.com/docs/en/build-with-claude/claude-platform-on-aws), [Claude Models on Google Cloud (Anthropic managed)](https://platform.claude.com/docs/en/build-with-claude/claude-models-on-google-cloud/anthropic-managed)

| API | Status | Models |
| ----- | ----- | ----- |
| [Managed Agents](https://platform.claude.com/docs/en/managed-agents/overview) | Beta | [All models](https://platform.claude.com/docs/en/models/overview) |

### Required beta headers

[Beta headers overview](https://platform.claude.com/docs/en/api/beta-headers)

Beta headers allow you to access experimental features and new model capabilities before they become part of the standard API.

* `managed-agents-2026-04-01`

### Data handling

[Data handling overview](https://platform.claude.com/docs/en/manage-claude/api-and-data-retention#feature-eligibility)

| Item | Zero data retention | HIPAA |
| ----- | ----- | ----- |
| Status | Not eligible | Not eligible |
| Details | Not eligible for ZDR, except for self-hosted Managed Agents under Legacy ZDR. Sessions are stateful resources; transcripts persist until you delete them. [Learn more](https://platform.claude.com/docs/en/managed-agents/self-hosted-data-and-access#how-long-data-is-kept) | Not eligible for HIPAA. Applies to all Managed Agents sub-features. |

Applicable endpoints:

* `/v1/agents`
* `/v1/sessions`
* `/v1/environments`
