---
title: Data and access in self-hosted Claude Managed Agents
url: https://platform.claude.com/docs/en/managed-agents/self-hosted-data-and-access
description: What self-hosted Claude Managed Agents sends outside your network, where its log, traces, and metrics go, how long data is kept, who can reach the server, and how to keep tenants apart.
---

<Note>
  To request access to self-hosted Claude Managed Agents, contact your Anthropic account team. If you belong to a Claude Console organization that already has access, [sign in to the Claude Console](https://platform.claude.com) and switch to that organization. Then reload this page.
</Note>

With [self-hosted Claude Managed Agents](https://platform.claude.com/docs/en/managed-agents/self-hosted), you run the server, its database, and the sandboxes. Programs called workers take work from the server and run the agent’s shell and file tools in those sandboxes. This page answers the questions that come up in a security review.

The server’s inference provider is the service that answers its model calls. The server connects directly to Anthropic only when that provider is the Claude API. With Microsoft Foundry as the provider, the server connects to Microsoft Foundry, and Anthropic still operates the model and processes the calls.

## What leaves your network

### Every connection that the server makes

The server connects only to these destinations:

* Your inference provider
* The server’s database
* The services that issue the server’s credential for model calls, if it gets that credential from a service
* A cloud provider’s service for listing models, if your inference provider lists its models on a separate service
* The MCP servers that you allow
* The token endpoints that refresh `mcp_oauth` vault credentials, if their hosts are in `mcp.allowed_hostnames`
* The OAuth authorization servers that you list for [workload authorization grants](https://platform.claude.com/docs/en/managed-agents/self-hosted/workload-authorization-grants)
* The token endpoints that those authorization servers name, on hosts in `mcp.allowed_hostnames`
* The Git hosts that you allow, for the repositories that sessions use
* An OpenTelemetry collector, if you configure one
* The identity providers that you list for single sign-on, if you configure any
* A secret manager or a key management service, if you configure one
* The services that issue the server’s credential for that secret manager or key management service
* Any other service that you configure the server to call

To check the server’s traffic, note which hosts your deployment uses for these destinations, then look for any other host in your egress proxy or firewall log.
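
The following minimal sketch automates that comparison. It assumes that you have already filtered the log to the server’s own traffic, and that the last field of each line is the destination, as a URL or as `host:port`. The log format, the host names, and the function name are hypothetical, so adjust them to match your proxy or firewall.

```python
from urllib.parse import urlsplit

# Hypothetical hosts: replace them with the hosts that your deployment uses.
EXPECTED_HOSTS = {"inference.example.com", "db.example.internal", "mcp.example.com"}


def unexpected_hosts(log_lines, expected):
    """Return the sorted hosts in the log that aren't in the expected set."""
    found = set()
    for line in log_lines:
        fields = line.split()
        if not fields:
            continue
        # Assumption: the destination is the last field on the line.
        target = fields[-1]
        if "://" not in target:
            target = "//" + target  # Lets urlsplit parse a bare host:port.
        host = urlsplit(target).hostname  # Lowercased, without the port.
        if host and host not in expected:
            found.add(host)
    return sorted(found)


# Hypothetical log lines, for illustration only.
sample_log = [
    "2025-01-01T00:00:00Z CONNECT inference.example.com:443",
    "2025-01-01T00:00:05Z GET https://mcp.example.com/tools",
    "2025-01-01T00:00:09Z CONNECT unknown.example.net:443",
]
print(unexpected_hosts(sample_log, EXPECTED_HOSTS))  # ['unknown.example.net']
```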

The default inference provider is the Claude API, and you can [configure another inference provider](https://platform.claude.com/docs/en/managed-agents/self-hosted/inference-provider).

If the inference provider offers the web search and web fetch tools, the provider runs them. The server makes no connection of its own for them. Both tools are off until you [turn on the web tools in the server’s settings](https://platform.claude.com/docs/en/managed-agents/self-hosted/web-tools#turn-on-web-tools).

### What workers can reach

The list of destinations covers only the server. The [egress gateway](https://platform.claude.com/docs/en/managed-agents/self-hosted/agent-identity#environment-variable-credentials), if you run it, connects to the hosts that you list for it and sends them the credential values that you store for them. The list doesn’t cover workers either. A worker has whatever network access you allow the container, VM, or other sandbox that it runs in. Every command that an agent runs through the worker has the same network access.
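
Because an agent’s commands share the sandbox’s network access, one way to check that access is to probe it from inside the sandbox. This minimal sketch tries a TCP connection to each `host:port` argument. It assumes that Python is available in the sandbox, and the script and function names are hypothetical.

```python
import socket
import sys


def can_connect(host, port, timeout=2.0):
    """Return True if a TCP connection to host:port succeeds."""
    try:
        with socket.create_connection((host, port), timeout=timeout):
            return True
    except OSError:
        # Covers refused connections, timeouts, and failed DNS lookups.
        return False


if __name__ == "__main__":
    # Hypothetical usage: python probe.py db.example.internal:5432
    for argument in sys.argv[1:]:
        host, _, port = argument.rpartition(":")
        state = "reachable" if can_connect(host, int(port)) else "not reachable"
        print(f"{argument}: {state}")
```

Pass it the hosts that a sandbox shouldn’t reach. The probe tests only direct TCP connections, so a host that it reports as not reachable might still be reachable through a proxy.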

### What the server sends to its inference provider

Each model call carries the conversation so far, including prompts, tool inputs, and tool results.

When the Claude API is the inference provider, each model call also carries up to three headers. They hold IDs that your server generated:

| Header | What it holds |
| ----- | ----- |
| `anthropic-managed-agents-session-id` | The ID of the session that the call serves |
| `anthropic-managed-agents-agent-id` | The ID of that session’s agent |
| `anthropic-managed-agents-environment-id` | The ID of that session’s environment |

An ID holds no name and no content, but it does encode the time when your server created it. With these headers, Anthropic can attribute usage to a session, an agent, or an environment. No setting turns them off. If `ANTHROPIC_BASE_URL` names a proxy or a gateway, the headers go there. Under any other inference provider, the server never sends them.
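
A proxy or gateway that receives these headers can use them for the same kind of attribution. This minimal sketch counts calls per ID, assuming that your proxy exposes each request’s headers as a dictionary. The header names come from this page. The function names and the ID values are hypothetical placeholders.

```python
from collections import Counter

ID_HEADERS = {
    "session": "anthropic-managed-agents-session-id",
    "agent": "anthropic-managed-agents-agent-id",
    "environment": "anthropic-managed-agents-environment-id",
}


def managed_agent_ids(headers):
    """Return the IDs present in one request's headers."""
    # HTTP header names are case-insensitive, so normalize them first.
    lowered = {name.lower(): value for name, value in headers.items()}
    # A call carries up to three headers, so any of them can be missing.
    return {kind: lowered[h] for kind, h in ID_HEADERS.items() if h in lowered}


def calls_per(kind, requests):
    """Count requests by session, agent, or environment ID."""
    counts = Counter()
    for headers in requests:
        ids = managed_agent_ids(headers)
        if kind in ids:
            counts[ids[kind]] += 1
    return dict(counts)


# Hypothetical requests with placeholder IDs.
requests = [
    {"Anthropic-Managed-Agents-Agent-Id": "agent-a"},
    {"anthropic-managed-agents-agent-id": "agent-a"},
    {"anthropic-managed-agents-agent-id": "agent-b"},
    {"user-agent": "placeholder"},
]
print(calls_per("agent", requests))  # {'agent-a': 2, 'agent-b': 1}
```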

When the Claude API is the inference provider, the server also calls the Claude API to check that its credential for model calls is valid. It checks at startup and then every 60 seconds, unless you change `health.check_interval`. These checks run no inference and carry none of the three headers.
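
To estimate how many of these checks the server makes, you can use this minimal sketch. The function and parameter names are hypothetical.

```python
def expected_checks(uptime_seconds, interval_seconds=60):
    """Estimate credential checks: one at startup, then one per full interval."""
    return 1 + uptime_seconds // interval_seconds


# One server, running for one day at the default interval.
print(expected_checks(24 * 60 * 60))  # 1441
```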

### Fields that name the server software

Every model call and every request to list models has a `User-Agent` header that names the server software and its version. The header itself doesn’t identify your deployment. On calls to the Claude API, the server’s credential identifies your organization. For Microsoft Foundry calls, see [Account identifiers on Claude in Microsoft Foundry](https://platform.claude.com/docs/en/manage-claude/microsoft-foundry-data-handling#account-identifiers).

Where the `User-Agent` header reaches Anthropic, such as on calls to the Claude API and to Microsoft Foundry, Anthropic can use it to count usage of self-hosted Managed Agents.

Model calls can also carry the label `cma-server` in the request body, as `metadata.user_id`. The label is the same on every server, so by itself it doesn’t identify your deployment, your users, or your sessions. Where a call reaches Anthropic, Anthropic can use the label to count usage of self-hosted Managed Agents, even if a proxy removed the `User-Agent` header.

Whether a call carries `metadata.user_id` depends on where it goes:

* **The server sends `metadata.user_id` on these calls:** calls to the Claude API, to Microsoft Foundry, and to a model gateway that accepts the same requests as the Claude API.
* **The server never sends `metadata.user_id` on these calls:** calls to Amazon Bedrock, to Claude Models on Google Cloud (Google managed), and to a model gateway that takes another request format.

Where the server sends the field, you can set [`inference.metadata.user_id`](https://platform.claude.com/docs/en/managed-agents/self-hosted/configuration-reference#inference-provider) to send an identifier that you choose instead of the label.
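
These rules can be modeled as a small lookup. The sketch isn’t the server’s code: the destination names and the function name are hypothetical, and `configured` stands in for the value of `inference.metadata.user_id`.

```python
# Hypothetical names for the destinations that this page lists.
SENDS_USER_ID = {"claude_api", "microsoft_foundry", "gateway_claude_api_format"}
OMITS_USER_ID = {"amazon_bedrock", "google_cloud_google_managed", "gateway_other_format"}


def user_id_sent(destination, configured=None):
    """Return the metadata.user_id value for a call, or None if it's omitted."""
    if destination in OMITS_USER_ID:
        return None  # Never sent, even if you configure an identifier.
    if destination in SENDS_USER_ID:
        return configured if configured is not None else "cma-server"
    raise ValueError(f"unknown destination: {destination}")


print(user_id_sent("claude_api"))  # cma-server
print(user_id_sent("microsoft_foundry", "team-42"))  # team-42
print(user_id_sent("amazon_bedrock", "team-42"))  # None
```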

If a model gateway or proxy passes a call on to another provider, `metadata.user_id` can go with it. On the calls that carry `metadata.user_id`, a proxy or gateway of your own must accept it in the request body. If it rejects the field, every model call fails.
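
A gateway of your own can accept the field and then decide whether to forward it. This minimal sketch assumes that the gateway has already parsed the JSON request body into a dictionary. The function name, the `keep_user_id` parameter, and the sample body are hypothetical.

```python
import copy


def body_to_forward(body, keep_user_id):
    """Return a copy of the request body to send upstream."""
    forwarded = copy.deepcopy(body)  # Leave the caller's body unchanged.
    metadata = forwarded.get("metadata")
    if not keep_user_id and isinstance(metadata, dict):
        metadata.pop("user_id", None)
        if not metadata:
            del forwarded["metadata"]  # Drop the object if nothing is left in it.
    return forwarded


# Hypothetical, shortened request body.
incoming = {"messages": [], "metadata": {"user_id": "cma-server"}}
print(body_to_forward(incoming, keep_user_id=False))  # {'messages': []}
```

The function never rejects a body for holding the field.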

## Where the log, traces, and metrics go

The server writes its log to standard error. When you run the server under Docker, Kubernetes, or a service manager, that system collects the log from standard error. If you set `OTEL_LOGS_EXPORTER` to `otlp`, the server also sends its log lines, which can identify people, to your OpenTelemetry collector.

The server records no traces or metrics until you turn them on with the standard OpenTelemetry environment variables. It sends them only where those variables point. A Prometheus endpoint can also expose metrics. See [Where the server listens](https://platform.claude.com/docs/en/managed-agents/self-hosted-data-and-access#where-the-server-listens).

## How long data is kept

Your log pipeline, your collector, and your tracing backend determine how long the log, traces, and metrics are kept. The server keeps no log files and stores no traces or metrics.

The server stores everything else, such as agents, sessions, and session history, in your database. If you set up no database, which is the default, the server holds that data in memory, and a restart erases it. If you configure a secret manager, the server keeps the secret of each new [vault credential](https://platform.claude.com/docs/en/managed-agents/vaults) there instead of in the database. Secrets that it stored earlier stay in the database.

If you turn on the [Files API](https://platform.claude.com/docs/en/managed-agents/self-hosted/files), the server keeps each file’s contents in your file store, which is a bucket or a directory. The database holds the file’s name, size, and owner.

The server also keeps a record of each model reply, by default for 45 days, even after you delete the session. An administrator can use the record to find the session and the people behind a reply. The record holds no conversation content. It holds IDs and, with single sign-on, people’s identifiers, which can be email addresses.

Setting `store.model_request_retention_days` to `0` stops the server from keeping new records and permanently deletes the existing records from your database, usually within 2 hours of the last restart. Backups keep their copies. Without the records, the server can’t find the session behind a reply. A server on an earlier release fails to start with this setting, so [upgrade every server](https://platform.claude.com/docs/en/managed-agents/self-hosted/upgrade) to the latest release first. Then set it and [restart your servers](https://platform.claude.com/docs/en/managed-agents/self-hosted/configuration-reference#apply-a-change-to-the-settings-file).

Sessions and their history stay in your database until you delete them. The server doesn’t delete a session because of its age, archived or not. Deleting a session through the API removes the session and its history from your database, though the server keeps the session’s ID. The server can refuse to delete a session while it’s running.

Deleting a session doesn’t reach copies elsewhere, such as database backups, exported logs and traces, or what the agent wrote to a [memory store](https://platform.claude.com/docs/en/managed-agents/memory). On Kubernetes, the session’s `/workspace` volume can stay after the delete, as [Free a session’s volume](https://platform.claude.com/docs/en/managed-agents/self-hosted/kubernetes#free-a-sessions-volume) describes.
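
Because the server doesn’t expire sessions, an age limit needs a scheduled job of your own. This minimal sketch shows only the selection step. The `Session` fields and the function name are hypothetical and don’t mirror the API’s response format, so you’d fill them in from the API and then delete each selected session through the API.

```python
from dataclasses import dataclass
from datetime import datetime, timedelta, timezone


@dataclass(frozen=True)
class Session:
    """Hypothetical summary of a session, not the API's own type."""

    id: str
    last_active: datetime
    running: bool


def sessions_to_delete(sessions, now, max_age_days):
    """Return IDs of stopped sessions last active before the cutoff."""
    cutoff = now - timedelta(days=max_age_days)
    # Skip running sessions, because the server can refuse to delete them.
    return [s.id for s in sessions if not s.running and s.last_active < cutoff]


now = datetime(2025, 6, 1, tzinfo=timezone.utc)
sessions = [
    Session("old", now - timedelta(days=120), running=False),
    Session("old-running", now - timedelta(days=120), running=True),
    Session("recent", now - timedelta(days=5), running=False),
]
print(sessions_to_delete(sessions, now, max_age_days=90))  # ['old']
```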

On Docker Compose, each session’s `/workspace` files stay in a volume on the Docker host until [the stack removes that volume](https://platform.claude.com/docs/en/managed-agents/self-hosted/sandbox-files#how-long-files-last). A stopped stack removes no volumes. Everyone in the host’s `docker` group can read the files, including clones of private repositories.
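
To see who belongs to that group, you can list its members. This minimal sketch assumes a Linux host with local accounts in the standard `/etc/group` and `/etc/passwd` formats. The function name and the sample accounts are hypothetical.

```python
def group_members(group, group_text, passwd_text):
    """Return users in a group, as listed members or by primary group ID."""
    gid = None
    members = set()
    for line in group_text.splitlines():
        fields = line.split(":")  # name:password:gid:members
        if len(fields) == 4 and fields[0] == group:
            gid = fields[2]
            members.update(name for name in fields[3].split(",") if name)
    for line in passwd_text.splitlines():
        fields = line.split(":")  # name:password:uid:gid:gecos:home:shell
        if len(fields) == 7 and fields[3] == gid:
            members.add(fields[0])
    return sorted(members)


# Hypothetical file contents.
sample_group = "root:x:0:\ndocker:x:998:alice,bob\n"
sample_passwd = "root:x:0:0::/root:/bin/sh\nci:x:1200:998::/home/ci:/bin/sh\n"
print(group_members("docker", sample_group, sample_passwd))  # ['alice', 'bob', 'ci']
```

On a real host, pass in the contents of the two files. The result leaves out `root`, users with `sudo` rights, and accounts that come from a directory service.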

### Terms for model calls

For what the server sends to the model and what the model returns, the terms and retention settings depend on your inference provider:

* **The Claude API:** The data retention agreement and settings that your organization has with Anthropic apply. If your organization has a [legacy zero data retention (Legacy ZDR)](https://platform.claude.com/docs/en/manage-claude/api-and-data-retention#zero-data-retention-zdr-scope) arrangement, it covers these Claude API calls in the same way as other calls to the [Messages API](https://platform.claude.com/docs/en/build-with-claude/working-with-messages). For Anthropic’s standard retention, see the [commercial data retention policy](https://privacy.claude.com/en/articles/7996866-how-long-do-you-store-my-organization-s-data).
* **[Claude Models on Google Cloud (Google managed)](https://platform.claude.com/docs/en/build-with-claude/claude-models-on-google-cloud/google-managed) or Amazon Bedrock:** Your organization’s agreement with that cloud provider applies, including the agreement’s data retention terms.
* **Microsoft Foundry:** Under both of Foundry’s [hosting options](https://platform.claude.com/docs/en/build-with-claude/claude-in-microsoft-foundry#hosting-options), Anthropic’s [data use terms](https://www.anthropic.com/legal) apply to these calls, and Microsoft’s terms also apply to your use of Foundry. For the documents, retention settings, Legacy ZDR, and contacts, see [Data handling on Claude in Microsoft Foundry](https://platform.claude.com/docs/en/manage-claude/microsoft-foundry-data-handling).
* **A [model gateway](https://platform.claude.com/docs/en/managed-agents/self-hosted/inference-provider#model-gateway):** The terms depend on the provider that your gateway sends the calls to. See that provider’s item in this list. For a provider that isn’t listed, see [API and data retention](https://platform.claude.com/docs/en/manage-claude/api-and-data-retention), which says who the data processor is on each platform.

Some models have their own data retention requirement, which applies wherever they’re offered. For those models and what the requirement means for Legacy ZDR, see the [Model-specific data retention requirements](https://platform.claude.com/docs/en/manage-claude/api-and-data-retention#model-specific-data-retention-requirements) section of Anthropic’s data retention guide.

### Who stores session transcripts

With self-hosted Managed Agents, you store each session’s transcript (its history) yourself. Model calls carry the conversation to your inference provider. For what’s retained from those calls, and when Legacy ZDR covers them, see the [Terms for model calls](https://platform.claude.com/docs/en/managed-agents/self-hosted-data-and-access#terms-for-model-calls) section.

When Anthropic runs Claude Managed Agents, it stores transcripts until you delete them. This includes [self-hosted sandboxes](https://platform.claude.com/docs/en/managed-agents/self-hosted-sandboxes), where you host only the sandboxes and Anthropic runs the rest. Legacy ZDR doesn’t cover these transcripts (see [What Legacy ZDR does not cover](https://platform.claude.com/docs/en/manage-claude/api-and-data-retention#what-zdr-does-not-cover)).

### Grants and access tokens

A [workload authorization grant](https://platform.claude.com/docs/en/managed-agents/self-hosted/workload-authorization-grants) identifies the agent, not a user. It carries the agent’s ID, a tenant ID, and a workspace ID. In the setup that the pages on grants describe, the tenant and workspace IDs are always `default`. The grant also carries any scope and authorization server tenant (`aud_tenant`) set on a `wag` vault credential.

An MCP server can write an access token into an answer, such as a tool result, and your Managed Agents server doesn’t always remove it. A token left in an answer joins the session history. It then reaches your inference provider, workers, your database, its backups, and anyone who can read the session.
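
If you run the MCP server yourself, it can remove token-like strings from an answer before returning it. This minimal sketch uses pattern matching and assumes that tokens are JWTs or follow the word `Bearer`. The patterns and the function name are hypothetical, and the sample token is made up.

```python
import re

# Heuristic patterns. They miss tokens in any other shape.
TOKEN_PATTERNS = [
    re.compile(r"eyJ[\w-]+\.[\w-]+\.[\w-]+"),  # Three-part JWT.
    re.compile(r"\bbearer\s+[\w.~+/-]{20,}=*", re.IGNORECASE),  # Bearer value.
]


def redact_tokens(text):
    """Replace each token-like match with a fixed marker."""
    for pattern in TOKEN_PATTERNS:
        text = pattern.sub("[REDACTED]", text)
    return text


# Made-up token, for illustration only.
answer = "used token eyJhbGciOiJub25lIn0.eyJzdWIiOiJ4In0.c2ln for the call"
print(redact_tokens(answer))  # used token [REDACTED] for the call
```

Pattern matching reduces the risk but doesn’t remove it. Keeping tokens out of answers in the first place is the more reliable control.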

## Who can reach the server

Anthropic has no remote access to the server or its log. Your applications and workers connect to the server. The server never connects to a worker.

### Credentials that the server accepts

Anthropic issues none of the credentials that the server accepts, and it holds none of them. Every credential that the server accepts is one of these:

* One that you set or created
* One that your identity provider issued
* One that the server generated itself, such as the token it hands a worker with each piece of work

### Where the server listens

The server accepts API requests and serves its console on one address and port. It opens two more listeners, each only if you turn it on.

| Listener | On by default | Default address | What it asks for |
| ----- | ----- | ----- | ----- |
| API requests | Yes | `127.0.0.1:8400`, which only the same machine can reach. To change the address and port, set `server.addr`. | See [Credentials that the server accepts](https://platform.claude.com/docs/en/managed-agents/self-hosted-data-and-access#credentials-that-the-server-accepts). |
| The [console on your server](https://platform.claude.com/docs/en/managed-agents/self-hosted/console), a webpage | Yes. To stop serving it, see [Turn off the console](https://platform.claude.com/docs/en/managed-agents/self-hosted/console#turn-off-the-console). | The same address and port as API requests | Nothing to load the page: anyone who can reach the address can load it. To do anything in the console, a person signs in through your identity provider. |
| The Prometheus metrics endpoint | No | `localhost:9464`, which only the same machine can reach | No credential |
| The server’s listener for the [egress gateway](https://platform.claude.com/docs/en/managed-agents/self-hosted/agent-identity#environment-variable-credentials) | No | Port 8410 on every interface | The gateway’s key |

More detail on the last two listeners:

* **The Prometheus metrics endpoint:** It asks for no credential, so who can reach it depends on where it listens. If you set `OTEL_METRICS_EXPORTER` to `prometheus` and set no address, it listens on the default address. If you turn it on through the server Helm chart, it listens on port 9464 of every server pod. Anything with a route to a pod’s address can then reach it, unless a NetworkPolicy blocks that traffic.
* **The listener for the egress gateway:** The egress gateway is an optional proxy between your sandboxes and the internet. The server listens for the gateway on a separate port. This listener speaks plain HTTP, and its answers carry stored credential values. The Compose stack and the server Helm chart let only the gateway reach it. If you run the server any other way, block everything except the gateway from reaching this port.
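
A review can start by finding the listeners that other machines might reach. This minimal sketch flags every listener that isn’t bound to a loopback address, using the default addresses from this page. It assumes that `0.0.0.0` stands for every interface, and the function names are hypothetical.

```python
import ipaddress


def is_local_only(host):
    """Return True if the bind address is a loopback address."""
    if host == "localhost":
        return True
    try:
        return ipaddress.ip_address(host).is_loopback
    except ValueError:
        return False  # Treat host names and empty values as exposed.


def exposed_listeners(listeners):
    """Return the names of listeners bound to a non-loopback address."""
    return [name for name, (host, _) in listeners.items() if not is_local_only(host)]


defaults = {
    "api": ("127.0.0.1", 8400),
    "prometheus": ("localhost", 9464),
    "egress gateway": ("0.0.0.0", 8410),  # Assumption: every interface.
}
print(exposed_listeners(defaults))  # ['egress gateway']
```

The check reads only bind addresses. Each listener that it flags still needs a firewall rule or a NetworkPolicy that limits who can connect.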

The Docker Compose stack publishes port 8400 on the Docker host’s loopback address, `127.0.0.1`. Run Docker Engine 28.3.3 or later, because under some earlier releases, machines on the host’s local network can reach a port that is published on loopback. To publish the port on another address, set `CMA_PUBLISH_ADDRESS` in `.env`.
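
This minimal sketch checks a Docker Engine version string against that minimum. It assumes that the version starts with three numbers separated by dots, and the script and function names are hypothetical.

```python
import re
import sys

MINIMUM = (28, 3, 3)


def is_supported(version):
    """Return True if the version is 28.3.3 or later."""
    # Assumption: the string starts with major.minor.patch.
    match = re.match(r"(\d+)\.(\d+)\.(\d+)", version.strip())
    if match is None:
        raise ValueError(f"unrecognized version: {version!r}")
    return tuple(int(part) for part in match.groups()) >= MINIMUM


if __name__ == "__main__" and len(sys.argv) > 1:
    print("ok" if is_supported(sys.argv[1]) else "upgrade Docker Engine")
```

For example, run `python check_docker.py "$(docker version --format '{{.Server.Version}}')"`. The sketch compares numbers rather than strings, because a string comparison would sort `28.10.0` before `28.3.3`.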

## Multitenancy

Each deployment serves one tenant at one trust level. Environments in one deployment don’t keep trust levels apart. The server API key reaches every environment. Every caller with a role can run sessions in every environment, with whatever network and files that environment’s workers can reach.

| To keep apart | Do this |
| ----- | ----- |
| Tenants | Give each tenant its own deployment, with its own database, server API key, and workers. |
| Workloads at different trust levels | Give each trust level its own deployment, set up as for a tenant. Examples are trusted and untrusted code, or workers that reach systems that only some callers may use. |
| Callers in a deployment | Turn on [single sign-on](https://platform.claude.com/docs/en/managed-agents/self-hosted/configure#single-sign-on), map groups to the `developer` or `user` role, and keep the server API key for administrators. [What each role can do](https://platform.claude.com/docs/en/managed-agents/self-hosted/configure#what-each-role-can-do) shows what those callers see. |
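
The first two rows of the table mean that each pair of tenant and trust level needs its own deployment. This minimal sketch groups workloads that way. The workload, tenant, and trust level names and the function name are hypothetical.

```python
from collections import defaultdict


def plan_deployments(workloads):
    """Group workloads so that each group has one tenant and one trust level."""
    plan = defaultdict(list)
    for name, tenant, trust_level in workloads:
        plan[(tenant, trust_level)].append(name)
    return dict(plan)


# Hypothetical workloads: (name, tenant, trust level).
workloads = [
    ("code-review", "tenant-a", "trusted"),
    ("docs-bot", "tenant-a", "trusted"),
    ("user-scripts", "tenant-a", "untrusted"),
    ("reports", "tenant-b", "trusted"),
]
print(len(plan_deployments(workloads)))  # 3
```

Each group then gets its own database, server API key, and workers.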

### Secret managers, single sign-on, and model gateways

If your deployments use one of these services, also keep them apart there:

* **Secret manager:** Keep the deployments’ secrets apart, as the [secret manager limits](https://platform.claude.com/docs/en/managed-agents/self-hosted/agent-identity#limits) describe.
* **Single sign-on:** Give each deployment `audiences` entries that no other deployment lists, so that it refuses the other deployments’ tokens. In each trust level’s deployment, give a role only to the callers allowed at that level, and set no `default_role`.
* **[Model gateway](https://platform.claude.com/docs/en/managed-agents/self-hosted/inference-provider#model-gateway):** To tell the deployments apart, give each one its own value for a header such as `x-tenant-id` under `inference.headers`.
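
The single sign-on and model gateway rules can be checked across deployments. This minimal sketch assumes that you have copied each deployment’s `audiences`, `default_role`, and `x-tenant-id` values into a flat dictionary. That layout isn’t the settings file’s format, and the function name and sample values are hypothetical. The sketch flags `default_role` on every deployment, which assumes that all of them separate trust levels.

```python
from itertools import combinations


def isolation_problems(deployments):
    """Return a message for each setting that weakens isolation."""
    problems = []
    for name, settings in deployments.items():
        if settings.get("default_role") is not None:
            problems.append(f"{name}: default_role is set")
    # Compare every pair of deployments once.
    for (name_a, a), (name_b, b) in combinations(deployments.items(), 2):
        for audience in sorted(set(a["audiences"]) & set(b["audiences"])):
            problems.append(f"{name_a}, {name_b}: shared audience {audience}")
        if a["x-tenant-id"] == b["x-tenant-id"]:
            problems.append(f"{name_a}, {name_b}: same x-tenant-id")
    return problems


# Hypothetical values, in a hypothetical layout.
deployments = {
    "trusted": {"audiences": ["aud-1"], "x-tenant-id": "t1"},
    "untrusted": {"audiences": ["aud-1"], "x-tenant-id": "t2", "default_role": "user"},
}
for problem in isolation_problems(deployments):
    print(problem)
```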

### What roles don’t limit

Roles limit only the requests that a caller makes with their own token. Code that an agent runs can call the server with any credential that its sandbox holds. An [environment key](https://platform.claude.com/docs/en/managed-agents/self-hosted#the-three-credentials) can read events and post tool results in every session in its environment. For that reason, run each session in a sandbox of its own, and keep the environment key out of that sandbox. The stacks in [Get started with self-hosted Claude Managed Agents](https://platform.claude.com/docs/en/managed-agents/self-hosted/quickstart) and [Deploy on Kubernetes](https://platform.claude.com/docs/en/managed-agents/self-hosted/kubernetes) do both.
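
If you build your own stack, one check is to look for the environment key in a sandbox’s environment variables. This minimal sketch assumes that you captured them as NUL-separated `NAME=value` entries, such as the output of GNU `env -0`. The function name, the variable names, and the key value are hypothetical.

```python
def variables_holding(secret, env_dump):
    """Return names of variables whose value contains the secret."""
    if not secret:
        raise ValueError("secret must not be empty")
    names = []
    # Assumption: entries are NUL-separated, so values can span lines.
    for entry in env_dump.split("\0"):
        name, _, value = entry.partition("=")
        if secret in value:
            names.append(name)
    return sorted(names)


# Hypothetical capture with a placeholder key.
dump = "PATH=/usr/bin\0LEAKED_KEY=placeholder-env-key\0HOME=/workspace\0"
print(variables_holding("placeholder-env-key", dump))  # ['LEAKED_KEY']
```

Run the comparison outside the sandbox, so that the check itself doesn’t put the key there. It covers only environment variables, not files or process arguments.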