---
title: Self-hosted Claude Managed Agents
url: https://platform.claude.com/docs/en/managed-agents/self-hosted
description: Host the Claude Managed Agents service and its sandboxes on your own infrastructure. Learn who hosts each part, when to choose this option, and where to start.
---

<Note>
  To request access to self-hosted Claude Managed Agents, contact your Anthropic account team. If you belong to a Claude Console organization that already has access, [sign in to the Claude Console](https://platform.claude.com) and switch to that organization. Then reload this page.
</Note>

Self-hosted Claude Managed Agents runs Managed Agents on your own infrastructure, such as a cloud account or an on-premises data center. You host the service and the sandboxes. The model runs at Anthropic or at a provider that you choose.

Managed Agents has two parts that you can host:

* **Sandboxes:** The containers, VMs, or other isolated workspaces where an agent’s tools run commands and work on files. See [Self-hosted sandboxes](https://platform.claude.com/docs/en/managed-agents/self-hosted-sandboxes).
* **The service:** The API, the agent loop, and the storage for agents, sessions, and session history.

Self-hosted sandboxes move the first part to you. Self-hosted Managed Agents moves both parts to you: you host the service too. This table shows who hosts each part under each option:

| Option | Sandboxes | Service | Model |
| ----- | ----- | ----- | ----- |
| Cloud sandboxes (default) | Anthropic | Anthropic | Anthropic |
| [Self-hosted sandboxes](https://platform.claude.com/docs/en/managed-agents/self-hosted-sandboxes) | You | Anthropic | Anthropic |
| Self-hosted Managed Agents | You | You | Anthropic, or a provider that you choose |

On these pages, “the hosted service” means the service as Anthropic runs it, and “your server” means the service as you run it, with its own database. Both expose the same API, so the SDK and the `ant` CLI work with your server, and the rest of the Managed Agents documentation applies. [Differences from the hosted service](https://platform.claude.com/docs/en/managed-agents/self-hosted/differences) lists the main exceptions.
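
Because the API is the same, switching between the two targets should mostly come down to an address and a key. The following is a minimal sketch of that idea. The helper `client_options` is hypothetical. It reads your server’s address from `ANTHROPIC_BASE_URL` and the server API key from `CMA_SERVER__API_KEY`, and passes that key through the SDK’s usual `api_key` option.

```python
from collections.abc import Mapping


def client_options(env: Mapping[str, str]) -> dict[str, str]:
    """Return SDK client options for your server or the hosted service (hypothetical helper)."""
    # ANTHROPIC_BASE_URL holds your server's address, CMA_SERVER__API_KEY its server API key.
    server_url = env.get("ANTHROPIC_BASE_URL")
    if server_url:
        # Your server: send requests to its address with the server's own key.
        return {
            "base_url": server_url.rstrip("/"),
            "api_key": env["CMA_SERVER__API_KEY"],
        }
    # Hosted service: leave base_url unset so the SDK uses its default address.
    return {"api_key": env["ANTHROPIC_API_KEY"]}
```

With the Python SDK, you could pass the result as `anthropic.Anthropic(**client_options(os.environ))`, which keeps the rest of your application code the same for both targets, except where it uses features that exist only on the hosted service.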

<Note title="New to Claude Managed Agents?">
  Claude Managed Agents runs Claude as an autonomous agent: you define an agent, start a session, and exchange events with the agent while it works. [Core concepts](https://platform.claude.com/docs/en/managed-agents/overview#core-concepts) explains agents, environments, sessions, and events. You don’t need to use the hosted service first.
</Note>

## When to choose self-hosted Managed Agents

Choose self-hosted Managed Agents when you need at least one of the following:

* **Storage on your infrastructure:** You must store agents, sessions, and session history yourself.
* **Your choice of inference provider:** Model calls must go to Amazon Bedrock, Claude Models on Google Cloud (Google managed), Microsoft Foundry, or your own model gateway. See [Inference provider](https://platform.claude.com/docs/en/managed-agents/self-hosted/inference-provider).

If you only need tools to run on your infrastructure, use self-hosted sandboxes, where Anthropic runs the service. See [Choosing an agent environment](https://platform.claude.com/docs/en/managed-agents/choosing-an-environment).
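
These criteria can be sketched as a short decision rule. The `Requirements` fields and the `choose_option` function are hypothetical names for the criteria in this section, and the sketch ignores other factors, such as features that exist only on the hosted service.

```python
from dataclasses import dataclass


@dataclass(frozen=True)
class Requirements:
    """Hypothetical fields, one for each criterion in this section."""

    store_data_yourself: bool = False  # agents, sessions, and session history
    choose_inference_provider: bool = False  # a provider other than the Claude API
    run_tools_yourself: bool = False  # tools run on your infrastructure


def choose_option(needs: Requirements) -> str:
    """Return the option that meets the needs with the least to host yourself."""
    # Either of these needs requires you to host the service.
    if needs.store_data_yourself or needs.choose_inference_provider:
        return "Self-hosted Managed Agents"
    # Tool execution alone requires only your own sandboxes.
    if needs.run_tools_yourself:
        return "Self-hosted sandboxes"
    return "Cloud sandboxes"
```

The storage and provider checks come first because self-hosted Managed Agents also puts the sandboxes on your infrastructure, so it covers the third need as well.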

With self-hosted Managed Agents, you run and secure a server, its database, and your sandboxes, and you install each release yourself. Some features exist only on the hosted service, so check [Differences from the hosted service](https://platform.claude.com/docs/en/managed-agents/self-hosted/differences) before you decide.

## What runs where

A deployment consists of one or more servers, their database, and your sandboxes.

```mermaid
flowchart LR
  accTitle: Components of self-hosted Managed Agents
  accDescr: Your applications, the server, its database, and your workers run inside your network. Applications call the server. Workers poll the server for work. The server stores its data in the database. The server sends each model call to the inference provider you configure, which is the Claude API by default.
  subgraph network [Your network]
    apps[Your applications] -->|Managed Agents API| server[Server]
    workers[Your workers] -->|poll for work| server
    server --> db[(Database)]
  end
  server -->|model calls| inference[Inference provider]
```

* **Server (`cma-server`):** Serves the API, runs the agent loop, and stores agents, sessions, and each session’s history. It calls your inference provider whenever the agent needs the model. The server never runs an agent’s shell or file tools.
* **Database:** PostgreSQL 16 or later. Without a database, the server keeps its data in memory, and a restart erases it.
* **Workers:** Programs that poll the server for work and run the agent’s shell and file tools in your sandboxes. A worker is either an `ant beta:worker` command or an SDK worker.
* **Your applications:** Your own code and scripts, which reach the server with the SDK or the `ant` CLI.
* **Console on your server:** A webpage at the server’s address, where people sign in through your identity provider to create agents and run sessions. See [Use the console on your server](https://platform.claude.com/docs/en/managed-agents/self-hosted/console).
* **Admin CLI (`cma-server-admin`):** Creates environments and their environment keys. It runs on Linux (x86-64 and Arm) and macOS on Apple silicon.

## Your security responsibilities

<Warning>
  The agent’s `bash` tool is a real shell with the worker process’s permissions and network access. The worker doesn’t isolate that shell. Isolation comes from what the worker runs in. The Docker Compose stack and the `cma-sandboxes` Helm chart start each session’s worker in a container or pod of its own. If you start a worker yourself, run it in a disposable container or VM that holds nothing you need to protect.
</Warning>
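
If you start a worker yourself, one possible starting point is a throwaway Docker container with no host mounts. This sketch only builds the `docker run` arguments. It assumes an image whose entry point starts the worker, and the helper name and the resource limits are hypothetical. It is not a complete hardening guide.

```python
def worker_container_command(name: str, image: str, network: str) -> list[str]:
    """Build a `docker run` argument list for a disposable worker (hypothetical helper)."""
    return [
        "docker", "run",
        "--rm",  # delete the container and its writable layer on exit
        "--name", name,
        "--network", network,  # assumption: a network limited to what the worker needs
        "--cap-drop", "ALL",  # drop all Linux capabilities
        "--security-opt", "no-new-privileges",  # block privilege gains through setuid binaries
        "--pids-limit", "256",  # assumed limit on the number of processes
        "--memory", "2g",  # assumed memory limit
        # With no value, Docker copies this variable from the calling environment.
        "--env", "ANTHROPIC_ENVIRONMENT_KEY",
        image,  # assumption: the image's entry point starts the worker
    ]
```

You could run the result with `subprocess.run(command, check=True)`. The command has no `--volume` option, so no host directory is exposed to the shell. Because the shell has the worker’s permissions, it is safest to assume that the agent can read anything you pass into the container.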

The [Security model](https://platform.claude.com/docs/en/managed-agents/self-hosted-sandboxes-security) for self-hosted sandboxes applies here, with two differences. First, what that page assigns to Anthropic is your responsibility, including securing the server, hosting memory stores, and detecting unusual usage. Second, that page suggests a separate workspace and environment for each trust boundary, but here each trust level needs its own deployment, as [Multitenancy](https://platform.claude.com/docs/en/managed-agents/self-hosted-data-and-access#multitenancy) explains.
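
One way to check the rule of one deployment for each trust level is to look for overlaps in your own inventory. In this sketch, the `Deployment` fields and the function name are hypothetical, and it assumes that two trust levels share a deployment when they use the same server address or the same database.

```python
from collections.abc import Mapping
from dataclasses import dataclass
from itertools import combinations


@dataclass(frozen=True)
class Deployment:
    """Hypothetical inventory record for one trust level."""

    server_url: str
    database: str


def shared_deployments(levels: Mapping[str, Deployment]) -> list[tuple[str, str]]:
    """Return each pair of trust levels that shares a server or a database."""
    return [
        (first, second)
        # Sorting the names makes the output order stable.
        for first, second in combinations(sorted(levels), 2)
        # Assumption: overlap in either component counts as a shared deployment.
        if levels[first].server_url == levels[second].server_url
        or levels[first].database == levels[second].database
    ]
```

An empty result means that no two trust levels overlap on these two components. The database check matters because servers at different addresses can still belong to one deployment when they use the same database.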

With dynamic workflows, agents write scripts that run in your server’s own process, outside any sandbox. Workflows are on by default, so review [how workflows run on your server](https://platform.claude.com/docs/en/managed-agents/self-hosted/dynamic-workflows#how-it-works).

## The three credentials

| Credential | Who holds it | What it authenticates |
| ----- | ----- | ----- |
| **Server API key** | Your applications, the `ant` CLI, and the admin CLI | Requests to your server. Setup generates this key. It plays the role that a Claude API key plays with the hosted service. |
| **Inference credential** | The server | The server’s model calls to your inference provider. For example, it can be a Claude API key, your cloud provider’s credential, or the token that your model gateway accepts. Applications and workers don’t need it. |
| **Environment key** | Your workers that poll the server | One environment’s work queue and that environment’s sessions. |
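
The “Who holds it” column can serve as a checklist for the credentials that you hand to each component. This sketch applies the column literally. The credential labels, component labels, and function name are hypothetical.

```python
from collections.abc import Mapping, Set

# Hypothetical labels that mirror the "Who holds it" column.
HOLDERS: dict[str, set[str]] = {
    "server_api_key": {"application", "ant_cli", "admin_cli"},
    "inference_credential": {"server"},
    "environment_key": {"worker"},
}


def misplaced(holdings: Mapping[str, Set[str]]) -> list[tuple[str, str]]:
    """Return (component, credential) pairs that the table doesn't list."""
    return sorted(
        (component, credential)
        for component, credentials in holdings.items()
        for credential in credentials
        # An unknown credential has no listed holders, so it is always reported.
        if component not in HOLDERS.get(credential, set())
    )
```

For example, `misplaced({"worker": {"environment_key", "inference_credential"}})` reports only the inference credential, because workers don’t need it.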

## What leaves your network

For each model call, the server sends the conversation so far, including tool inputs and tool results, to your inference provider, which is the Claude API by default. A call to the Claude API also carries the IDs of its session and of that session’s agent and environment. [Data and access in self-hosted Claude Managed Agents](https://platform.claude.com/docs/en/managed-agents/self-hosted-data-and-access) lists every connection that the server makes, and explains where the logs go and who can reach the server.
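
A rough model of one call’s outbound data shows why tool output matters: anything a tool returns becomes part of the conversation. The structure and names here are hypothetical and don’t describe the wire format. The sketch models a call to the Claude API, which also carries the IDs.

```python
from dataclasses import asdict, dataclass
from typing import Any


@dataclass(frozen=True)
class CallIds:
    """Hypothetical record of the IDs that a Claude API call carries."""

    session_id: str
    agent_id: str
    environment_id: str


def outbound_data(conversation: list[dict[str, str]], ids: CallIds) -> dict[str, Any]:
    """Model the data that one call to the Claude API sends out (not the wire format)."""
    # Every turn so far is included: messages, tool inputs, and tool results.
    data: dict[str, Any] = {"conversation": list(conversation)}
    # A call to the Claude API also carries the session, agent, and environment IDs.
    data["ids"] = asdict(ids)
    return data


def leaves_network(text: str, data: dict[str, Any]) -> bool:
    """Report whether the text appears in any outbound turn."""
    return any(text in turn["content"] for turn in data["conversation"])
```

In this model, if the agent prints a file with its shell tool, the file’s contents reach the inference provider on the next model call, even though the tool ran inside your network.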

## Where to start

To request access to the download, contact your Anthropic account team. If your organization already has access, follow the note at the top of this page. Then follow [Get started with self-hosted Claude Managed Agents](https://platform.claude.com/docs/en/managed-agents/self-hosted/quickstart) to start a server and run a first session.

Each release’s archive includes `operator-guide.md`, the operator guide for that version. Have Claude read that file so that it can help you configure and run your server and write code that connects to the server.

## License

The server software is licensed under the [Software License Agreement: Claude Managed Agents Server](https://www.anthropic.com/legal/self-hosted-managed-agents-license).