---
title: Secure your Managed Agents deployment
url: https://platform.claude.com/docs/en/managed-agents/secure-deployment
description: The settings that limit what your agents can reach and do, and that protect your Claude API credentials, most important first.
featureMetadata:
  topic:
    title: Managed Agents
    url: https://platform.claude.com/docs/en/managed-agents/overview
  status: beta
  betaHeader: managed-agents-2026-04-01
  zdr:
    eligibility: not-eligible
    note: Not eligible for ZDR, except for self-hosted Managed Agents under Legacy ZDR. Sessions are stateful resources; transcripts persist until you delete them.
  supportedModels:
    - claude-fable-5-2
    - claude-mythos-5-2
    - claude-fable-5-1
    - claude-mythos-5-1
    - claude-fable-5
    - claude-mythos-5
    - claude-mythos-preview
    - claude-opus-5-6
    - claude-opus-5-5
    - claude-opus-5
    - claude-sonnet-5-6
    - claude-sonnet-5-5
    - claude-sonnet-5
    - claude-haiku-5-5
    - claude-haiku-4-5-20251001
    - claude-opus-4-8
    - claude-opus-4-7
    - claude-opus-4-6
    - claude-sonnet-4-6
    - claude-opus-4-5-20251101
  supportedPlatforms:
    Claude API: beta
    Amazon Bedrock: beta
    Claude Platform on AWS: beta
    Claude Models on Google Cloud (Anthropic managed): beta
---

This guide lists the settings that limit what an agent on Claude Managed Agents can reach and do, and the settings that protect your Claude API credentials. The most important come first. Each section links to the page that covers the setting in full.

| Section | Setting or decision | Recommended |
| ----- | ----- | ----- |
| [Choose where the agent runs](https://platform.claude.com/docs/en/managed-agents/secure-deployment#choose-where-the-agent-runs) | Cloud or self-hosted sandbox | Cloud, unless tools must run on infrastructure you control |
| [Limit the network](https://platform.claude.com/docs/en/managed-agents/secure-deployment#limit-the-network) | Environment `networking.type` | `limited`, with only the hosts the agent needs |
| [Keep credentials in vaults](https://platform.claude.com/docs/en/managed-agents/secure-deployment#keep-credentials-in-vaults) | `injection_location` (java, php: `injectionLocation`; csharp, go: `InjectionLocation`) and `networking` (csharp, go: `Networking`) on each environment variable credential | Request headers only, and `limited` networking with only the hosts the key is for |
| [Keep credentials in vaults](https://platform.claude.com/docs/en/managed-agents/secure-deployment#keep-credentials-in-vaults) | How your application authenticates to the Claude API | Where you can, a Workload Identity Federation rule enabled in one workspace only, otherwise an API key scoped to one workspace |
| [Restrict web search and web fetch](https://platform.claude.com/docs/en/managed-agents/secure-deployment#restrict-web-search-and-web-fetch) | `allowed_domains` (java, php: `allowedDomains`; csharp, go: `AllowedDomains`) on each web tool | An allowlist on each tool. On `web_fetch`, list only the sites the agent needs. On `web_search`, list the sites you want results from |
| [Approve risky actions](https://platform.claude.com/docs/en/managed-agents/secure-deployment#approve-risky-actions) | `permission_policy` (java, php: `permissionPolicy`; csharp, go: `PermissionPolicy`) on each tool | `auto` on most tools, as that section’s table shows. `always_ask` instead on a tool if you cannot undo its changes outside the sandbox or if relayed end-user text alone should not make it run |
| [Give the agent the smallest tool set](https://platform.claude.com/docs/en/managed-agents/secure-deployment#give-the-agent-the-smallest-tool-set) | `default_config.enabled` (java, php: `defaultConfig.enabled`; csharp, go: `DefaultConfig.Enabled`) on the agent toolset | `false`, then enable the tools the agent needs |
| [Keep untrusted input away from powerful tools](https://platform.claude.com/docs/en/managed-agents/secure-deployment#keep-untrusted-input-away-from-powerful-tools) | Which tools and credentials an agent holds when it reads untrusted input | No agent that reads untrusted input has a tool on `always_allow` that writes files, runs commands, or changes records |
| [Set limits and a way to stop](https://platform.claude.com/docs/en/managed-agents/secure-deployment#set-limits-and-a-way-to-stop) | `budget` (csharp, go: `Budget`) on each session and deployment | A cap sized to what you expect a run to cost |
| [Limit the IP addresses your requests can come from](https://platform.claude.com/docs/en/managed-agents/secure-deployment#limit-the-ip-addresses-your-requests-can-come-from) | Your organization’s IP allowlist, which an organization admin sets up | Optional. Consider it if you use the [first-party Claude API](https://platform.claude.com/docs/en/api/overview#claude-api-vs-cloud-platforms) and your organization’s requests come from fixed public IP addresses that you control. Addresses you miss can be locked out |
| [Optionally have an offline reviewer read every transcript](https://platform.claude.com/docs/en/managed-agents/secure-deployment-monitoring#optionally-have-an-offline-reviewer-read-every-transcript) | An offline review job you run that reads each session’s events | Optional. A review of each session that went idle or terminated, on a schedule |
| [Monitor sessions and review retention](https://platform.claude.com/docs/en/managed-agents/secure-deployment-monitoring#monitor-sessions-and-review-retention) | Webhooks and session deletion | An alert when a session goes idle, reaches its budget, or terminates, and a check of why it went idle. Store the events you want to keep in your own logs, and delete sessions you no longer need |

[Security risks and sandbox boundaries](https://platform.claude.com/docs/en/managed-agents/secure-deployment-risks) explains why these settings matter and what they do not protect against. To review and monitor sessions, see [Review and monitor agent sessions](https://platform.claude.com/docs/en/managed-agents/secure-deployment-monitoring).

On Amazon Bedrock, some of these settings are not available or have different defaults, so check [what differs on Amazon Bedrock](https://platform.claude.com/docs/en/managed-agents/amazon-bedrock#what-differs-from-the-other-guides) first. For what you secure there, see AWS’s [Security and IAM roles for Claude Managed Agents](https://docs.aws.amazon.com/bedrock/latest/userguide/claude-managed-agents-bedrock-security.html).

If you use Claude Models on Google Cloud (Anthropic managed), read [Access through Google Cloud IAM](https://platform.claude.com/docs/en/managed-agents/secure-deployment#access-through-google-cloud-iam) before you rely on workspaces to limit access.

The [Claude API skill](https://platform.claude.com/docs/en/agents-and-tools/agent-skills/claude-api-skill) that ships with Claude Code has a `managed-agents-secure` command that checks an agent, its environments, and its vaults against this guide:

```text
/claude-api managed-agents-secure
```

The command changes nothing. Its report lists each setting to change, the recommended value for that setting, and the questions only you can answer. Before you run it, update Claude Code and set up the `ant` CLI for the agent’s workspace, as the [CLI quickstart](https://platform.claude.com/docs/en/cli-sdks-libraries/cli/quickstart) shows.

## Choose where the agent runs

Where the agent’s tools run determines who secures the sandbox: Anthropic, with a cloud environment, or you, with a self-hosted sandbox. To choose between them and learn what reaches Anthropic with each, see [Choosing an agent environment](https://platform.claude.com/docs/en/managed-agents/choosing-an-environment).

If you use a [self-hosted sandbox](https://platform.claude.com/docs/en/managed-agents/self-hosted-sandboxes), keep these four points in mind:

* **Network:** [Limit the network](https://platform.claude.com/docs/en/managed-agents/secure-deployment#limit-the-network) applies to cloud environments. For a self-hosted sandbox, set the equivalent limits on its traffic in your own firewall. Your firewall does not limit the MCP servers an agent declares, so review them, and any that your application sets for a session.
* **Web tools:** The web tools run on Anthropic’s servers, so your firewall does not limit them. Limit them with their domain lists. See [Restrict web search and web fetch](https://platform.claude.com/docs/en/managed-agents/secure-deployment#restrict-web-search-and-web-fetch).
* **Credentials:** Environment variable credentials are not available with self-hosted sandboxes.
* **Isolation and hardening:** You are responsible for both. See the [Security model](https://platform.claude.com/docs/en/managed-agents/self-hosted-sandboxes-security).

Neither option changes the compliance coverage of Managed Agents or how long it keeps session history. See [Monitor sessions and review retention](https://platform.claude.com/docs/en/managed-agents/secure-deployment-monitoring#monitor-sessions-and-review-retention).

## Limit the network

Use `limited` networking and list only the hosts the agent needs in `allowed_hosts` (java, php: `allowedHosts`; csharp, go: `AllowedHosts`). An environment create request that omits `networking` (csharp, go: `Networking`) might get `unrestricted` networking, so set the field in every create request. See [Risks of unrestricted networking](https://platform.claude.com/docs/en/managed-agents/environments#risks-of-unrestricted-networking).
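
One way to avoid relying on the default is to check each cloud environment request body before you send it. This is a minimal sketch, assuming the body keeps the setting at `config.networking.type`. The function `require_limited_networking` is a hypothetical helper, not part of the SDK.

```python
def require_limited_networking(body: dict) -> dict:
    """Hypothetical client-side guard for cloud environment create requests.

    Returns the body unchanged if it explicitly asks for limited networking,
    and raises ValueError otherwise.
    """
    networking = body.get("config", {}).get("networking")
    if networking is None:
        # An omitted value might be treated as unrestricted, so refuse it.
        raise ValueError("set config.networking explicitly")
    if networking.get("type") != "limited":
        raise ValueError("config.networking.type must be 'limited'")
    return body
```

The guard raises instead of filling in a default, so whoever writes the request has to choose the hosts.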

Files, memory stores, and GitHub repositories that you attach stay available to the agent regardless of `allowed_hosts` (java, php: `allowedHosts`; csharp, go: `AllowedHosts`).

The examples on this page use a support agent. It reads a customer’s ticket, looks up the order, reads your help center, and drafts a reply. Your application runs the order lookup, so the sandbox needs no host for it. This environment therefore allows one host, the help center, for `web_fetch`:

<CodeGroup defaultLanguage="CLI">
  ```bash cURL
  curl -fsS https://api.anthropic.com/v1/environments \
    -H "x-api-key: $ANTHROPIC_API_KEY" \
    -H "anthropic-version: 2026-10-21" \
    -H "anthropic-beta: managed-agents-2026-04-01" \
    -H "content-type: application/json" \
    -d '{
      "name": "support-agent",
      "config": {
        "type": "cloud",
        "networking": {
          "type": "limited",
          "allowed_hosts": ["help.example.com"]
        }
      }
    }'
  ```

  <CodeGroupItem>
    ```bash CLI
    ant apply environment.yaml
    ```

    <File filename="environment.yaml">
      ```yaml
      # yaml-language-server: $schema=https://platform.claude.com/schemas/ant/beta/environment.json
      name: support-agent
      config:
        type: cloud
        networking:
          type: limited
          allowed_hosts:
            - help.example.com
      ```
    </File>
  </CodeGroupItem>

  ```python Python
  import anthropic

  # Reads ANTHROPIC_API_KEY from the environment.
  client = anthropic.Anthropic()

  environment = client.beta.environments.create(
      name="support-agent",
      config={
          "type": "cloud",
          "networking": {
              "type": "limited",
              "allowed_hosts": ["help.example.com"],
          },
      },
  )
  ```

  ```typescript TypeScript
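  import Anthropic from "@anthropic-ai/sdk";

  // Reads ANTHROPIC_API_KEY from the environment.
  const client = new Anthropic();

  const environment = await client.beta.environments.create({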
    name: "support-agent",
    config: {
      type: "cloud",
      networking: {
        type: "limited",
        allowed_hosts: ["help.example.com"]
      }
    }
  });
  ```

  ```csharp C#
  using Anthropic;
  using Anthropic.Models.Beta.Environments;

  // Reads ANTHROPIC_API_KEY from the environment.
  AnthropicClient client = new();

  var environment = await client.Beta.Environments.Create(new()
  {
      Name = "support-agent",
      Config = new BetaCloudConfigParams
      {
          Networking = new BetaLimitedNetworkParams
          {
              AllowedHosts = ["help.example.com"],
          },
      },
  });
  ```

  ```go Go
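  package main

  import (
  	"context"
  	"fmt"

  	"github.com/anthropics/anthropic-sdk-go/v2"
  )

  func main() {
  	client := anthropic.NewClient() // Reads ANTHROPIC_API_KEY from the environment.
  	ctx := context.Background()
  	environment, err := client.Beta.Environments.New(ctx, anthropic.BetaEnvironmentNewParams{
  		Name: "support-agent",
  		Config: anthropic.BetaEnvironmentNewParamsConfigUnion{
  			OfCloud: &anthropic.BetaCloudConfigParams{
  				Networking: anthropic.BetaCloudConfigParamsNetworkingUnion{
  					OfLimited: &anthropic.BetaLimitedNetworkParams{
  						AllowedHosts: []string{"help.example.com"},
  					},
  				},
  			},
  		},
  	})
  	if err != nil {
  		panic(err)
  	}
  	fmt.Printf("%+v\n", environment)
  }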
  ```

  ```java Java
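  import com.anthropic.client.AnthropicClient;
  import com.anthropic.client.okhttp.AnthropicOkHttpClient;
  import com.anthropic.models.beta.environments.*;
  import java.util.List;

  // Reads ANTHROPIC_API_KEY from the environment.
  AnthropicClient client = AnthropicOkHttpClient.fromEnv();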

  var environment = client.beta().environments().create(EnvironmentCreateParams.builder()
      .name("support-agent")
      .config(BetaCloudConfigParams.builder()
          .networking(BetaLimitedNetworkParams.builder()
              .allowedHosts(List.of("help.example.com"))
              .build())
          .build())
      .build());
  ```

  ```php PHP
  use Anthropic\Client;

  $client = new Client(apiKey: getenv('ANTHROPIC_API_KEY'));

  $environment = $client->beta->environments->create(
      name: 'support-agent',
      config: [
          'type' => 'cloud',
          'networking' => [
              'type' => 'limited',
              'allowed_hosts' => ['help.example.com'],
          ],
      ],
  );
  ```

  ```ruby Ruby
  require "anthropic"

  # Reads ANTHROPIC_API_KEY from the environment.
  client = Anthropic::Client.new

  environment = client.beta.environments.create(
    name: "support-agent",
    config: {
      type: "cloud",
      networking: {
        type: "limited",
        allowed_hosts: ["help.example.com"]
      }
    }
  )
  ```

  ```rust Rust
  use anthropic::{
      Client,
      types::beta::environments::{
          BetaCloudConfigParams, BetaLimitedNetworkParams, EnvironmentCreateParams,
      },
  };

  #[tokio::main]
  async fn main() -> anthropic::Result<()> {
      let client = Client::from_env()?;

      let networking = BetaLimitedNetworkParams::new().allowed_hosts(["help.example.com"]);
      let config = BetaCloudConfigParams::new().networking(networking);
      let params = EnvironmentCreateParams::new("support-agent").config(config);
      let environment = client.beta().environments().create(params).await?;
      Ok(())
  }
  ```
</CodeGroup>

A `limited` environment has three networking settings:

| Setting | What it opens to code in the sandbox | Recommended |
| ----- | ----- | ----- |
| `allowed_hosts` (java, php: `allowedHosts`; csharp, go: `AllowedHosts`) | The hosts you list, for any request, except [Go’s module services](https://platform.claude.com/docs/en/managed-agents/environments#go-modules) | Only the hosts the agent needs, including the host of each MCP server you operate or trust |
| `allow_package_managers` (java, php: `allowPackageManagers`; csharp, go: `AllowPackageManagers`) | The [package manager hosts](https://platform.claude.com/docs/en/managed-agents/environments#package-manager-hosts). They include every repository and path on `github.com`, `gitlab.com`, and `bitbucket.org`, where anyone can publish content and where code in the sandbox can upload files | `false`, unless the environment’s `packages` (csharp, go: `Packages`) setting lists packages, which requires `true`. If the agent installs packages while it runs, list only the registry hosts it needs in `allowed_hosts` (java, php: `allowedHosts`; csharp, go: `AllowedHosts`) instead |
| `allow_mcp_servers` (java: `allowMcpServers`; php: `allowMCPServers`; csharp: `AllowMcpServers`; go: `AllowMCPServers`) | No host. Managed Agents connects to MCP servers from Anthropic’s servers | `false`, with the host of each MCP server you operate or trust listed in `allowed_hosts` (java, php: `allowedHosts`; csharp, go: `AllowedHosts`) |

The `allow_package_managers` (java, php: `allowPackageManagers`; csharp, go: `AllowPackageManagers`) and `allow_mcp_servers` (java: `allowMcpServers`; php: `allowMCPServers`; csharp: `AllowMcpServers`; go: `AllowMCPServers`) settings add no hosts for web search and web fetch.
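
You can turn the recommendations for the two `allow_*` settings into a check on an environment’s `config`. This is a minimal sketch with a hypothetical helper, `review_networking`. The `packages` object maps each package manager name to a list of packages and also has a `type` field, which the helper skips. It assumes that an omitted `allow_package_managers` means `false`.

```python
def review_networking(config: dict) -> list[str]:
    """Hypothetical review helper. Returns one message per setting to change."""
    networking = config.get("networking", {})
    # packages maps a package manager name to a list of packages, plus a "type" field.
    lists_packages = any(
        value for key, value in config.get("packages", {}).items() if key != "type"
    )
    # Assumption: an omitted allow_package_managers means false.
    allow_package_managers = networking.get("allow_package_managers", False)

    findings = []
    if lists_packages and not allow_package_managers:
        findings.append("packages requires allow_package_managers: true")
    if allow_package_managers and not lists_packages:
        findings.append("set allow_package_managers: false and list registry hosts")
    if networking.get("allow_mcp_servers", False):
        findings.append("set allow_mcp_servers: false and list MCP hosts")
    return findings
```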

Leave `allow_mcp_servers` (java: `allowMcpServers`; php: `allowMCPServers`; csharp: `AllowMcpServers`; go: `AllowMCPServers`) off, which is the default, and list the host of each MCP server you operate or trust in `allowed_hosts` (java, php: `allowedHosts`; csharp, go: `AllowedHosts`). Each host you list is also open to code in the sandbox. With the setting off, a check at session creation rejects the request if an MCP server’s host is not listed. The same check runs when a session update changes `mcp_servers` (java, php: `mcpServers`; csharp: `McpServers`; go: `MCPServers`). See [Provide authentication at session creation](https://platform.claude.com/docs/en/managed-agents/mcp-connector#provide-authentication-at-session-creation).
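
To catch a missing host before the request is rejected, you can run a similar check yourself. This sketch is an approximation, not the server’s check. It assumes you have each MCP server’s URL and that an entry matches either an exact host or, with `*.`, its subdomains. The helper names and `mcp.example.com` are hypothetical.

```python
from urllib.parse import urlsplit


def host_allowed(host: str, allowed_hosts: list[str]) -> bool:
    """Hypothetical matcher: exact host, or subdomains for a '*.' entry."""
    for entry in allowed_hosts:
        if entry.startswith("*."):
            if host.endswith(entry[1:]):  # entry[1:] keeps the leading dot
                return True
        elif host == entry:
            return True
    return False


def unlisted_mcp_hosts(server_urls: list[str], allowed_hosts: list[str]) -> list[str]:
    """Returns the MCP server hosts that allowed_hosts does not cover."""
    hosts = [urlsplit(url).hostname or "" for url in server_urls]
    return [host for host in hosts if not host_allowed(host, allowed_hosts)]


print(unlisted_mcp_hosts(["https://mcp.example.com/mcp"], ["help.example.com"]))
# prints ['mcp.example.com']
```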

<Warning>
  A prompt injection could use any host that the sandbox can reach to copy files out of it.
</Warning>

The environment grants network access by host, not by operation. The sandbox can send uploads, such as `git push` and package publishing, to an allowed host. Those uploads can use any credential that a command supplies, even one that someone hid in text the agent reads. See [Risks of allowed hosts](https://platform.claude.com/docs/en/managed-agents/environments#risks-of-allowed-hosts).

When you choose hosts for `allowed_hosts` (java, php: `allowedHosts`; csharp, go: `AllowedHosts`), follow these two rules:

* List only hosts you operate or trust.
* Avoid `*.` wildcards and shared-hosting domains where anyone can publish content.
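
The second rule can be partly automated. This minimal sketch flags wildcard entries and known shared-hosting domains. The `SHARED_HOSTING` set holds only the three code hosts named in the networking table and is not complete, and `risky_hosts` is a hypothetical helper.

```python
# Assumption: an incomplete starter list. Add other shared-hosting domains.
SHARED_HOSTING = {"github.com", "gitlab.com", "bitbucket.org"}


def risky_hosts(allowed_hosts: list[str]) -> list[str]:
    """Hypothetical review helper. Returns the entries a person should review."""
    flagged = []
    for entry in allowed_hosts:
        is_wildcard = entry.startswith("*.")
        # Match a shared-hosting domain itself or any of its subdomains.
        is_shared = any(
            entry == domain or entry.endswith("." + domain)
            for domain in SHARED_HOSTING
        )
        if is_wildcard or is_shared:
            flagged.append(entry)
    return flagged


print(risky_hosts(["help.example.com", "*.example.com", "github.com"]))
# prints ['*.example.com', 'github.com']
```

An empty result does not mean the list is safe. Only you can decide whether you trust a host.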

If the agent keeps `bash`, set the `bash` tool’s [permission policy](https://platform.claude.com/docs/en/managed-agents/permission-policies) as [Approve risky actions](https://platform.claude.com/docs/en/managed-agents/secure-deployment#approve-risky-actions) describes.

<Note>
  After you tighten an environment, start new sessions and stop the ones that were already running. A session that is already running can keep the old limits until it ends. See [Set limits and a way to stop](https://platform.claude.com/docs/en/managed-agents/secure-deployment#set-limits-and-a-way-to-stop).
</Note>

See [Networking in Cloud environment setup](https://platform.claude.com/docs/en/managed-agents/environments#networking) for every networking setting.

## Keep credentials in vaults

Store every secret in a vault. For each environment variable credential, set the injection location to request headers only and list only the hosts the secret is for. To use a vault, pass its ID in `vault_ids` (java: `vaultIds`; php: `vaultIDs`; csharp: `VaultIds`; go: `VaultIDs`) when you create the session or deployment.

Code in the sandbox sees a placeholder instead of the secret. Managed Agents swaps in the real secret only in outgoing HTTPS requests to the hosts the credential allows. The secret therefore stays out of the model’s direct reach unless a service sends it back, as an endpoint that echoes request headers does. If the credential’s `networking` (csharp, go: `Networking`) is `unrestricted`, Managed Agents swaps in the real secret in requests to any host the environment lets the sandbox reach.
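
The following model shows when the placeholder is replaced for a credential that injects into headers only. It is a simplified sketch of the behavior described here, not how Managed Agents implements it. The placeholder text and the function name are hypothetical, and the sketch covers only lists of exact hosts, not wildcard entries.

```python
from urllib.parse import urlsplit

PLACEHOLDER = "vault-placeholder"  # Hypothetical value, for illustration only.


def outgoing_headers(url, headers, secret, credential_hosts, environment_hosts):
    """Hypothetical model. credential_hosts=None stands for 'unrestricted'."""
    parts = urlsplit(url)
    if parts.hostname not in environment_hosts:
        # The credential does not open a host. The environment must allow it.
        raise PermissionError(f"{parts.hostname} is not an allowed host")
    host_ok = credential_hosts is None or parts.hostname in credential_hosts
    if parts.scheme != "https" or not host_ok:
        return dict(headers)  # The placeholder goes out unchanged.
    return {name: value.replace(PLACEHOLDER, secret) for name, value in headers.items()}
```

With `credential_hosts=None`, every host in `environment_hosts` receives the real secret over HTTPS, which is why a `limited` credential is safer.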

| Setting | Set it to | Why | What it does not do |
| ----- | ----- | ----- | ----- |
| `injection_location` (java, php: `injectionLocation`; csharp, go: `InjectionLocation`) | `{"header": true, "body": false}`, after you check that the service reads the key from a header | Request bodies are often built from content the agent reads, so a key in a body is more exposed. Name both fields: a create request that omits the object enables both locations, and an update changes only the fields you send | Code can still use the key on every host the credential allows. A service that expects the key in the body receives the placeholder and rejects the request |
| `networking` (csharp, go: `Networking`) on the credential | `limited`, with the exact hosts the key is for | Responses reach the sandbox unredacted, so avoid wildcards, shared-hosting domains, and hosts that echo request headers | It does not open the host. The environment must also allow it |
| The key’s permissions, at the service that issued the key | Only the permissions the agent needs | The agent can do anything the key allows | Not applicable |
| A mounted repository’s GitHub token | A [fine-grained token](https://platform.claude.com/docs/en/managed-agents/github#token-permissions) with the minimum permissions | Code in the sandbox can fetch from and push to the mounted repository with it for the whole session. Grant write access only if the agent must push | Not applicable |
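
The advice to name both `injection_location` fields follows from how create and update requests combine. This minimal sketch models only the two rules in the table. The functions `after_create` and `after_update` are hypothetical and do not call the API.

```python
def after_create(location=None):
    """Hypothetical model: omitting the object enables both locations."""
    if location is None:
        return {"header": True, "body": True}
    return dict(location)


def after_update(current, patch):
    """Hypothetical model: an update changes only the fields it sends."""
    return {**current, **patch}


created = after_create()  # The object was omitted.

# Sending only "header" leaves body injection on.
print(after_update(created, {"header": True}))
# prints {'header': True, 'body': True}

# Naming both fields turns body injection off.
print(after_update(created, {"header": True, "body": False}))
# prints {'header': True, 'body': False}
```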

The support agent needs no vault credential, because your application holds the API key for your order API. If your agent does hold a vault credential, see [Add a credential](https://platform.claude.com/docs/en/managed-agents/vaults#add-a-credential) for the request in every language.

Keep keys out of system prompts, agent definitions, and messages. Do not give the agent a Claude API key or Claude API access token. Even when one is in a vault, code in the sandbox can use it to call the Claude API directly and do anything that credential allows, such as starting or deleting sessions, or using web search and web fetch. The agent’s tool settings, approvals, and budget do not apply to those calls. In a `limited` environment, code can make these calls only if `allowed_hosts` (java, php: `allowedHosts`; csharp, go: `AllowedHosts`) lets the sandbox reach `api.anthropic.com`.
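
A wildcard entry can open `api.anthropic.com` without naming it, so it is worth checking for both forms. This is a minimal sketch that takes an environment’s `networking` object. The helper `reaches_claude_api` is hypothetical.

```python
CLAUDE_API_HOST = "api.anthropic.com"


def reaches_claude_api(networking: dict) -> bool:
    """Hypothetical check: can code in the sandbox reach the Claude API?"""
    if networking.get("type") != "limited":
        return True  # Treat anything other than limited as open.
    for entry in networking.get("allowed_hosts", []):
        if entry == CLAUDE_API_HOST:
            return True
        # A '*.' entry matches every subdomain of the name that follows it.
        if entry.startswith("*.") and CLAUDE_API_HOST.endswith(entry[1:]):
            return True
    return False
```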

Fetch third-party tokens yourself and store them in the vault. A token that code in the sandbox fetches with a stored secret comes back unredacted.

Keep vaults for workloads with different trust levels in separate [workspaces](https://platform.claude.com/docs/en/manage-claude/workspaces), because whoever can start sessions in a workspace can reference its vaults. Limit each workload to one workspace. Where you can, use a [Workload Identity Federation](https://platform.claude.com/docs/en/manage-claude/workload-identity-federation) rule enabled only in that workspace. Otherwise, use an API key scoped to it. Workload Identity Federation gives your application short-lived Claude API access tokens, so there is no long-lived Claude API key to leak.

See [Authenticate with vaults](https://platform.claude.com/docs/en/managed-agents/vaults) for MCP credentials and rotation.

## Restrict web search and web fetch

Set `allowed_domains` (java, php: `allowedDomains`; csharp, go: `AllowedDomains`) on both web tools, for every type of environment. On `web_fetch`, list the sites the agent needs. Any URL the agent fetches can carry data to the site it points to, so this list is a security control. On `web_search`, list the sites you want results from, so that results come only from sites you trust to be accurate. Search results include text from pages, so the list also limits which sites’ text reaches the agent. It does not stop the search query from reaching the search provider.

A `blocked_domains` (java, php: `blockedDomains`; csharp, go: `BlockedDomains`) list blocks the hosts you list and their subdomains, and no other host. The same content can still reach the agent from web archives, caches, mirrors, or related domains you did not list. Do not rely on `blocked_domains` (java, php: `blockedDomains`; csharp, go: `BlockedDomains`) for security. Use `allowed_domains` (java, php: `allowedDomains`; csharp, go: `AllowedDomains`) and name the hosts you trust.
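
The difference comes down to what happens to a host that neither list names. This minimal sketch compares the two, assuming an entry matches the host and its subdomains. The function names and `mirror.example.net` are hypothetical.

```python
def matches(host: str, domains: list[str]) -> bool:
    """True if host is a listed domain or one of its subdomains."""
    return any(host == d or host.endswith("." + d) for d in domains)


def passes_blocklist(host: str, blocked_domains: list[str]) -> bool:
    return not matches(host, blocked_domains)  # Unlisted hosts pass.


def passes_allowlist(host: str, allowed_domains: list[str]) -> bool:
    return matches(host, allowed_domains)  # Unlisted hosts fail.


# A hypothetical mirror of a blocked site, on a domain you did not list.
mirror = "mirror.example.net"
print(passes_blocklist(mirror, ["example.org"]))       # prints True
print(passes_allowlist(mirror, ["help.example.com"]))  # prints False
```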

An administrator can turn off web search or web fetch, or restrict their domains, on the [**Capabilities**](https://platform.claude.com/settings/capabilities) page of the Claude Console. These settings also apply in a session. With a tool turned off, its calls return an error result to the agent, and the session continues. With domain restrictions set, a search result or a fetched URL must pass both the organization’s restrictions and the tool’s own domain lists. See [Restrict web search and web fetch domains](https://platform.claude.com/docs/en/managed-agents/tools-web-restrictions).

In a `limited` environment, the `allowed_hosts` (java, php: `allowedHosts`; csharp, go: `AllowedHosts`) list from [Limit the network](https://platform.claude.com/docs/en/managed-agents/secure-deployment#limit-the-network) also limits the web tools. An `unrestricted` environment or a self-hosted sandbox does not limit the web tools.

| In a `limited` environment | Result |
| ----- | ----- |
| An `allowed_domains` entry on an enabled web tool is outside `allowed_hosts` | Creating a session fails with a 400 error, and so does a session update that adds such an entry. A session that a deployment starts, on its schedule or by a manual run, is created anyway. The tool then returns nothing from hosts outside `allowed_hosts` |
| A web tool has no list of its own | The tool returns pages and results only from hosts in `allowed_hosts`. Set `allowed_domains` on the tool as well |
| `allowed_hosts` has no entries | Neither web tool returns a page or a search result |
| You add a host to `allowed_hosts` for a web tool | The host is also open to code in the sandbox |
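
Taken together, a host must pass up to three limits before a web tool returns it. This sketch models that layering and is not the server’s logic. It takes whether the host passes the organization’s restrictions as a Boolean, `org_allows`, and it uses `None` for a list that is not set. The function names are hypothetical.

```python
def in_domains(host, domains):
    """Domain list match: the entry itself or any subdomain."""
    return any(host == d or host.endswith("." + d) for d in domains)


def in_hosts(host, hosts):
    """allowed_hosts match: exact, or subdomains only for a '*.' entry."""
    return any(
        host.endswith(h[1:]) if h.startswith("*.") else host == h for h in hosts
    )


def web_tool_returns(host, org_allows, tool_domains, env_hosts):
    """Hypothetical model. None means that list is not set."""
    # The host must pass the organization's restrictions.
    if not org_allows:
        return False
    if tool_domains is not None and not in_domains(host, tool_domains):
        return False
    # env_hosts is None for unrestricted or self-hosted environments.
    return env_hosts is None or in_hosts(host, env_hosts)
```

An empty `env_hosts` list returns `False` for every host, which matches the row for `allowed_hosts` with no entries.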

The `allowed_hosts` and `allowed_domains` lists match hosts differently:

| List | Entry | Matches | Does not match |
| ----- | ----- | ----- | ----- |
| `allowed_hosts` (environment) | `example.com` | `example.com` | `www.example.com` |
| `allowed_hosts` (environment) | `*.example.com` | Every subdomain | `example.com` |
| `allowed_domains` (web tool) | `example.com` | `example.com` and every subdomain | Other domains |

If the agent needs a site and all of its subdomains, list both `example.com` and `*.example.com` in `allowed_hosts` (java, php: `allowedHosts`; csharp, go: `AllowedHosts`). Otherwise, list exact hosts. If a tool lists `example.com` and `allowed_hosts` lists only `*.example.com`, the session is still created, because the check at session creation counts `example.com` as within `*.example.com`. The tool then returns nothing from `example.com` itself. See [Set domain lists on an agent](https://platform.claude.com/docs/en/managed-agents/tools-web-restrictions#set-domain-lists-on-an-agent) for how the two lists match.
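
Because session creation does not report this case, you may want to look for it yourself. This minimal sketch applies the `allowed_hosts` matching rules from the table to each `allowed_domains` entry. The helpers `host_allowed` and `unreachable_entries` are hypothetical.

```python
def host_allowed(host: str, allowed_hosts: list[str]) -> bool:
    """Exact match, or subdomains only (not the bare name) for a '*.' entry."""
    return any(
        host.endswith(entry[1:]) if entry.startswith("*.") else host == entry
        for entry in allowed_hosts
    )


def unreachable_entries(allowed_domains: list[str], allowed_hosts: list[str]) -> list[str]:
    """Hypothetical check: tool entries whose own host the environment blocks."""
    return [d for d in allowed_domains if not host_allowed(d, allowed_hosts)]


print(unreachable_entries(["example.com"], ["*.example.com"]))
# prints ['example.com']
print(unreachable_entries(["example.com"], ["example.com", "*.example.com"]))
# prints []
```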

The `web_fetch` tool also opens only URLs that have already appeared in the session:

| Where the URL appears | `web_fetch` can open it |
| ----- | ----- |
| The text of a user message, including end-user text that you relay | Yes |
| The description of a `user.define_outcome` event | Yes |
| The address of a web search result | Yes |
| The text of a page that `web_fetch` returned earlier (not a PDF), where the full URL is shown | Yes |
| The text of a custom tool’s result, when Claude called the tool directly | Yes, unless the result is marked `is_error: true` |
| The system prompt | No |
| The agent’s configuration, including `allowed_domains` entries | No |
| Claude’s own output | No |
| Output of `bash` and the other sandbox tools | No |
| An MCP tool result | No |
| A file attached to a user message | No |
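
The table can be read as a set of known URLs that only some sources add to. This is a simplified sketch of that idea, not the tool’s implementation. The source labels and the `SeenUrls` class are hypothetical, and the sketch recognizes only URLs that start with `http://` or `https://`.

```python
import re

URL_PATTERN = re.compile(r"https?://\S+")

# Hypothetical labels for the rows marked Yes.
SOURCES_THAT_COUNT = {
    "user_message",
    "outcome_description",
    "search_result_address",
    "fetched_page_not_pdf",
    "custom_tool_result",  # Assumes Claude called the tool directly.
}


class SeenUrls:
    def __init__(self):
        self._urls = set()

    def record(self, source: str, text: str, is_error: bool = False) -> None:
        if source not in SOURCES_THAT_COUNT:
            return  # For example, the system prompt or bash output.
        if source == "custom_tool_result" and is_error:
            return
        # Drop punctuation that ends the sentence around a URL.
        self._urls.update(url.rstrip(".,;)") for url in URL_PATTERN.findall(text))

    def can_fetch(self, url: str) -> bool:
        return url in self._urls


seen = SeenUrls()
seen.record("user_message", "See https://help.example.com/refunds.")
seen.record("bash_output", "https://help.example.com/?q=private")
print(seen.can_fetch("https://help.example.com/refunds"))     # prints True
print(seen.can_fetch("https://help.example.com/?q=private"))  # prints False
```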

In a session with [async tools](https://platform.claude.com/docs/en/managed-agents/async-tools), Claude calls custom tools from scripts, not directly. A URL in a custom tool’s result can count only after two steps. First, Claude reads that the script has ended. Then, Claude writes the whole URL in a message or a later script. The URL can then count as if its source were marked Yes, unless the result is marked `is_error: true`. This holds even if the tool only repeats input that a script built.

In a multiagent session, `web_fetch` opens a URL from another agent only if it reached that agent through a source marked Yes. A custom tool’s result from a direct call counts as a source marked Yes, even if Claude wrote its text, for example when the tool repeats its input.

A URL can count even when it is written without `https://`, such as `example.com/docs`. The `web_fetch` tool cannot always open a link that shows words instead of its URL, such as “Contact support.” If the agent must fetch a URL that has not appeared in the session, send it in a user message.

This rule reduces the chance that injected text builds a URL that carries private data. End-user text, search results, fetched pages, and custom tool results can still add URLs, so keep `allowed_domains` (java, php: `allowedDomains`; csharp, go: `AllowedDomains`) set. The Messages API applies a similar rule with a different list of sources. See [URL validation](https://platform.claude.com/docs/en/agents-and-tools/tool-use/web-fetch-tool#url-validation).

A domain list on `web_fetch` does not limit the `bash` tool. [Limit the network](https://platform.claude.com/docs/en/managed-agents/secure-deployment#limit-the-network) as well. See [Domain list rules](https://platform.claude.com/docs/en/managed-agents/tools-web-restrictions#domain-list-rules).

## Approve risky actions

A [permission policy](https://platform.claude.com/docs/en/managed-agents/permission-policies) determines whether the server allows a tool call, holds it for your approval, or evaluates it. Set `auto` on most tools, as the following table shows. Use `always_ask` instead on a tool if you cannot undo its changes outside the sandbox, or if end-user text that you relay or text in a tool result should not be enough to make the tool run.

| Tool | Recommended policy | Why |
| ----- | ----- | ----- |
| `read`, `glob`, `grep` | `always_allow` | They read files in the sandbox and change nothing |
| `bash`, `write`, `edit` | `auto`. Use `always_ask` on a tool if you cannot undo its changes outside the sandbox. Use `always_ask` on `bash` if you relay end-user text | The agent toolset default is `always_allow`, which runs every call without approval |
| `web_fetch` | `auto` | A URL the agent fetches can carry data to the site it points to |
| `web_search` | `always_ask` if the agent handles data you would not want sent in a search query. Otherwise `always_allow` | `allowed_domains` (java, php: `allowedDomains`; csharp, go: `AllowedDomains`) limits which sites results come from, not what the query contains |
| MCP tools that only read data | `auto`, set for each tool in the toolset’s `configs` (csharp, go: `Configs`) | Set `always_ask` in the toolset’s `default_config` (java, php: `defaultConfig`; csharp, go: `DefaultConfig`), so a tool the MCP server adds later still waits for approval |
| MCP tools that change data | `auto`, set for each tool in the toolset’s `configs` (csharp, go: `Configs`). Use `always_ask` on a tool if you cannot undo its changes outside the sandbox | Set `always_ask` in the toolset’s `default_config` (java, php: `defaultConfig`; csharp, go: `DefaultConfig`), so a tool without its own policy still waits for approval |
| Custom tools | `auto`. Use `always_ask` on a tool if you cannot undo its effects or if relayed end-user text alone should not make it run | The default, `always_allow`, passes every call to your application without a check |
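
If you build agent definitions in code, you can encode the table so each tool gets a consistent policy. This is a minimal sketch. The function, its flags, and the labels `mcp_read`, `mcp_write`, and `custom` are hypothetical. It is slightly stricter than the table, because it picks `always_ask` for any custom tool when you relay end-user text.

```python
def recommended_policy(
    tool: str,
    irreversible: bool = False,      # Changes outside the sandbox cannot be undone.
    relays_user_text: bool = False,  # The application relays end-user text.
    sensitive_data: bool = False,    # Data should not go into a search query.
) -> str:
    """Hypothetical helper that returns a policy name from the table."""
    if tool in {"read", "glob", "grep"}:
        return "always_allow"
    if tool == "web_search":
        return "always_ask" if sensitive_data else "always_allow"
    if tool in {"web_fetch", "mcp_read"}:
        return "auto"
    if tool in {"bash", "custom"}:
        return "always_ask" if irreversible or relays_user_text else "auto"
    if tool in {"write", "edit", "mcp_write"}:
        return "always_ask" if irreversible else "auto"
    # Unknown tools wait for approval, like the MCP default_config advice.
    return "always_ask"
```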

The toolset in [Give the agent the smallest tool set](https://platform.claude.com/docs/en/managed-agents/secure-deployment#give-the-agent-the-smallest-tool-set) applies these policies to the built-in tools.

The [`auto` policy](https://platform.claude.com/docs/en/managed-agents/permission-policies#let-the-server-evaluate-each-call-with-auto) lets the server allow a call, deny it, or pause for approval. A person cannot approve every call in a long run, so the server checks each one instead. Pair `auto` with limited networking, a key with narrow permissions, a budget, and an alert on idle sessions. `auto` is not a human checkpoint, so if a person must review a tool’s calls before they run, use `always_ask` on that tool.

`auto` treats text in `user.message` events and the description in a `user.define_outcome` event as your instruction, including end-user text you relay. `auto` can also read earlier tool results, and text in a result can influence how the server evaluates a later call. See [Let the server evaluate each call with `auto`](https://platform.claude.com/docs/en/managed-agents/permission-policies#let-the-server-evaluate-each-call-with-auto).

A paused session waits indefinitely, so an unattended session needs a client that answers paused calls or interrupts the session. In a session with async tools, a call that waits for approval doesn’t stop the agent’s other work. See [Approvals hold one call](https://platform.claude.com/docs/en/managed-agents/async-tools-safety#approvals-hold-one-call).
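The following is a minimal sketch of a watchdog rule for an unattended session: if nobody answers a paused call in time, interrupt the session instead of allowing the call. The function name, the 30-minute limit, and the event shape `{"type": "user.interrupt"}` are assumptions for illustration.

```python
from datetime import datetime, timedelta

# Assumption: an example limit, not a platform default.
MAX_WAIT = timedelta(minutes=30)


def events_for_paused_call(paused_at: datetime, now: datetime) -> list[dict]:
    """Return the events to send for a call that nobody has answered yet (hypothetical helper)."""
    if now - paused_at >= MAX_WAIT:
        # Fail closed: stop the session rather than allow an unreviewed call.
        # Assumption: the event is a JSON object with only a "type" field.
        return [{"type": "user.interrupt"}]
    # Still within the limit, so keep waiting for a person.
    return []
```

The rule never allows a call on timeout, because that would give the same result as `always_allow`.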

Review each paused call before you allow it. A client that allows every call without showing it to a person is the same as `always_allow`. See [Respond to confirmation requests](https://platform.claude.com/docs/en/managed-agents/permission-policies#respond-to-confirmation-requests) and [See how each call was evaluated](https://platform.claude.com/docs/en/managed-agents/permission-policies#see-how-each-call-was-evaluated).

Your application runs custom tools, so run only the calls that are allowed. See [Act on the outcome of each call](https://platform.claude.com/docs/en/managed-agents/permission-policies#act-on-the-outcome-of-each-call).
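One way to enforce this is a single dispatcher that every custom tool call passes through. This is a minimal sketch: the function, its parameters, and the outcome strings `"allowed"`, `"denied"`, and `"paused"` are hypothetical stand-ins for however your application records the outcome of each call.

```python
from typing import Any, Callable


def handle_custom_call(
    name: str,
    tool_input: dict[str, Any],
    outcome: str,  # Hypothetical values: "allowed", "denied", or "paused"
    handlers: dict[str, Callable[[dict[str, Any]], Any]],
    ask_person: Callable[[str, dict[str, Any]], bool],
) -> dict[str, Any]:
    """Run a custom tool only when the call is allowed (hypothetical helper)."""
    handler = handlers.get(name)
    if handler is None:
        return {"ran": False, "reason": "unknown tool"}

    if outcome == "paused":
        # Show the tool name and input to a person and use their decision.
        allowed = ask_person(name, tool_input)
    else:
        # Any value other than "allowed", including an unexpected one, blocks the call.
        allowed = outcome == "allowed"

    if not allowed:
        return {"ran": False, "reason": "not allowed"}
    return {"ran": True, "result": handler(tool_input)}
```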

Have a person approve each call to a tool that can move money, such as a tool for payments, withdrawals, transfers, or payouts. Set the tool’s permission policy to `always_ask`, not `always_allow` or `auto`. If it’s a custom tool, don’t run a call until a person has approved it. For text to add to the agent’s system prompt, see [Payments, account numbers, and financial records](https://platform.claude.com/docs/en/build-with-claude/prompt-engineering/claude-prompting-best-practices#payments-account-numbers-and-financial-records).
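A custom tool without a policy falls back to `always_allow`, so a check before you create or update the agent can catch a missing `always_ask`. This is a minimal sketch. The tool names and the helper are hypothetical, and it assumes a custom tool entry takes `permission_policy` in the same shape as a built-in tool’s config.

```python
# Hypothetical names of the custom tools that can move money.
MONEY_TOOLS = {"issue_refund", "send_payout"}


def money_tools_without_approval(tools: list[dict]) -> list[str]:
    """Return the money-moving custom tools whose policy is not always_ask."""
    unsafe = []
    for tool in tools:
        if tool.get("type") != "custom" or tool.get("name") not in MONEY_TOOLS:
            continue
        # Assumption: the policy sits in tool["permission_policy"]["type"].
        # A custom tool with no policy uses the default, always_allow.
        policy = tool.get("permission_policy", {}).get("type", "always_allow")
        if policy != "always_ask":
            unsafe.append(tool["name"])
    return unsafe
```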

## Give the agent the smallest tool set

Set `default_config.enabled` (java, php: `defaultConfig.enabled`; csharp, go: `DefaultConfig.Enabled`) to `false` and [enable only the tools the agent needs](https://platform.claude.com/docs/en/managed-agents/tools#enabling-only-specific-tools). The agent toolset enables all eight built-in tools by default.

| Tool | What it does |
| ----- | ----- |
| `bash` | Runs any command, including requests to allowed hosts |
| `write`, `edit` | Change files in the sandbox |
| `read`, `glob`, `grep` | Read files in the sandbox |
| `web_fetch`, `web_search` | Return pages and search results from the web, through Anthropic’s servers |

The support agent needs three built-in tools: `read` and `write` for its draft, and `web_fetch` for the help center. It looks up orders through a [custom tool](https://platform.claude.com/docs/en/managed-agents/tools#custom-tools), `lookup_order`, that your application runs. Your application holds the API key for your order API, so the agent needs neither `bash` nor a credential.

The following sample limits `web_fetch` to `help.example.com` with `allowed_domains` (java, php: `allowedDomains`; csharp, go: `AllowedDomains`). It sets `auto` on `write` and `web_fetch`, as [Approve risky actions](https://platform.claude.com/docs/en/managed-agents/secure-deployment#approve-risky-actions) recommends. Neither tool needs `always_ask`: even if a customer’s ticket leads the agent to use them, the agent can only change files in the sandbox or open help center pages. The sample also sets `always_ask` in `default_config` (java, php: `defaultConfig`; csharp, go: `DefaultConfig`), so a tool you enable later without its own policy uses `always_ask`:

<CodeGroup defaultLanguage="CLI">
  ```bash cURL
  curl -fsSL https://api.anthropic.com/v1/agents \
    -H "x-api-key: $ANTHROPIC_API_KEY" \
    -H "anthropic-version: 2026-10-21" \
    -H "anthropic-beta: managed-agents-2026-04-01" \
    -H "content-type: application/json" \
    -d '{
      "name": "Support Agent",
      "model": "claude-opus-5-6",
      "tools": [
        {
          "type": "agent_toolset_20260401",
          "default_config": {
            "enabled": false,
            "permission_policy": {"type": "always_ask"}
          },
          "configs": [
            {"name": "read", "enabled": true, "permission_policy": {"type": "always_allow"}},
            {"name": "write", "enabled": true, "permission_policy": {"type": "auto"}},
            {
              "name": "web_fetch",
              "enabled": true,
              "allowed_domains": ["help.example.com"],
              "permission_policy": {"type": "auto"}
            }
          ]
        },
        {
          "type": "custom",
          "name": "lookup_order",
          "description": "Look up one order by its ID. Returns the status, the items, and the delivery date.",
          "input_schema": {
            "type": "object",
            "properties": {
              "order_id": {"type": "string", "description": "The order ID from the ticket"}
            },
            "required": ["order_id"]
          }
        }
      ]
    }'
  ```

  <CodeGroupItem>
    ```bash CLI
    ant apply agent.md
    ```

    <File filename="agent.md">
      ```markdown
      ---
      name: Support Agent
      model: claude-opus-5-6
      tools:
        - type: agent_toolset_20260401
          default_config:
            enabled: false
            permission_policy:
              type: always_ask
          configs:
            - name: read
              enabled: true
              permission_policy:
                type: always_allow
            - name: write
              enabled: true
              permission_policy:
                type: auto
            - name: web_fetch
              enabled: true
              allowed_domains: [help.example.com]
              permission_policy:
                type: auto
        - type: custom
          name: lookup_order
          description: Look up one order by its ID. Returns the status, the items, and the delivery date.
          input_schema:
            type: object
            properties:
              order_id:
                type: string
                description: The order ID from the ticket
            required:
              - order_id
      ---
      ```
    </File>
  </CodeGroupItem>

  ```python Python
  tools = [
      {
          "type": "agent_toolset_20260401",
          "default_config": {
              "enabled": False,
              "permission_policy": {"type": "always_ask"},
          },
          "configs": [
              {
                  "name": "read",
                  "enabled": True,
                  "permission_policy": {"type": "always_allow"},
              },
              {
                  "name": "write",
                  "enabled": True,
                  "permission_policy": {"type": "auto"},
              },
              {
                  "name": "web_fetch",
                  "enabled": True,
                  "allowed_domains": ["help.example.com"],
                  "permission_policy": {"type": "auto"},
              },
          ],
      },
      {
          "type": "custom",
          "name": "lookup_order",
          "description": "Look up one order by its ID. Returns the status, the items, and the delivery date.",
          "input_schema": {
              "type": "object",
              "properties": {
                  "order_id": {
                      "type": "string",
                      "description": "The order ID from the ticket",
                  },
              },
              "required": ["order_id"],
          },
      },
  ]
  ```

  ```typescript TypeScript
  import Anthropic from "@anthropic-ai/sdk";

  const tools = [
    {
      type: "agent_toolset_20260401",
      default_config: {
        enabled: false,
        permission_policy: { type: "always_ask" }
      },
      configs: [
        {
          name: "read",
          enabled: true,
          permission_policy: { type: "always_allow" }
        },
        {
          name: "write",
          enabled: true,
          permission_policy: { type: "auto" }
        },
        {
          name: "web_fetch",
          enabled: true,
          allowed_domains: ["help.example.com"],
          permission_policy: { type: "auto" }
        }
      ]
    },
    {
      type: "custom",
      name: "lookup_order",
      description:
        "Look up one order by its ID. Returns the status, the items, and the delivery date.",
      input_schema: {
        type: "object",
        properties: {
          order_id: { type: "string", description: "The order ID from the ticket" }
        },
        required: ["order_id"]
      }
    }
  ] satisfies Anthropic.Beta.AgentCreateParams["tools"];
  ```

  ```csharp C#
  using System.Text.Json;
  using Anthropic.Models.Beta.Agents;
  using Tool = Anthropic.Models.Beta.Agents.Tool;

  Tool[] tools =
  [
      new BetaManagedAgentsAgentToolset20260401Params
      {
          DefaultConfig = new()
          {
              Enabled = false,
              PermissionPolicy = new BetaManagedAgentsAlwaysAskPolicy(),
          },
          Configs =
          [
              new BetaManagedAgentsReadToolConfigParams
              {
                  Enabled = true,
                  PermissionPolicy = new BetaManagedAgentsAlwaysAllowPolicy(),
              },
              new BetaManagedAgentsWriteToolConfigParams
              {
                  Enabled = true,
                  PermissionPolicy = new BetaManagedAgentsAutoPolicy(),
              },
              new BetaManagedAgentsWebFetchToolConfigParams
              {
                  Enabled = true,
                  AllowedDomains = ["help.example.com"],
                  PermissionPolicy = new BetaManagedAgentsAutoPolicy(),
              },
          ],
      },
      new BetaManagedAgentsCustomToolParams
      {
          Name = "lookup_order",
          Description = "Look up one order by its ID. Returns the status, the items, and the delivery date.",
          InputSchema = new()
          {
              Properties = new Dictionary<string, JsonElement>
              {
                  ["order_id"] = JsonSerializer.SerializeToElement(
                      new { type = "string", description = "The order ID from the ticket" }
                  ),
              },
              Required = ["order_id"],
          },
      },
  ];
  ```

  ```go Go
  tools := []anthropic.BetaAgentNewParamsToolUnion{{
  	OfAgentToolset20260401: &anthropic.BetaManagedAgentsAgentToolset20260401Params{
  		DefaultConfig: anthropic.BetaManagedAgentsAgentToolsetDefaultConfigParams{
  			Enabled: anthropic.Bool(false),
  			PermissionPolicy: anthropic.BetaManagedAgentsAgentToolsetDefaultConfigParamsPermissionPolicyUnion{
  				OfAlwaysAsk: &anthropic.BetaManagedAgentsAlwaysAskPolicyParam{},
  			},
  		},
  		Configs: []anthropic.BetaManagedAgentsAgentToolConfigParamsUnion{
  			{OfRead: &anthropic.BetaManagedAgentsReadToolConfigParams{
  				Enabled: anthropic.Bool(true),
  				PermissionPolicy: anthropic.BetaManagedAgentsReadToolConfigParamsPermissionPolicyUnion{
  					OfAlwaysAllow: &anthropic.BetaManagedAgentsAlwaysAllowPolicyParam{},
  				},
  			}},
  			{OfWrite: &anthropic.BetaManagedAgentsWriteToolConfigParams{
  				Enabled: anthropic.Bool(true),
  				PermissionPolicy: anthropic.BetaManagedAgentsWriteToolConfigParamsPermissionPolicyUnion{
  					OfAuto: &anthropic.BetaManagedAgentsAutoPolicyParam{},
  				},
  			}},
  			{OfWebFetch: &anthropic.BetaManagedAgentsWebFetchToolConfigParams{
  				AllowedDomains: []string{"help.example.com"},
  				Enabled:        anthropic.Bool(true),
  				PermissionPolicy: anthropic.BetaManagedAgentsWebFetchToolConfigParamsPermissionPolicyUnion{
  					OfAuto: &anthropic.BetaManagedAgentsAutoPolicyParam{},
  				},
  			}},
  		},
  	},
  }, {
  	OfCustom: &anthropic.BetaManagedAgentsCustomToolParams{
  		Name:        "lookup_order",
  		Description: "Look up one order by its ID. Returns the status, the items, and the delivery date.",
  		InputSchema: anthropic.BetaManagedAgentsCustomToolInputSchemaParam{
  			Properties: map[string]any{
  				"order_id": map[string]any{
  					"type":        "string",
  					"description": "The order ID from the ticket",
  				},
  			},
  			Required: []string{"order_id"},
  		},
  	},
  }}
  ```

  ```java Java
  import com.anthropic.core.JsonValue;
  import com.anthropic.models.beta.agents.*;
  import java.util.List;
  import java.util.Map;

  var tools = List.of(
      AgentCreateParams.Tool.ofAgentToolset20260401(
          BetaManagedAgentsAgentToolset20260401Params.builder()
              .defaultConfig(
                  BetaManagedAgentsAgentToolsetDefaultConfigParams.builder()
                      .enabled(false)
                      .permissionPolicy(BetaManagedAgentsAlwaysAskPolicy.builder().build())
                      .build()
              )
              .addConfig(
                  BetaManagedAgentsReadToolConfigParams.builder()
                      .enabled(true)
                      .permissionPolicy(BetaManagedAgentsAlwaysAllowPolicy.builder().build())
                      .build()
              )
              .addConfig(
                  BetaManagedAgentsWriteToolConfigParams.builder()
                      .enabled(true)
                      .permissionPolicy(BetaManagedAgentsAutoPolicy.builder().build())
                      .build()
              )
              .addConfig(
                  BetaManagedAgentsWebFetchToolConfigParams.builder()
                      .enabled(true)
                      .allowedDomains(List.of("help.example.com"))
                      .permissionPolicy(BetaManagedAgentsAutoPolicy.builder().build())
                      .build()
              )
              .build()
      ),
      AgentCreateParams.Tool.ofCustom(
          BetaManagedAgentsCustomToolParams.builder()
              .name("lookup_order")
              .description("Look up one order by its ID. Returns the status, the items, and the delivery date.")
              .inputSchema(
                  BetaManagedAgentsCustomToolInputSchema.builder()
                      .properties(
                          BetaManagedAgentsCustomToolInputSchema.Properties.builder()
                              .putAdditionalProperty("order_id", JsonValue.from(Map.of(
                                  "type", "string",
                                  "description", "The order ID from the ticket")))
                              .build()
                      )
                      .addRequired("order_id")
                      .build()
              )
              .build()
      )
  );
  ```

  ```php PHP
  use Anthropic\Beta\Agents\BetaManagedAgentsAgentToolset20260401Params;
  use Anthropic\Beta\Agents\BetaManagedAgentsAgentToolsetDefaultConfigParams;
  use Anthropic\Beta\Agents\BetaManagedAgentsAlwaysAllowPolicy;
  use Anthropic\Beta\Agents\BetaManagedAgentsAlwaysAskPolicy;
  use Anthropic\Beta\Agents\BetaManagedAgentsAutoPolicy;
  use Anthropic\Beta\Agents\BetaManagedAgentsCustomToolInputSchema;
  use Anthropic\Beta\Agents\BetaManagedAgentsCustomToolParams;
  use Anthropic\Beta\Agents\BetaManagedAgentsReadToolConfigParams;
  use Anthropic\Beta\Agents\BetaManagedAgentsWebFetchToolConfigParams;
  use Anthropic\Beta\Agents\BetaManagedAgentsWriteToolConfigParams;

  $tools = [
      BetaManagedAgentsAgentToolset20260401Params::with(
          defaultConfig: BetaManagedAgentsAgentToolsetDefaultConfigParams::with(
              enabled: false,
              permissionPolicy: BetaManagedAgentsAlwaysAskPolicy::with(),
          ),
          configs: [
              BetaManagedAgentsReadToolConfigParams::with(
                  enabled: true,
                  permissionPolicy: BetaManagedAgentsAlwaysAllowPolicy::with(),
              ),
              BetaManagedAgentsWriteToolConfigParams::with(
                  enabled: true,
                  permissionPolicy: BetaManagedAgentsAutoPolicy::with(),
              ),
              BetaManagedAgentsWebFetchToolConfigParams::with(
                  allowedDomains: ['help.example.com'],
                  enabled: true,
                  permissionPolicy: BetaManagedAgentsAutoPolicy::with(),
              ),
          ],
      ),
      BetaManagedAgentsCustomToolParams::with(
          name: 'lookup_order',
          description: 'Look up one order by its ID. Returns the status, the items, and the delivery date.',
          inputSchema: BetaManagedAgentsCustomToolInputSchema::with(
              properties: ['order_id' => ['type' => 'string', 'description' => 'The order ID from the ticket']],
              required: ['order_id'],
          ),
      ),
  ];
  ```

  ```ruby Ruby
  tools = [
    {
      type: "agent_toolset_20260401",
      default_config: {
        enabled: false,
        permission_policy: {type: "always_ask"}
      },
      configs: [
        {
          name: "read",
          enabled: true,
          permission_policy: {type: "always_allow"}
        },
        {
          name: "write",
          enabled: true,
          permission_policy: {type: "auto"}
        },
        {
          name: "web_fetch",
          enabled: true,
          allowed_domains: ["help.example.com"],
          permission_policy: {type: "auto"}
        }
      ]
    },
    {
      type: "custom",
      name: "lookup_order",
      description: "Look up one order by its ID. Returns the status, the items, and the delivery date.",
      input_schema: {
        type: "object",
        properties: {order_id: {type: "string", description: "The order ID from the ticket"}},
        required: ["order_id"]
      }
    }
  ]
  ```

  ```rust Rust
  use anthropic::types::beta::agents::{
      BetaManagedAgentsAgentToolParams, BetaManagedAgentsAgentToolset20260401Params,
      BetaManagedAgentsAgentToolsetDefaultConfigParams, BetaManagedAgentsCustomToolInputSchema,
      BetaManagedAgentsCustomToolParams, BetaManagedAgentsPermissionPolicy,
      BetaManagedAgentsReadToolConfigParams, BetaManagedAgentsWebFetchToolConfigParams,
      BetaManagedAgentsWriteToolConfigParams,
  };
  use serde_json::json;

  #[tokio::main]
  async fn main() -> anthropic::Result<()> {
      let defaults = BetaManagedAgentsAgentToolsetDefaultConfigParams::new()
          .enabled(false)
          .permission_policy(BetaManagedAgentsPermissionPolicy::always_ask());
      let read = BetaManagedAgentsReadToolConfigParams::new()
          .enabled(true)
          .permission_policy(BetaManagedAgentsPermissionPolicy::always_allow());
      let write = BetaManagedAgentsWriteToolConfigParams::new()
          .enabled(true)
          .permission_policy(BetaManagedAgentsPermissionPolicy::auto());
      let web_fetch = BetaManagedAgentsWebFetchToolConfigParams::new()
          .enabled(true)
          .allowed_domains(["help.example.com"])
          .permission_policy(BetaManagedAgentsPermissionPolicy::auto());
      let toolset = BetaManagedAgentsAgentToolset20260401Params::new()
          .default_config(defaults)
          .add_config(read)
          .add_config(write)
          .add_config(web_fetch);

      let schema = BetaManagedAgentsCustomToolInputSchema::try_from(json!({
          "type": "object",
          "properties": {
              "order_id": { "type": "string", "description": "The order ID from the ticket" },
          },
          "required": ["order_id"],
      }))?;
      let lookup_order = BetaManagedAgentsCustomToolParams::builder()
          .name("lookup_order")
          .description(
              "Look up one order by its ID. Returns the status, the items, and the delivery date.",
          )
          .input_schema(schema)
          .build();

      let tools: Vec<BetaManagedAgentsAgentToolParams> = vec![toolset.into(), lookup_order.into()];
      Ok(())
  }
  ```
</CodeGroup>

The sample leaves `lookup_order` on the default for custom tools, `always_allow`, because the tool only reads data and your application checks each call.

An [agent update](https://platform.claude.com/docs/en/managed-agents/agent-setup#update-semantics) replaces the whole `tools` (csharp, go: `Tools`) array, so send every entry you want to keep.
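To change one policy without dropping other entries, copy the full array, edit the copy, and send all of it. This is a minimal sketch: `with_policy` is a hypothetical helper, and it assumes your application keeps the current `tools` array in the shape of the Python sample.

```python
import copy


def with_policy(tools: list[dict], tool_name: str, policy: str) -> list[dict]:
    """Return a full copy of tools with one built-in tool's policy changed (hypothetical helper)."""
    updated = copy.deepcopy(tools)  # Keep every entry and leave the original unchanged.
    for entry in updated:
        if entry.get("type") != "agent_toolset_20260401":
            continue
        for config in entry.get("configs", []):
            if config.get("name") == tool_name:
                config["permission_policy"] = {"type": policy}
                return updated
    # Fail loudly so that a typo does not send an unchanged array.
    raise KeyError(f"no config for built-in tool {tool_name!r}")
```

For example, `with_policy(tools, "write", "always_ask")` tightens `write` and keeps `lookup_order` in the array.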

An agent update reaches only new sessions, so also check deployments, agents that list this agent, and existing sessions:

* A deployment pins an agent version, so point each deployment at the new one.
* An agent that lists this one in the [`predefined_agents` (java, php: `predefinedAgents`; csharp, go: `PredefinedAgents`) list of `subagents` (csharp, go: `Subagents`)](https://platform.claude.com/docs/en/managed-agents/multiagent-orchestration#list-the-subagents) or of `workflows` (csharp, go: `Workflows`) keeps the version it pinned. Update that agent too.
* To tighten an existing session, [update that session’s tools](https://platform.claude.com/docs/en/managed-agents/session-operations#updating-the-agent-configuration). The session must be `idle`, and the update replaces the whole `tools` (csharp, go: `Tools`) array. In a multiagent session, new `allowed_domains` (java, php: `allowedDomains`; csharp, go: `AllowedDomains`) and `blocked_domains` (java, php: `blockedDomains`; csharp, go: `BlockedDomains`) lists on the web tools of the agent the session runs also apply to every other agent in the session, starting with each agent’s next turn. The other agents’ enabled tools and permission policies do not change. To change those, update each agent, then start a new session.

Limit MCP servers and custom tools to what the agent needs, too:

* **MCP servers:** An MCP toolset enables every tool the server exposes by default. Set `default_config.enabled` (java, php: `defaultConfig.enabled`; csharp, go: `DefaultConfig.Enabled`) to `false` and enable named tools, so tools a server adds later stay off. Remove servers the agent does not use. See [MCP connector](https://platform.claude.com/docs/en/managed-agents/mcp-connector#configure-which-mcp-tools-are-available).
* **Custom tools:** Your application runs them. Validate each call’s input in your application and limit what the tool can touch.
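For an MCP server, the same pattern as the built-in toolset applies: everything off by default, then named tools on. This is a minimal sketch. The `mcp_toolset` type and `mcp_server_name` field are assumptions to confirm against the MCP connector page, and the helper, server name, and tool names are hypothetical.

```python
def locked_down_mcp_toolset(
    server: str, auto_tools: list[str], ask_tools: list[str]
) -> dict:
    """Build an MCP toolset entry that enables only the named tools (hypothetical helper)."""

    def config(name: str, policy: str) -> dict:
        return {"name": name, "enabled": True, "permission_policy": {"type": policy}}

    return {
        "type": "mcp_toolset",  # Assumption: confirm this type name.
        "mcp_server_name": server,  # Assumption: confirm this field name.
        # Tools the server adds later stay off. If you enable one without
        # its own policy, it waits for approval.
        "default_config": {"enabled": False, "permission_policy": {"type": "always_ask"}},
        "configs": [config(n, "auto") for n in auto_tools]
        + [config(n, "always_ask") for n in ask_tools],
    }


# Hypothetical server: one tool only reads, and one makes a change you cannot undo.
toolset = locked_down_mcp_toolset("tickets", ["get_ticket"], ["delete_ticket"])
```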

## Keep untrusted input away from powerful tools

Check which tools and credentials an agent holds whenever it reads untrusted input, which is text that someone outside your team can write. This section uses two terms:

* **Untrusted input:** Webpages, search results, support tickets, emails, repository files, uploads, MCP server results, custom tool results that carry outside text, and end-user messages that you relay
* **Powerful tools:** `bash`, `write`, `edit`, `web_fetch`, `web_search`, MCP tools and custom tools that write or send data, and any tool that uses a credential

Text in untrusted input can tell the agent to use a powerful tool it holds. The support agent reads tickets, so it reaches your order API only through the custom tool `lookup_order`. Your application checks that the order belongs to the ticket’s sender.
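The following is a minimal sketch of that check. The order ID format, the in-memory `ORDERS` store, and the field names are hypothetical. The important detail is that the sender comes from your own ticket record, never from the tool input the agent writes.

```python
import re

# Hypothetical order ID format, and a stand-in for your order API.
ORDER_ID = re.compile(r"ORD-[0-9]{8}")
ORDERS = {
    "ORD-00000001": {
        "customer": "ana@example.com",
        "status": "shipped",
        "items": ["lamp"],
        "delivery_date": "2026-05-01",
    },
}


def lookup_order(tool_input: dict, ticket_sender: str) -> dict:
    """Answer one lookup_order call. ticket_sender comes from your ticket system."""
    order_id = tool_input.get("order_id")
    if not isinstance(order_id, str) or not ORDER_ID.fullmatch(order_id):
        return {"error": "invalid order ID"}

    order = ORDERS.get(order_id)
    # Use one error for "missing" and "not yours" so the reply does not reveal which IDs exist.
    if order is None or order["customer"] != ticket_sender:
        return {"error": "order not found"}

    # Return only the fields the tool description promises.
    return {key: order[key] for key in ("status", "items", "delivery_date")}
```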

| Input the agent reads | Power it also has | Do this |
| ----- | ----- | ----- |
| Tickets, emails, or uploads | `bash` with a credential | Replace `bash` with a custom tool that does one thing. If the agent must keep `bash`, approve each call with `always_ask` |
| Webpages or search results | Writing files or changing records | Turn off the web tools, or limit them to sites you operate or trust |
| MCP results or repository files | MCP tools that write | Use `always_ask` on an MCP tool that writes if you cannot undo its changes, or if text in a tool result alone should not make the tool run. Enable only the tools the agent needs |
| A mounted GitHub repository | Any tool | Mount only repositories you trust. An agent with `read` loads skills from the repository’s `.claude/skills` directory as agent instructions, with no review step. See [Load skills from a GitHub repository](https://platform.claude.com/docs/en/managed-agents/skills#load-skills-from-a-github-repository) |
| Any untrusted input | Writing to a [memory store](https://platform.claude.com/docs/en/managed-agents/memory#attach-a-memory-store-to-a-session) | Attach the store as `read_only` unless the agent must write. The default is `read_write`, and later sessions read saved text as trusted memory |

In a cloud environment, reading a file with `read` can also load `CLAUDE.md` and `AGENTS.md` files as instructions. They load from the file’s directory and its parent directories, up to the sandbox’s working directory. Files they reference with `@` and a path, such as `@docs/setup.md`, also load, up to five references deep. A reference can point anywhere in the sandbox, for example `@/etc/hosts`. No setting turns this off except disabling `read`, so treat a repository, package, or archive that someone outside your team can write as untrusted input.

When an agent must read untrusted input and also act, this guide recommends one of three designs:

* **Split reading from acting.** In one multiagent session, a [lead agent](https://platform.claude.com/docs/en/managed-agents/multiagent-orchestration#list-the-subagents) gives tasks to a fetcher, which reads the web, and a writer, which changes files or records.
* **Give the agent one narrow custom tool.** Your application runs the tool, checks its input, and holds the credential. The support agent uses this design, not the split. See [Answer tool calls that pause the session](https://platform.claude.com/docs/en/managed-agents/events-and-streaming#answer-tool-calls-that-pause-the-session).
* **Require a person’s approval.** Use `always_ask` on the powerful tool so a person approves each call.

The split uses three agents:

| Agent | Reads | Holds | Passes on |
| ----- | ----- | ----- | ----- |
| Lead (the agent that the session runs) | Your message, and what the other agents send back | No built-in tools. The `predefined_agents` (java, php: `predefinedAgents`; csharp, go: `PredefinedAgents`) list of its `subagents` (csharp, go: `Subagents`) names the fetcher and the writer | A task to each agent |
| Fetcher | Webpages and search results | `web_fetch` and `web_search` only, each with `allowed_domains` (java, php: `allowedDomains`; csharp, go: `AllowedDomains`) | Short results, in a format you ask for in its system prompt |
| Writer | The task from the lead | The tools that write files, run commands, or change records, on `auto` or `always_ask`. No web tools | Its result |

The fetcher builds its results from untrusted pages, and the lead can pass their text on to the writer. Keep `auto` or `always_ask` on the writer’s tools. The fetcher can still send some of what it reads to the sites on its `web_fetch` list, and to the search provider in its queries.
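The following is a minimal sketch of the `tools` arrays for the fetcher and the writer, in the same shape as the support agent’s toolset. The helper and the domain list are placeholders to adapt. It sets `always_ask` on `web_search`; use `always_allow` there if the agent handles no data you would not want sent in a search query. It leaves out the lead’s `subagents` setting.

```python
def toolset(configs: list[dict]) -> list[dict]:
    """Wrap configs in a toolset where every other built-in tool is off (hypothetical helper)."""
    return [
        {
            "type": "agent_toolset_20260401",
            "default_config": {"enabled": False, "permission_policy": {"type": "always_ask"}},
            "configs": configs,
        }
    ]


TRUSTED_SITES = ["help.example.com"]  # Assumption: sites you operate or trust.

# The fetcher reads the web and holds nothing that writes.
fetcher_tools = toolset(
    [
        {
            "name": name,
            "enabled": True,
            "allowed_domains": TRUSTED_SITES,
            "permission_policy": {"type": policy},
        }
        for name, policy in (("web_fetch", "auto"), ("web_search", "always_ask"))
    ]
)

# The writer changes files and runs commands, and holds no web tools.
writer_tools = toolset(
    [
        {"name": "write", "enabled": True, "permission_policy": {"type": "auto"}},
        {"name": "edit", "enabled": True, "permission_policy": {"type": "auto"}},
        {"name": "bash", "enabled": True, "permission_policy": {"type": "always_ask"}},
    ]
)
```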

Agents in one multiagent session [share the sandbox](https://platform.claude.com/docs/en/managed-agents/multiagent-orchestration#how-it-works), its files, and the vault credentials, so this split separates only their tools and conversations. For a stronger split, use two sessions with separate environments and vaults. Have your application pass only fixed fields, such as an order ID, between the two sessions.
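The following is a minimal sketch of that handoff, assuming the first session replies with a JSON object. The field names, the order ID format, and the action list are hypothetical. Free text from the first session never reaches the second one.

```python
import json
import re

# Hypothetical fixed fields that the second session accepts.
ORDER_ID = re.compile(r"ORD-[0-9]{8}")
ACTIONS = {"resend_receipt", "escalate"}


def handoff(raw_reply: str) -> dict[str, str]:
    """Reduce the reading session's reply to validated fields, or raise ValueError."""
    data = json.loads(raw_reply)  # json.JSONDecodeError is a subclass of ValueError.
    if not isinstance(data, dict):
        raise ValueError("expected a JSON object")

    order_id, action = data.get("order_id"), data.get("action")
    if not isinstance(order_id, str) or not ORDER_ID.fullmatch(order_id):
        raise ValueError("invalid order_id")
    if not isinstance(action, str) or action not in ACTIONS:
        raise ValueError("invalid action")

    # Build a new object so that any extra keys are dropped.
    return {"order_id": order_id, "action": action}
```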

## Set limits and a way to stop

Set a budget when you create each session, and decide in advance how you stop an agent.

| Control | What it does |
| ----- | ----- |
| Session budget | A cap on spend at public list prices. At the cap, the session and each [thread](https://platform.claude.com/docs/en/managed-agents/session-threads) pause. Requests in progress can complete and their tool calls still run, so spend can pass the cap. See [When a session reaches its budget](https://platform.claude.com/docs/en/managed-agents/budgets#when-a-session-reaches-its-budget) |
| Deployment budget | The same cap, applied to each session a deployment starts |
| [`user.interrupt` event](https://platform.claude.com/docs/en/managed-agents/events-and-streaming#interrupt-the-agent) | Stops the model response immediately. A running tool call can complete first. The session goes `idle`, unless a workflow run keeps it `running`, and resumes on your next message. An interrupt does not end workflow runs |
| Archive or delete a session | Archiving keeps the history and blocks new events. Deleting is permanent. It deletes the record, events, and sandbox |
| Pause or archive a deployment | Pausing stops new scheduled runs but still allows manual runs. Archiving ends the schedule permanently. Sessions already running keep running |
| Archive or delete a vault or credential | Removes the secret from running sessions without a restart, but allow for a delay before it takes effect. The sessions keep running, so interrupt them too. A token the agent already fetched with the secret stays in the sandbox |

To stop a running agent, follow these steps:

1. Send `user.interrupt` by itself.
2. For a scheduled agent, also pause the deployment so that no new scheduled run starts. To end the schedule permanently, archive the deployment.
3. If a key might be exposed, rotate it at the service that issued it.
4. If the agent has open workflow runs, also send a `user.message` that asks it to stop them, because an interrupt does not end them. See [Interrupt a session with runs open](https://platform.claude.com/docs/en/managed-agents/workflow-runs#interrupt-a-session-with-runs-open) for the tool calls to cancel first.
5. Wait for the session to go `idle`. A running session cannot be archived or deleted.
6. Archive the session to keep its history. Delete it when you no longer need the history.

An interrupt does not undo what the agent already did or sent. Archiving an agent does not stop its running sessions.
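The stop steps can be scripted ahead of time so they are ready when you need them. This is a minimal sketch: `Control` and its methods are a hypothetical wrapper you write around your API client, not SDK calls, and the timeouts are example values. It leaves out key rotation (step 3) and the tool calls to cancel in step 4.

```python
import time
from typing import Optional, Protocol


class Control(Protocol):
    """Hypothetical wrapper around your API client."""

    def interrupt(self, session_id: str) -> None: ...
    def pause_deployment(self, deployment_id: str) -> None: ...
    def has_open_runs(self, session_id: str) -> bool: ...
    def send_message(self, session_id: str, text: str) -> None: ...
    def status(self, session_id: str) -> str: ...
    def archive_session(self, session_id: str) -> None: ...


def stop_agent(
    control: Control,
    session_id: str,
    deployment_id: Optional[str] = None,
    timeout_s: float = 300.0,  # Assumption: example value.
    poll_s: float = 5.0,  # Assumption: example value.
) -> None:
    control.interrupt(session_id)  # Step 1: send user.interrupt by itself.
    if deployment_id is not None:
        control.pause_deployment(deployment_id)  # Step 2: no new scheduled runs.
    if control.has_open_runs(session_id):
        # Step 4: an interrupt does not end workflow runs.
        control.send_message(session_id, "Stop all open workflow runs.")

    # Step 5: a running session cannot be archived, so wait for idle.
    deadline = time.monotonic() + timeout_s
    while control.status(session_id) != "idle":
        if time.monotonic() >= deadline:
            raise TimeoutError(f"session {session_id} did not go idle")
        time.sleep(poll_s)

    control.archive_session(session_id)  # Step 6: keep the history.
```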

A budget’s `max_list_cost.amount` (java, php: `maxListCost.amount`; csharp, go: `MaxListCost.Amount`) is a whole number of US cents written as a string, so `"125"` means $1.25 USD. See [Set a budget at session creation](https://platform.claude.com/docs/en/managed-agents/budgets#set-a-budget-at-session-creation).
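The following is a minimal sketch of the conversion from dollars. The helper is hypothetical, and it rejects zero or negative amounts because `amount` must be greater than zero. It uses `Decimal` because binary floating point can lose a cent: in Python, `int(1.15 * 100)` is `114`.

```python
from decimal import Decimal


def to_amount(dollars: str) -> str:
    """Convert a US dollar string to whole cents written as a string (hypothetical helper)."""
    cents = Decimal(dollars) * 100
    # Reject fractions of a cent. The amount must also be greater than zero.
    if cents <= 0 or cents != cents.to_integral_value():
        raise ValueError(f"not a positive whole number of cents: {dollars}")
    return str(int(cents))


print(to_amount("1.25"))  # 125
```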

You cannot add a budget to a session created without one. To change or remove a cap, see [Resume a session at its budget](https://platform.claude.com/docs/en/managed-agents/budgets#resume-a-session-at-its-budget). After you remove a session’s cap, you cannot set a new one.

A budget caps spending, but it does not limit what the agent does before the cap. To keep workloads with different trust levels apart, use separate [workspaces](https://platform.claude.com/docs/en/manage-claude/workspaces). Limit each workload to one workspace. Where you can, use a [Workload Identity Federation](https://platform.claude.com/docs/en/manage-claude/workload-identity-federation) rule enabled only in that workspace. Otherwise, use an API key scoped to it. A workload with access to several workspaces can act in any of them.

See [Session budgets](https://platform.claude.com/docs/en/managed-agents/budgets), [Session operations](https://platform.claude.com/docs/en/managed-agents/session-operations#archiving-a-session), and [Scheduled deployments](https://platform.claude.com/docs/en/managed-agents/scheduled-deployments#managing-deployment-lifecycle).

## Limit the IP addresses your requests can come from

Consider [IP allowlisting](https://platform.claude.com/docs/en/manage-claude/ip-allowlist), which is in beta, if your organization’s requests come from fixed public IP addresses that you control. With it on, [covered endpoints](https://platform.claude.com/docs/en/manage-claude/ip-allowlist#where-the-allowlist-applies), including those for agents, sessions, and vaults, reject requests from unlisted addresses. On the covered Managed Agents endpoints, that includes requests with an API key or with an access token from [Workload Identity Federation](https://platform.claude.com/docs/en/manage-claude/workload-identity-federation). This makes a leaked key or token much harder to use on those endpoints.

The allowlist applies to your entire organization, so an address left off the list loses access to the covered endpoints and the Claude Console. To [avoid a lockout](https://platform.claude.com/docs/en/manage-claude/ip-allowlist#avoid-locking-yourself-out), follow these steps:

1. Collect the public IPv4 and IPv6 addresses or ranges that traffic leaves from, for every network your organization uses. Home and mobile addresses can change without notice.
2. Have an organization admin [add all of them before saving the allowlist](https://platform.claude.com/docs/en/manage-claude/ip-allowlist#turn-on-the-allowlist).

In step 1, these addresses are easy to miss:

| Add the addresses of | If they are left out |
| ----- | ----- |
| Servers that send tool results or approvals | Sessions that wait for them stay paused |
| [Self-hosted sandbox](https://platform.claude.com/docs/en/managed-agents/self-hosted-sandboxes) workers, and the sandboxes they launch | Sessions can [stay queued](https://platform.claude.com/docs/en/managed-agents/self-hosted-sandboxes-operations#a-session-stays-queued) or stop making progress |
| People and scripts that [stop an agent](https://platform.claude.com/docs/en/managed-agents/secure-deployment#set-limits-and-a-way-to-stop) | They cannot interrupt a session, so it keeps running |
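
To catch these gaps before the allowlist is saved, you can compare the planned list with the public addresses that each group uses. The following is a minimal sketch that assumes you have already recorded those addresses and write ranges in CIDR notation. The `find_uncovered` function and the group names are hypothetical, and the addresses come from ranges reserved for documentation.

```python
import ipaddress


# Hypothetical helper: reports, per group, the addresses the allowlist omits.
def find_uncovered(
    allowlist: list[str], sources: dict[str, list[str]]
) -> dict[str, list[str]]:
    networks = [ipaddress.ip_network(entry) for entry in allowlist]
    uncovered = {}
    for group, addresses in sources.items():
        # An IPv4 address never matches an IPv6 range, and the reverse.
        missing = [
            address
            for address in addresses
            if not any(ipaddress.ip_address(address) in net for net in networks)
        ]
        if missing:
            uncovered[group] = missing
    return uncovered


# Placeholder values from documentation-only ranges.
planned = ["203.0.113.0/24", "2001:db8:1::/48"]
sources = {
    "tool result servers": ["203.0.113.10"],
    "self-hosted workers": ["203.0.113.20", "198.51.100.7"],
    "stop scripts": ["2001:db8:2::5"],
}

for group, addresses in find_uncovered(planned, sources).items():
    print(f"{group}: {', '.join(addresses)}")
# self-hosted workers: 198.51.100.7
# stop scripts: 2001:db8:2::5
```

An empty result shows only that the addresses you recorded are covered. It cannot detect a network you never recorded.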

Keep these points in mind:

* **Agents:** The allowlist covers your requests, not the agents themselves. A session in a cloud environment has no address to add, even when a scheduled deployment starts it. You still need to [limit the network](https://platform.claude.com/docs/en/managed-agents/secure-deployment#limit-the-network).
* **Keys in a sandbox:** Do not rely on the allowlist to contain an agent that holds a Claude API key or Claude API access token. [Keep both away from the agent](https://platform.claude.com/docs/en/managed-agents/secure-deployment#keep-credentials-in-vaults), even in a vault.
* **Platforms:** For Managed Agents, IP allowlisting works only on the [first-party Claude API](https://platform.claude.com/docs/en/api/overview#claude-api-vs-cloud-platforms).

See [IP allowlisting limitations](https://platform.claude.com/docs/en/manage-claude/ip-allowlist#limitations).

## Access through Google Cloud IAM

On [Claude Models on Google Cloud (Anthropic managed)](https://platform.claude.com/docs/en/build-with-claude/claude-models-on-google-cloud/anthropic-managed#claude-managed-agents), Google Cloud IAM controls access. Keep these two points in mind:

* **Separating workloads:** An IAM role applies to every workspace in the Google Cloud project. Keep vaults and workloads with different trust levels in separate Google Cloud projects. See [Access on cloud platforms](https://platform.claude.com/docs/en/manage-claude/workspaces#access-on-cloud-platforms).
* **Stopping an agent:** Revoking Google Cloud access does not stop a running session or a scheduled deployment. To stop them, follow the steps in [Set limits and a way to stop](https://platform.claude.com/docs/en/managed-agents/secure-deployment#set-limits-and-a-way-to-stop).
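
Because a role applies to every workspace in its project, the project is the boundary to review. The following minimal sketch models that rule against an inventory you keep yourself. The `Workspace` type, both functions, the trust labels, and the project and workspace names are hypothetical, and the script calls neither Google Cloud nor the Claude API.

```python
from collections import defaultdict
from typing import NamedTuple


# Hypothetical inventory record; not a Google Cloud or Claude API object.
class Workspace(NamedTuple):
    name: str
    project: str  # Google Cloud project that contains the workspace
    trust: str  # Your own label for the trust level of its workloads


def reachable_workspaces(
    projects_with_role: set[str], workspaces: list[Workspace]
) -> set[str]:
    # A role in a project applies to every workspace in that project.
    return {ws.name for ws in workspaces if ws.project in projects_with_role}


def mixed_trust_projects(workspaces: list[Workspace]) -> list[str]:
    # Projects that hold more than one trust level are candidates to split.
    levels: dict[str, set[str]] = defaultdict(set)
    for ws in workspaces:
        levels[ws.project].add(ws.trust)
    return sorted(project for project, trust in levels.items() if len(trust) > 1)


# Hypothetical example data.
workspaces = [
    Workspace("ws-support", "project-shared", "untrusted-input"),
    Workspace("ws-billing", "project-shared", "internal"),
    Workspace("ws-research", "project-research", "internal"),
]

print(sorted(reachable_workspaces({"project-shared"}, workspaces)))
# ['ws-billing', 'ws-support']
print(mixed_trust_projects(workspaces))
# ['project-shared']
```

In this example, a role granted for `ws-support` also reaches `ws-billing`, because both workspaces are in the same project.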

## Next steps

<CardGroup cols={2}>
  <Card title="Cloud environment setup" icon="cloud" href="https://platform.claude.com/docs/en/managed-agents/environments">
    Networking modes, allowed hosts, and package managers.
  </Card>

  <Card title="Permission policies" icon="check" href="https://platform.claude.com/docs/en/managed-agents/permission-policies">
    Approval policies and confirmation requests.
  </Card>

  <Card title="Authenticate with vaults" icon="lock" href="https://platform.claude.com/docs/en/managed-agents/vaults">
    Credential types, injection locations, and rotation.
  </Card>

  <Card title="Session budgets" icon="coins" href="https://platform.claude.com/docs/en/managed-agents/budgets">
    Caps, resuming at a budget, and budgets on deployments.
  </Card>
</CardGroup>