---
title: Reference
url: https://platform.claude.com/docs/en/managed-agents/reference
description: Event types, self-hosted worker CLI flags, supported MCP server types, rate limits, and branding guidelines for Claude Managed Agents.
featureMetadata:
  topic:
    title: Managed Agents
    url: https://platform.claude.com/docs/en/managed-agents/overview
  status: beta
  betaHeader: managed-agents-2026-04-01
  zdr:
    eligibility: not-eligible
    note: Not eligible for ZDR, except for self-hosted Managed Agents under Legacy ZDR. Sessions are stateful resources; transcripts persist until you delete them.
  supportedModels:
    - claude-fable-5-2
    - claude-mythos-5-2
    - claude-fable-5-1
    - claude-mythos-5-1
    - claude-fable-5
    - claude-mythos-5
    - claude-mythos-preview
    - claude-opus-5-6
    - claude-opus-5-5
    - claude-opus-5
    - claude-sonnet-5-6
    - claude-sonnet-5-5
    - claude-sonnet-5
    - claude-haiku-5-5
    - claude-haiku-4-5-20251001
    - claude-opus-4-8
    - claude-opus-4-7
    - claude-opus-4-6
    - claude-sonnet-4-6
    - claude-opus-4-5-20251101
  supportedPlatforms:
    Claude API: beta
    Amazon Bedrock: beta
    Claude Platform on AWS: beta
    Claude Models on Google Cloud (Anthropic managed): beta
---

This page collects reference material for Claude Managed Agents. For task-oriented guides, follow the links in each section. For the operations on the session resource, see [Session operations](https://platform.claude.com/docs/en/managed-agents/session-operations).

## Event types

Persisted event type strings follow a `{domain}.{action}` naming convention; the stream-only event deltas (see the **Event deltas** tab) are the exception. See [Session event stream](https://platform.claude.com/docs/en/managed-agents/events-and-streaming) for sending, streaming, and listing events. [Subscribe to webhooks](https://platform.claude.com/docs/en/managed-agents/webhooks#supported-event-types) lists webhook event types separately, and some of their names differ from the stream’s (for example, `session.status_idled` rather than `session.status_idle`).
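
If you route events by domain, the naming convention lets you split the type string once and treat the two delta types as a special case. This is a minimal sketch; `split_event_type` is a hypothetical helper, not part of any SDK.

```python
from typing import Optional, Tuple

# The stream-only delta types do not follow the {domain}.{action} convention.
STREAM_ONLY_TYPES = {"event_start", "event_delta"}


def split_event_type(event_type: str) -> Optional[Tuple[str, str]]:
    """Hypothetical helper: return (domain, action), or None for an event delta."""
    if event_type in STREAM_ONLY_TYPES:
        return None
    # Split on the first dot only; both halves can contain underscores.
    domain, dot, action = event_type.partition(".")
    if not (domain and dot and action):
        raise ValueError(f"unexpected event type: {event_type!r}")
    return domain, action


print(split_event_type("workflow_run.phase_started"))  # ('workflow_run', 'phase_started')
print(split_event_type("event_delta"))  # None
```

Webhook names such as `session.status_idled` split the same way, but their actions can differ, so keep separate handler tables for stream events and webhooks.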

<Tabs>
  <Tab title="User events">
    | Type | Description |
    | ----- | ----- |
    | `user.message` | A user message with text, image, or document content. |
    | `user.interrupt` | Stop the agent while it runs. This does not end any [workflow run](https://platform.claude.com/docs/en/managed-agents/workflow-runs#interrupt-a-session-with-runs-open). |
    | `user.custom_tool_result` | Response to a custom tool call from the agent. |
    | `user.tool_confirmation` | Approve or deny an agent, MCP, or custom tool call when a permission policy requires confirmation. |
    | `user.define_outcome` | Define an [outcome](https://platform.claude.com/docs/en/managed-agents/define-outcomes) for the agent to work toward. |
    | `user.tool_result` | Result of an `agent_toolset` call. Applies only to sessions with `self_hosted` [environments](https://platform.claude.com/docs/en/managed-agents/self-hosted-sandboxes), where your integration is responsible for providing these results. The SDK helpers and CLI do this automatically. |
  </Tab>

  <Tab title="Agent events">
    | Type | Description |
    | ----- | ----- |
    | `agent.message` | Agent response content blocks. |
    | `agent.thinking` | Signals that the agent is making progress through extended thinking. Does not carry the thinking content. |
    | `agent.tool_use` | Agent calls a prebuilt agent tool (bash, file operations, and so on). Carries `evaluated_permission` (java, php: `evaluatedPermission`; csharp, go: `EvaluatedPermission`) and, usually, `evaluation` (csharp, go: `Evaluation`). See [how each call was evaluated](https://platform.claude.com/docs/en/managed-agents/permission-policies#see-how-each-call-was-evaluated). |
    | `agent.tool_result` | Result of running a prebuilt agent tool. |
    | `agent.mcp_tool_use` | Agent calls an MCP server tool. Carries `evaluated_permission` (java, php: `evaluatedPermission`; csharp, go: `EvaluatedPermission`) and, usually, `evaluation` (csharp, go: `Evaluation`). See [how each call was evaluated](https://platform.claude.com/docs/en/managed-agents/permission-policies#see-how-each-call-was-evaluated). |
    | `agent.mcp_tool_result` | Result of running an MCP tool. |
    | `agent.custom_tool_use` | Agent calls one of your custom tools. If the call is allowed, respond with a `user.custom_tool_result` event. |
    | `agent.thread_context_compacted` | Conversation history was compacted to fit the context window. |
    | `agent.thread_message_received` | In a [multiagent](https://platform.claude.com/docs/en/managed-agents/multiagent-orchestration) session, a message from another thread arrived on the thread whose stream carries this event. On the primary thread, an agent sent a report or question to the agent that the session runs. |
    | `agent.thread_message_sent` | In a [multiagent](https://platform.claude.com/docs/en/managed-agents/multiagent-orchestration) session, the thread whose stream carries this event sent a message to another thread. On the primary thread, the agent that the session runs sent a task or follow-up message to another agent. |

    Message content in these events can include a `redacted` content block, `{"type": "redacted"}`: a placeholder for content withheld by Anthropic model policy. The block carries no other fields. Redacted blocks appear only in content the platform emits. If a user event includes one, the API rejects it with a 400 error.
  </Tab>

  <Tab title="Session events">
    | Type | Description |
    | ----- | ----- |
    | `session.status_running` | Agent is actively processing. |
    | `session.status_idle` | Agent finished its current task and is waiting for input. Includes a `stop_reason` (java, php: `stopReason`; csharp, go: `StopReason`) indicating why the agent stopped. |
    | `session.status_rescheduled` | A transient error occurred and the session is retrying automatically. |
    | `session.status_terminated` | Session ended, either because of an unrecoverable error or because it was archived. |
    | `session.deleted` | Session was deleted. Ends any active event stream. The session emits no further events. |
    | `session.updated` | A session update request changed at least one field. Includes only the fields that changed. Updates apply on the next turn. |
    | `session.error` | An error occurred during processing. Includes a typed `error` (csharp, go: `Error`) object with a `retry_status` (java, php: `retryStatus`; csharp, go: `RetryStatus`). |
    | `session.usage` | Snapshot of the session’s cumulative usage and tracked list cost. Carries the session’s usage totals and, if the session has one, its [budget](https://platform.claude.com/docs/en/managed-agents/budgets). |
    | `session.thread_created` | A [multiagent](https://platform.claude.com/docs/en/managed-agents/multiagent-orchestration) thread was created. Includes `workflow_run_id` (java: `workflowRunId`; php: `workflowRunID`; csharp, go: `WorkflowRunID`), which is the run’s ID for a [workflow run’s thread](https://platform.claude.com/docs/en/managed-agents/workflow-runs#a-runs-threads) and `null` (python: `None`; ruby: `nil`; java: `Optional.empty()`; go: `""`) for any other thread. |
    | `session.thread_status_running` | A session thread began executing. Every session emits this for its primary thread; in [multiagent](https://platform.claude.com/docs/en/managed-agents/multiagent-orchestration) sessions, child-thread transitions are also cross-posted to the primary stream. |
    | `session.thread_status_idle` | A session thread finished its turn and is awaiting input. Includes `stop_reason` (java, php: `stopReason`; csharp, go: `StopReason`). |
    | `session.thread_status_rescheduled` | A session thread hit a transient error and is retrying automatically. |
    | `session.thread_status_terminated` | A session thread terminated and accepts no further input, for example because it was archived or hit an unrecoverable error. An advisor thread also terminates when its consultation ends. The server archives a workflow run’s threads itself. |

    In a session whose agent has [dynamic workflows](https://platform.claude.com/docs/en/managed-agents/multiagent-orchestration#dynamic-workflows) turned on, these `workflow_run.*` events arrive on the session’s stream:

    | Type | Description |
    | ----- | ----- |
    | `workflow_run.created` | A workflow run was created. Includes `workflow_run_id` (java: `workflowRunId`; php: `workflowRunID`; csharp, go: `WorkflowRunID`), the run’s `name` (csharp, go: `Name`) and `description` (csharp, go: `Description`), and `phases` (csharp, go: `Phases`), the phases declared for the run. A status event normally follows, but it might not after an interrupt. |
    | `workflow_run.status_running` | A workflow run is running. Sent when the run starts, which can be a while after `workflow_run.created`, and again when it resumes after a pause at the budget. A resume after an interrupt might not send it. A run that is idle from the start might get `workflow_run.status_idle` first. Includes `workflow_run_id` (java: `workflowRunId`; php: `workflowRunID`; csharp, go: `WorkflowRunID`). |
    | `workflow_run.status_idle` | A workflow run went idle: it was paused, for example at the session’s budget. A pause after an interrupt might not send it. Includes `workflow_run_id` (java: `workflowRunId`; php: `workflowRunID`; csharp, go: `WorkflowRunID`). |
    | `workflow_run.status_ended` | A workflow run ended. Includes `workflow_run_id` (java: `workflowRunId`; php: `workflowRunID`; csharp, go: `WorkflowRunID`) and `result` (csharp, go: `Result`), whose `type` (csharp, go: `Type`) says how the run ended. |
    | `workflow_run.error` | A workflow run hit an error, or the server refused to start one. A run that ends in error gets this event, with the same error, before its `workflow_run.status_ended`. Includes `error` (csharp, go: `Error`) and `workflow_run_id` (java: `workflowRunId`; php: `workflowRunID`; csharp, go: `WorkflowRunID`), which is `null` (python: `None`; ruby: `nil`; java: `Optional.empty()`; go: `""`) when no run was created. |
    | `workflow_run.phase_started` | A workflow run entered one of its phases. Includes `workflow_run_id` (java: `workflowRunId`; php: `workflowRunID`; csharp, go: `WorkflowRunID`) and `workflow_run_phase_id` (java: `workflowRunPhaseId`; php: `workflowRunPhaseID`; csharp, go: `WorkflowRunPhaseID`). |
    | `workflow_run.phase_ended` | A workflow run left a phase. Includes `workflow_run_id` (java: `workflowRunId`; php: `workflowRunID`; csharp, go: `WorkflowRunID`), `workflow_run_phase_id` (java: `workflowRunPhaseId`; php: `workflowRunPhaseID`; csharp, go: `WorkflowRunPhaseID`), and `phase_started_id` (java: `phaseStartedId`; php: `phaseStartedID`; csharp, go: `PhaseStartedID`). |
  </Tab>

  <Tab title="Span events">
    Span events are observability markers that wrap activity for timing and usage tracking.

    | Type | Description |
    | ----- | ----- |
    | `span.model_request_start` | A model inference call has started. |
    | `span.model_request_end` | A model inference call has completed. Includes `model_usage` (java, php: `modelUsage`; csharp, go: `ModelUsage`) with token counts. |
    | `span.outcome_evaluation_start` | [Outcome](https://platform.claude.com/docs/en/managed-agents/define-outcomes) evaluation has started. |
    | `span.outcome_evaluation_ongoing` | Heartbeat during an ongoing [outcome](https://platform.claude.com/docs/en/managed-agents/define-outcomes) evaluation. |
    | `span.outcome_evaluation_end` | An [outcome](https://platform.claude.com/docs/en/managed-agents/define-outcomes) evaluation cycle has completed. A `needs_revision` result means another cycle follows; `satisfied`, `max_iterations_reached`, `failed`, and `interrupted` are terminal. |
  </Tab>

  <Tab title="System events">
    | Type | Description |
    | ----- | ----- |
    | `system.message` | Append privileged system-level context that applies to the accompanying turn and all subsequent turns. For the models that accept it, see [Supported models](https://platform.claude.com/docs/en/managed-agents/events-and-streaming#supported-models). On an unsupported primary model, the API rejects the event with `model_does_not_support_mid_conversation_system`. |
  </Tab>

  <Tab title="Event deltas">
    Event deltas are stream-only preview events. The server emits them on stream connections (session-level or per-thread) that opt in with the `event_deltas` (curl: `event_deltas[]`; cli: `--event-delta`; java, php: `eventDeltas`; csharp, go: `EventDeltas`) parameter. The server never persists them to the session’s event history. See [Preview responses with event deltas](https://platform.claude.com/docs/en/managed-agents/event-deltas) for opting in, accumulating, and reconciling them.

    | Type | Description |
    | ----- | ----- |
    | `event_start` | A previewed event has started generating. Carries the upcoming event’s `type` (csharp, go: `Type`) and `id` (csharp, go: `ID`). Stream-only and never persisted. |
    | `event_delta` | Incremental content for a previewed event, identified by `event_id` (java: `eventId`; php: `eventID`; csharp, go: `EventID`). Stream-only and never persisted. |
  </Tab>
</Tabs>
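
Because the API rejects user events that contain a `redacted` block (see the **Agent events** tab), code that copies agent output into a new `user.message` needs to drop those blocks first. This minimal sketch assumes that events are plain dictionaries, that a `user.message` holds its blocks in a `content` list, and that text blocks have a `text` field. `build_user_message` is a hypothetical helper.

```python
from typing import Any, Dict, List

Block = Dict[str, Any]


def build_user_message(blocks: List[Block]) -> Dict[str, Any]:
    """Hypothetical helper: reuse agent content blocks in a user.message event."""
    # A redacted block in a user event causes a 400 error, so filter it out.
    content = [block for block in blocks if block.get("type") != "redacted"]
    if not content:
        raise ValueError("no content left to send after removing redacted blocks")
    # Assumption: the blocks go in a `content` list.
    return {"type": "user.message", "content": content}


# Assumption: text blocks carry a `text` field.
agent_blocks = [{"type": "text", "text": "Summary so far"}, {"type": "redacted"}]
message = build_user_message(agent_blocks)
```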
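
The `workflow_run.*` events in the **Session events** tab can skip status transitions after an interrupt, and `workflow_run.error` can arrive without a run ID. A tracker should therefore accept events in any order instead of enforcing a strict sequence. This sketch assumes that events are plain dictionaries with the listed fields at the top level. `RunState` and `RunTracker` are hypothetical names, and the ID and result values in the usage lines are placeholders.

```python
from dataclasses import dataclass, field
from typing import Any, Dict, List, Optional, Set


@dataclass
class RunState:
    """Hypothetical record of the last known state of one workflow run."""
    status: str = "created"
    open_phases: Set[str] = field(default_factory=set)
    error: Optional[Any] = None
    result_type: Optional[str] = None


class RunTracker:
    """Hypothetical tracker that folds workflow_run.* events into per-run state."""

    def __init__(self) -> None:
        self.runs: Dict[str, RunState] = {}
        self.refused_starts: List[Any] = []

    def feed(self, event: Dict[str, Any]) -> None:
        domain, _, action = event["type"].partition(".")
        if domain != "workflow_run":
            return
        # Assumption: the listed fields sit at the top level of the event.
        run_id = event.get("workflow_run_id")
        if action == "error" and run_id is None:
            # No run was created, so there is no state to update.
            self.refused_starts.append(event["error"])
            return
        # setdefault tolerates events whose predecessors were never seen.
        run = self.runs.setdefault(run_id, RunState())
        if action.startswith("status_"):
            run.status = action[len("status_"):]
            if run.status == "ended":
                run.result_type = event["result"]["type"]
        elif action == "phase_started":
            run.open_phases.add(event["workflow_run_phase_id"])
        elif action == "phase_ended":
            run.open_phases.discard(event["workflow_run_phase_id"])
        elif action == "error":
            run.error = event["error"]


# Placeholder IDs and result type, for illustration only.
tracker = RunTracker()
tracker.feed({"type": "workflow_run.created", "workflow_run_id": "run-a"})
tracker.feed({"type": "workflow_run.status_idle", "workflow_run_id": "run-a"})
tracker.feed({"type": "workflow_run.status_ended", "workflow_run_id": "run-a",
              "result": {"type": "example-result"}})
```

Because `running` and `idle` events can be skipped, treat those two values as the last reported status rather than the current one.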
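
The events in the **Event deltas** tab are previews, so a client typically buffers them by event ID and discards the buffer when the persisted event with that ID arrives. This is a minimal sketch for text content. The `event_id` field comes from the table; the nested `event` object on `event_start` and the `delta.content.text` field on `event_delta` come from [Preview responses with event deltas](https://platform.claude.com/docs/en/managed-agents/event-deltas). The `PreviewBuffer` class is for illustration.

```python
from typing import Any, Dict, List


class PreviewBuffer:
    """Hypothetical buffer that keeps previews apart from persisted events."""

    def __init__(self) -> None:
        self.previews: Dict[str, str] = {}       # event ID -> text received so far
        self.history: List[Dict[str, Any]] = []  # persisted events only

    def feed(self, event: Dict[str, Any]) -> None:
        kind = event["type"]
        if kind == "event_start":
            # The upcoming event's type and id are nested under `event`.
            self.previews[event["event"]["id"]] = ""
        elif kind == "event_delta":
            # Incremental text arrives as `delta.content.text`.
            event_id = event["event_id"]
            self.previews[event_id] = self.previews.get(event_id, "") + event["delta"]["content"]["text"]
        else:
            # The persisted event replaces its preview, if there was one.
            self.previews.pop(event.get("id"), None)
            self.history.append(event)


buffer = PreviewBuffer()
buffer.feed({"type": "event_start", "event": {"type": "agent.message", "id": "e1"}})
buffer.feed({"type": "event_delta", "event_id": "e1", "delta": {"type": "content_delta", "index": 0, "content": {"type": "text", "text": "Hel"}}})
buffer.feed({"type": "event_delta", "event_id": "e1", "delta": {"type": "content_delta", "index": 0, "content": {"type": "text", "text": "lo"}}})
print(buffer.previews["e1"])  # Hello
```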

## Self-hosted worker

See [Self-hosted worker reference](https://platform.claude.com/docs/en/managed-agents/self-hosted-sandboxes-reference) for the prebuilt workers that drive a `self_hosted` environment. It covers their `ant beta:worker` CLI flags, environment variables, filesystem paths, and SDK helper options.

## Supported MCP server types

Claude Managed Agents connects to [remote MCP servers](https://platform.claude.com/docs/en/agents-and-tools/remote-mcp-servers) that expose an HTTP endpoint, or to private MCP servers through [MCP tunnels](https://platform.claude.com/docs/en/agents-and-tools/mcp-tunnels/overview). The server should support MCP’s streamable HTTP transport; servers that support only the deprecated SSE transport still work through an automatic fallback. See [MCP connector](https://platform.claude.com/docs/en/managed-agents/mcp-connector) for declaring servers on an agent.

For more information on MCP and building MCP servers, see the [MCP documentation](https://modelcontextprotocol.io).

## Rate limits

Managed Agents endpoints are rate-limited per organization:

| Operation | Limit |
| ----- | ----- |
| Create endpoints (such as agents, sessions, and environments) | 300 requests per minute |
| Read endpoints (such as retrieve, list, and stream) | 1,200 requests per minute |

Organization-level [spend limits and usage-tier rate limits](https://platform.claude.com/docs/en/api/rate-limits) also apply.
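
The endpoint limits average out to 5 create requests and 20 read requests per second. One way to stay under them is to pace requests on the client. This minimal sketch uses a sliding 60-second window, which is an assumption: the page does not say how the server measures the minute. `SlidingWindowLimiter` is a hypothetical, single-threaded helper.

```python
import time
from collections import deque
from typing import Callable, Deque

# Requests per minute, per organization.
LIMITS = {"create": 300, "read": 1200}


class SlidingWindowLimiter:
    """Hypothetical limiter: allows at most `limit` calls in any `window` seconds."""

    def __init__(self, limit: int, window: float = 60.0,
                 clock: Callable[[], float] = time.monotonic,
                 sleep: Callable[[float], None] = time.sleep) -> None:
        self.limit, self.window = limit, window  # assumption: a sliding window
        self.clock, self.sleep = clock, sleep
        self.sent: Deque[float] = deque()  # timestamps of recent calls

    def acquire(self) -> None:
        now = self.clock()
        # Forget calls that have left the window.
        while self.sent and now - self.sent[0] >= self.window:
            self.sent.popleft()
        if len(self.sent) >= self.limit:
            # Wait until the oldest call leaves the window, then take its slot.
            self.sleep(self.window - (now - self.sent[0]))
            self.sent.popleft()
            now = self.clock()
        self.sent.append(now)


limiters = {kind: SlidingWindowLimiter(limit) for kind, limit in LIMITS.items()}
limiters["create"].acquire()  # call before each create request
```

The limits apply to the whole organization, so if several processes send requests, give each one a share of the limit or keep the timestamps in shared storage.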

## Branding guidelines

For partners integrating Claude Managed Agents, use of Claude branding is optional. When you reference Claude in your product, follow these rules:

**Allowed:**

* “Claude Agent” (preferred for dropdown menus)
* “Claude” (within a menu already labeled “Agents”)
* “\{YourAgentName} Powered by Claude” (if you have an existing agent name)

**Not allowed:**

* “Claude Code” or “Claude Code Agent”
* “Claude Cowork” or “Claude Cowork Agent”
* Claude Code-branded ASCII art or visual elements that mimic Claude Code

Your product should maintain its own branding and not appear to be Claude Code, Claude Cowork, or any other Anthropic product. For questions about branding compliance, contact the Anthropic [sales team](https://www.anthropic.com/contact-sales).
