---
title: Claude Managed Agents for Amazon Bedrock
url: https://platform.claude.com/docs/en/managed-agents/amazon-bedrock
description: Set up the SDK to call Claude Managed Agents on Amazon Bedrock, and see what differs from the other guides.
---

[Claude Managed Agents](https://platform.claude.com/docs/en/managed-agents/overview) is available in beta on Amazon Bedrock, where AWS operates and bills it. You send requests to Amazon Bedrock and sign them with your AWS credentials.

The other Claude Managed Agents guides describe the Claude API, so check [what differs on Amazon Bedrock](https://platform.claude.com/docs/en/managed-agents/amazon-bedrock#what-differs-from-the-other-guides) before you follow them.

The agent’s built-in tools (its [agent toolset](https://platform.claude.com/docs/en/managed-agents/tools)) run in a sandbox in your own AWS account or on your own machine. You [choose the sandbox for each session](https://platform.claude.com/docs/en/managed-agents/amazon-bedrock#choose-the-sessions-sandbox).

Claude Managed Agents on Amazon Bedrock works with these AWS services:

* **Amazon Bedrock AgentCore Runtime** runs the built-in tools in your AWS account and gives each session its own container.
* **Amazon Bedrock AgentCore Gateway** gives agents their MCP tools. These tools include AWS’s Web Search Tool, which AWS describes on its [Add tools and skills](https://docs.aws.amazon.com/bedrock/latest/userguide/claude-managed-agents-bedrock-tools.html) page. The session’s IAM role and the gateway’s own authorization control access to the tools.
* **Amazon EventBridge Scheduler** can start sessions on a schedule.

## Before you begin

To set up your AWS account, your IAM roles, and the sandbox, follow [AWS’s guide to Claude Managed Agents](https://docs.aws.amazon.com/bedrock/latest/userguide/claude-managed-agents-bedrock.html), which has the integration details.

## Set up the SDK

The SDK calls Claude Managed Agents through a different client from the one in [Claude in Amazon Bedrock (`bedrock-mantle`)](https://platform.claude.com/docs/en/build-with-claude/claude-in-amazon-bedrock#making-your-first-request). The bearer tokens and model IDs on that page don’t work with Claude Managed Agents.

If you don’t use an SDK, use the REST API reference that [AWS’s guide to Claude Managed Agents](https://docs.aws.amazon.com/bedrock/latest/userguide/claude-managed-agents-bedrock.html) links to.

<Steps>
  <Step title="Install the SDK">
    Install the [latest version of the SDK](https://platform.claude.com/docs/en/build-with-claude/claude-in-amazon-bedrock#install-an-sdk) with the commands on the Claude in Amazon Bedrock page. The same packages include this client. If you already have the SDK, upgrade it with your package manager.
  </Step>

  <Step title="Set your credentials and region">
    Set up your environment as follows:

    * Use an IAM role’s credentials to sign requests.
    * Set `AWS_REGION` to a [region where Claude Managed Agents is available](https://platform.claude.com/docs/en/build-with-claude/claude-in-amazon-bedrock#claude-managed-agents-regions).
    * Unset `AWS_BEARER_TOKEN_BEDROCK` so that the client signs your requests with your AWS credentials.
  </Step>

  <Step title="Create the client">
    This client sends Claude Managed Agents requests to `https://bedrock.{region}.amazonaws.com/anthropic`. It finds your credentials through the default AWS credential chain.

    <CodeGroup exclude="shell">
      <CodeGroupItem language="cURL">
        Send your requests to `https://bedrock.{region}.amazonaws.com/anthropic`, and sign each one with your AWS credentials.
      </CodeGroupItem>

      <CodeGroupItem language="CLI">
        Set `ANTHROPIC_BEDROCK_REGION` to your region, because `AWS_REGION` doesn’t select Amazon Bedrock in the CLI. Then use the `beta:bedrock:*` commands in the [latest version of `ant`](https://platform.claude.com/docs/en/cli-sdks-libraries/cli/quickstart#installation).
      </CodeGroupItem>

      ```python Python
      from anthropic import AnthropicBedrock

      client = AnthropicBedrock()
      ```

      ```typescript TypeScript
      import { AnthropicBedrock } from "@anthropic-ai/bedrock-sdk";

      const client = new AnthropicBedrock();
      ```

      ```csharp C#
      using Anthropic.Bedrock;

      AnthropicBedrockClient client = new(
          await AnthropicBedrockCredentialsHelper.FromEnv()
          ?? throw new InvalidOperationException("AWS credentials not configured.")
      );
      ```

      ```go Go
      package main

      import (
      	"context"

      	"github.com/anthropics/anthropic-sdk-go/v2"
      	"github.com/anthropics/anthropic-sdk-go/v2/bedrock"
      )

      func main() {
      	client := anthropic.NewClient(
      		bedrock.WithLoadDefaultConfig(context.Background()),
      	)
      	_ = client // Go rejects unused variables; remove this once you call the client.
      	// ...
      }
      ```

      ```java Java
      import com.anthropic.bedrock.backends.BedrockBackend;
      import com.anthropic.client.AnthropicClient;
      import com.anthropic.client.okhttp.AnthropicOkHttpClient;

      void main() {
          AnthropicClient client = AnthropicOkHttpClient.builder()
              .backend(BedrockBackend.fromEnv())
              .build();
      }
      ```

      ```php PHP
      use Anthropic\Bedrock\Client;

      $client = Client::fromEnvironment();
      ```

      <CodeGroupItem>
        This client needs one more gem. To add it, run `bundle add aws-sdk-bedrockruntime`.

        ```ruby Ruby
        require "anthropic"

        client = Anthropic::BedrockClient.new
        ```
      </CodeGroupItem>

      <CodeGroupItem language="Rust">
        The Rust SDK’s Amazon Bedrock client doesn’t support Claude Managed Agents.
      </CodeGroupItem>
    </CodeGroup>
  </Step>
</Steps>
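
To catch setup mistakes before the first request, you can check the environment at startup. This is a minimal sketch of the environment rules in the steps above. The `environment_problems` and `base_url` helpers are hypothetical, not part of the SDK, and `us-east-1` is only an example value. The sketch doesn’t check whether Claude Managed Agents is available in the region.

```python
from collections.abc import Mapping


def environment_problems(env: Mapping[str, str]) -> list[str]:
    """Hypothetical helper: list the setup rules that `env` breaks."""
    problems = []
    if not env.get("AWS_REGION"):
        problems.append("Set AWS_REGION.")
    # The variable must be unset so that requests are signed with AWS credentials.
    if "AWS_BEARER_TOKEN_BEDROCK" in env:
        problems.append("Unset AWS_BEARER_TOKEN_BEDROCK.")
    return problems


def base_url(region: str) -> str:
    """Hypothetical helper: fill the region into the endpoint template."""
    return f"https://bedrock.{region}.amazonaws.com/anthropic"


# Assumption: us-east-1 is an example value, not a confirmed supported region.
print(environment_problems({"AWS_REGION": "us-east-1"}))  # []
print(base_url("us-east-1"))  # https://bedrock.us-east-1.amazonaws.com/anthropic
```

In an application, pass `os.environ` and stop before you create the client if the list isn’t empty.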

### If the client can’t get your role’s credentials

First, upgrade to the latest version of the SDK.

If that doesn’t help, use AWS CLI version 2 to load the credentials from your AWS profile into your shell. Replace `my-profile` with your profile’s name:

```bash
eval "$(aws configure export-credentials --profile my-profile --format env)"
```

In that shell, these credentials take priority over `AWS_PROFILE`. When they expire, run the command again and restart your program.
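
Because exported credentials don’t refresh on their own, a program can check them before it starts work. This sketch assumes that the command also exports `AWS_CREDENTIAL_EXPIRATION` as an ISO 8601 timestamp with a time zone, so confirm that in your shell. The `exported_credentials_expired` helper is hypothetical.

```python
from collections.abc import Mapping
from datetime import datetime, timezone


def exported_credentials_expired(env: Mapping[str, str], now: datetime) -> bool:
    """Hypothetical helper: report whether the exported credentials have expired."""
    # Assumption: the export command sets this variable for temporary credentials.
    value = env.get("AWS_CREDENTIAL_EXPIRATION")
    if not value:
        return False  # No expiration was exported, so there is nothing to compare.
    # Python versions before 3.11 don't parse a trailing "Z".
    expires_at = datetime.fromisoformat(value.replace("Z", "+00:00"))
    return now >= expires_at


example_env = {"AWS_CREDENTIAL_EXPIRATION": "2030-01-01T12:00:00+00:00"}
one_hour_later = datetime(2030, 1, 1, 13, tzinfo=timezone.utc)
print(exported_credentials_expired(example_env, one_hour_later))  # True
```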

## Find agents, sessions, and memory stores

On Amazon Bedrock, the SDK supports three Claude Managed Agents resources. Use the names in this table, even where the other Claude Managed Agents guides show different ones:

| Resource | On the client |
| ----- | ----- |
| Agents | `client.beta.agents` (csharp: `client.Beta.Agents`; go: `client.Beta.Bedrock.Agents`; java: `client.beta().bedrock().agents()`; php: `$client->beta->agents`) |
| Sessions | `client.beta.sessions` (csharp: `client.Beta.Sessions`; go: `client.Beta.Bedrock.Sessions`; java: `client.beta().bedrock().sessions()`; php: `$client->beta->sessions`) |
| Memory stores | `client.beta.memory_stores` (typescript: `client.beta.memoryStores`; csharp: `client.Beta.MemoryStores`; go: `client.Beta.Bedrock.MemoryStores`; java: `client.beta().bedrock().memoryStores()`; php: `$client->beta->memoryStores`) |

These resources also have their own parameter types, such as `BedrockAgentCreateParams` (csharp: `Anthropic.Models.Beta.Bedrock.Agents.BedrockAgentCreateParams`; go: `anthropic.BetaBedrockAgentNewParams`; java: `com.anthropic.models.beta.bedrock.agents.BedrockAgentCreateParams`) for creating an agent. These types show the fields of each request.

## Set the agent’s model and role

When you create an agent, set its `model` (csharp, go: `Model`) to the [inference profile](https://docs.aws.amazon.com/bedrock/latest/userguide/cross-region-inference.html) ID of a Claude model, such as `us.anthropic.claude-sonnet-5-5` in a US region. The ID’s prefix, such as `us.`, `eu.`, or `global.`, determines where the model runs. For the IDs that each region offers, see AWS’s [Supported Regions and models for inference profiles](https://docs.aws.amazon.com/bedrock/latest/userguide/inference-profiles-support.html).
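
Because the prefix determines where the model runs, you might check it before you create the agent. This minimal sketch assumes that the IDs follow the `<prefix>.anthropic.<model>` shape of the example ID. The `location_prefix` helper and the `ALLOWED_PREFIXES` set are hypothetical.

```python
from typing import Optional

# Hypothetical application rule: only run models in US regions.
ALLOWED_PREFIXES = {"us"}


def location_prefix(model_id: str) -> Optional[str]:
    """Hypothetical helper: return the ID's prefix, or None if it has none."""
    # Assumption: inference profile IDs look like <prefix>.anthropic.<model>.
    prefix, _, rest = model_id.partition(".")
    return prefix if rest.startswith("anthropic.") else None


model = "us.anthropic.claude-sonnet-5-5"
print(location_prefix(model))  # us
print(location_prefix(model) in ALLOWED_PREFIXES)  # True
```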

Also set `execution_identity` (java, php: `executionIdentity`; csharp, go: `ExecutionIdentity`), which Amazon Bedrock requires. It names the IAM role that the agent’s sessions run as, unless a session names another role. In a coordinator’s session, subagents run as the session’s role, not their own agent’s.
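
The following sketch models which role each agent runs as under these rules. It isn’t the service’s implementation. The `Agent` class, the `roles_in_session` helper, and the role names are hypothetical, and plain strings stand in for the real `execution_identity` format.

```python
from dataclasses import dataclass
from typing import Optional


@dataclass
class Agent:
    """Hypothetical stand-in for an agent and the role it names."""

    name: str
    role: str


def roles_in_session(
    coordinator: Agent, subagents: list[Agent], session_role: Optional[str] = None
) -> dict[str, str]:
    """Hypothetical helper: map each agent's name to the role it runs as."""
    # A role named by the session replaces the role of the session's agent.
    role = session_role or coordinator.role
    # Subagents run as the session's role, so their own roles are never read.
    return {agent.name: role for agent in [coordinator, *subagents]}


lead = Agent("lead", "lead-role")
helper = Agent("helper", "helper-role")
print(roles_in_session(lead, [helper]))  # {'lead': 'lead-role', 'helper': 'lead-role'}
```

In practice, this means the session’s role needs the permissions that every subagent’s work requires.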

The session’s role needs different permissions from the role that signs your requests. Claude Managed Agents has its own `bedrock:` IAM actions. [AWS’s guide to Claude Managed Agents](https://docs.aws.amazon.com/bedrock/latest/userguide/claude-managed-agents-bedrock.html) lists the permissions for both roles.

For the format of `execution_identity` (java, php: `executionIdentity`; csharp, go: `ExecutionIdentity`) and sample requests, see AWS’s [Run your first agent on Amazon Bedrock AgentCore Runtime](https://docs.aws.amazon.com/bedrock/latest/userguide/claude-managed-agents-bedrock-first-agent.html).

## Choose the session’s sandbox

When you create a session, set its `environment_id` (java: `environmentId`; php: `environmentID`; csharp, go: `EnvironmentID`) to the Amazon Resource Name (ARN) of the sandbox where its tools run:

* **In your AWS account:** Use the ARN of your AgentCore Runtime or one of its endpoints.
* **On your own machine:** Use your Amazon Bedrock project’s [self-hosted environment ARN](https://docs.aws.amazon.com/bedrock/latest/userguide/claude-managed-agents-bedrock-self-hosted.html).
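
Both sandboxes are named by ARN, so a client ported from the Claude API can reject other kinds of environment ID early. This minimal sketch checks only the general `arn:partition:service:region:account-id:resource` shape. The `is_arn` and `with_sandbox` helpers and the example ARN are hypothetical.

```python
def is_arn(value: str) -> bool:
    """Hypothetical helper: check the general six-part ARN shape."""
    # The resource part can contain colons, so split at most five times.
    parts = value.split(":", 5)
    return len(parts) == 6 and parts[0] == "arn" and bool(parts[5])


def with_sandbox(session_params: dict, sandbox_arn: str) -> dict:
    """Hypothetical helper: return a copy of the parameters with the sandbox set."""
    if not is_arn(sandbox_arn):
        raise ValueError(f"environment_id must be an ARN, got {sandbox_arn!r}")
    return {**session_params, "environment_id": sandbox_arn}


# Assumption: an illustrative ARN. Use the ARN of your own runtime or environment.
runtime_arn = "arn:aws:bedrock-agentcore:us-east-1:111122223333:runtime/my-runtime"
params = with_sandbox({}, runtime_arn)
print(params["environment_id"] == runtime_arn)  # True
```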

## What differs from the other guides

These are the main differences, by guide:

| Guide | On Amazon Bedrock |
| ----- | ----- |
| [Define your agent](https://platform.claude.com/docs/en/managed-agents/agent-setup) | A new agent needs an [inference profile ID and an IAM role](https://platform.claude.com/docs/en/managed-agents/amazon-bedrock#set-the-agents-model-and-role). |
| [Start a session](https://platform.claude.com/docs/en/managed-agents/sessions) | There is no environments API. The environment ID is an [ARN that selects the sandbox](https://platform.claude.com/docs/en/managed-agents/amazon-bedrock#choose-the-sessions-sandbox). |
| [Tools](https://platform.claude.com/docs/en/managed-agents/tools) | Web search and web fetch are not available. Naming either one in the agent toolset’s `configs` (csharp, go: `Configs`), even to turn it off, returns a 400 error. |
| [MCP connector](https://platform.claude.com/docs/en/managed-agents/mcp-connector) | MCP servers are AgentCore Gateways, named by ARN instead of by URL. A gateway holds its tools’ credentials and [sets the tool names](https://platform.claude.com/docs/en/managed-agents/amazon-bedrock#use-the-gateways-tool-names). |
| [Permission policies](https://platform.claude.com/docs/en/managed-agents/permission-policies) | Toolsets have different [permission policy defaults](https://platform.claude.com/docs/en/managed-agents/amazon-bedrock#permission-policy-defaults). A call can run without approval, and your client must [handle calls that wait](https://platform.claude.com/docs/en/managed-agents/amazon-bedrock#handle-calls-that-wait). |
| [Skills](https://platform.claude.com/docs/en/managed-agents/skills) | There is no Skills API, and there are no prebuilt skills. Skills are folders in the sandbox or, with AgentCore Runtime, in Amazon S3. |
| [Adding files](https://platform.claude.com/docs/en/managed-agents/files) | There is no Files API. A new session names files and folders in the sandbox or, with AgentCore Runtime, in [Amazon S3 buckets](https://docs.aws.amazon.com/bedrock/latest/userguide/claude-managed-agents-bedrock-s3-folders-and-files.html). |
| [Using agent memory](https://platform.claude.com/docs/en/managed-agents/memory) | A store isn’t mounted as a directory. Add the memory toolset, `memory_toolset_20261030`, to the agent’s tools. Its [default permission policy](https://platform.claude.com/docs/en/managed-agents/amazon-bedrock#permission-policy-defaults) runs calls, including deletes, without approval. |
| [Multiagent orchestration](https://platform.claude.com/docs/en/managed-agents/multiagent-orchestration) | Only the `coordinator` multiagent type is available, not `multiagent_20261001` or advisors. |
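
For example, an agent toolset written for the Claude API might turn off web search in its `configs`, which returns a 400 error on Amazon Bedrock. This sketch removes those entries before you send the toolset. It assumes that entries have `name` and `enabled` fields and that the tools are named `web_search` and `web_fetch`, so check the names in the Tools guide. The `drop_web_tool_entries` helper is hypothetical.

```python
# Assumption: the names that the agent toolset uses for these two tools.
WEB_TOOLS = {"web_search", "web_fetch"}


def drop_web_tool_entries(toolset: dict) -> dict:
    """Hypothetical helper: copy the toolset without entries for the web tools."""
    # Drop the entry whatever it says, because naming the tool causes the error.
    kept = [
        entry
        for entry in toolset.get("configs", [])
        if entry.get("name") not in WEB_TOOLS
    ]
    return {**toolset, "configs": kept}


# Assumption: illustrative entries with `name` and `enabled` fields.
toolset = {
    "configs": [
        {"name": "web_search", "enabled": False},
        {"name": "bash", "enabled": False},
    ]
}
print(drop_web_tool_entries(toolset))  # {'configs': [{'name': 'bash', 'enabled': False}]}
```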

These features are not available, but each has an alternative:

| Feature | Instead |
| ----- | ----- |
| [Inference geo setting](https://platform.claude.com/docs/en/managed-agents/agent-setup#pin-the-inference-geo) | Choose the location with the [model ID’s prefix](https://platform.claude.com/docs/en/managed-agents/amazon-bedrock#set-the-agents-model-and-role). |
| [Scheduled deployments](https://platform.claude.com/docs/en/managed-agents/scheduled-deployments) | Start sessions with Amazon EventBridge Scheduler. |
| [Session budgets](https://platform.claude.com/docs/en/managed-agents/budgets) | Track each session’s `usage` (csharp, go: `Usage`) field in your application. |
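
For example, a token budget in your application could look like the following sketch. It assumes that `usage` holds running totals in `input_tokens` and `output_tokens` fields, so check the fields in a real response. The `over_budget` helper and the limit are hypothetical.

```python
from collections.abc import Mapping

# Assumption: the fields of `usage` that count toward the budget.
TOKEN_FIELDS = ("input_tokens", "output_tokens")


def over_budget(usage: Mapping, max_tokens: int) -> bool:
    """Hypothetical helper: report whether a session has reached its token limit."""
    # Treat a missing or null field as zero.
    used = sum(usage.get(field) or 0 for field in TOKEN_FIELDS)
    return used >= max_tokens


usage = {"input_tokens": 90_000, "output_tokens": 15_000}
print(over_budget(usage, max_tokens=100_000))  # True
```

Your application decides what happens at the limit, such as interrupting the session. A session can pass the limit between two checks, so leave some margin.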

These features are also not available:

* [Credential vaults](https://platform.claude.com/docs/en/managed-agents/vaults)
* [Dreams](https://platform.claude.com/docs/en/managed-agents/dreams)
* [Dynamic workflows](https://platform.claude.com/docs/en/managed-agents/workflow-runs)
* [Fast mode](https://platform.claude.com/docs/en/build-with-claude/fast-mode)
* [GitHub repository resources](https://platform.claude.com/docs/en/managed-agents/github)
* [Session outcomes](https://platform.claude.com/docs/en/managed-agents/define-outcomes)
* [Webhook notifications](https://platform.claude.com/docs/en/managed-agents/webhooks)

For sample requests with gateways, skills, memory, and the `coordinator` type, see AWS’s [Add tools and skills](https://docs.aws.amazon.com/bedrock/latest/userguide/claude-managed-agents-bedrock-tools.html).

For more on where the API on Amazon Bedrock differs from the Anthropic-hosted service, and what to use instead, see AWS’s [Claude Managed Agents preview availability and limitations](https://docs.aws.amazon.com/bedrock/latest/userguide/claude-managed-agents-bedrock-limitations.html).

## Permission policy defaults

A toolset gets a default [permission policy](https://platform.claude.com/docs/en/managed-agents/permission-policies) when you don’t set one in its [`default_config` (java, php: `defaultConfig`; csharp, go: `DefaultConfig`) field](https://platform.claude.com/docs/en/managed-agents/permission-policies#set-a-policy-for-a-toolset):

| Toolset | Default policy | Effect |
| ----- | ----- | ----- |
| Agent toolset and MCP toolsets | [`auto`](https://platform.claude.com/docs/en/managed-agents/permission-policies#let-the-server-evaluate-each-call-with-auto) | A call can run without your approval, wait for it, or be denied. |
| Agent toolset and MCP toolsets, where `auto` isn’t available | `always_ask` | Each call waits for your approval. |
| Memory toolset | `always_allow` | The agent writes and deletes memories without your approval. |

Under `auto`, Claude Managed Agents can send extra model requests to evaluate a tool call. For how AWS charges for them, see the Charges section of [AWS’s guide to Claude Managed Agents](https://docs.aws.amazon.com/bedrock/latest/userguide/claude-managed-agents-bedrock.html).

An MCP toolset’s policy also covers tools that its gateway adds later, so under `auto` those new tools can run without your approval.

To see which policy a toolset received, read its `default_config.permission_policy` (java, php: `defaultConfig.permissionPolicy`; csharp, go: `DefaultConfig.PermissionPolicy`) in the response when you create or update the agent. The Amazon Bedrock console sets its own values, so also read back the agents that you create there.
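
As a minimal sketch, the following check reads an agent response as a dictionary and lists the toolsets whose default policy can run a call without approval. It assumes that each tool has a `type` field and that only toolsets have a `default_config`. The `toolsets_without_approval` helper and the `mcp_toolset` and `custom` type names are assumptions.

```python
# Under these policies, a call can run without waiting for approval.
NO_APPROVAL_POLICIES = {"auto", "always_allow"}


def toolsets_without_approval(agent: dict) -> list[str]:
    """Hypothetical helper: list toolset types whose default can skip approval."""
    found = []
    for tool in agent["tools"]:
        # Assumption: tools that aren't toolsets have no `default_config`.
        policy = (tool.get("default_config") or {}).get("permission_policy") or {}
        if policy.get("type") in NO_APPROVAL_POLICIES:
            found.append(tool["type"])
    return found


# Assumption: an illustrative, shortened agent response.
agent = {
    "tools": [
        {
            "type": "mcp_toolset",
            "default_config": {"permission_policy": {"type": "always_ask"}},
        },
        {
            "type": "memory_toolset_20261030",
            "default_config": {"permission_policy": {"type": "always_allow"}},
        },
        {"type": "custom", "name": "lookup"},
    ]
}
print(toolsets_without_approval(agent))  # ['memory_toolset_20261030']
```

This check reads only the toolset defaults. A `configs` entry can still set another policy for a single tool.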

Set a `permission_policy` (java, php: `permissionPolicy`; csharp, go: `PermissionPolicy`) on at least one custom tool. Otherwise, `agent.custom_tool_use` events have no [`evaluated_permission` (java, php: `evaluatedPermission`; csharp, go: `EvaluatedPermission`) field](https://platform.claude.com/docs/en/managed-agents/permission-policies#see-how-each-call-was-evaluated).
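
If your client depends on that field, you can check the tool list before you send it. This sketch assumes that custom tools have `"type": "custom"`. The `reports_evaluated_permission` helper and the tool names are hypothetical.

```python
def reports_evaluated_permission(tools: list[dict]) -> bool:
    """Hypothetical helper: check that at least one custom tool sets a policy."""
    # Assumption: custom tools are marked with "type": "custom".
    return any(
        tool.get("type") == "custom" and tool.get("permission_policy") is not None
        for tool in tools
    )


tools = [
    {"type": "custom", "name": "lookup"},
    {"type": "custom", "name": "refund", "permission_policy": {"type": "always_ask"}},
]
print(reports_evaluated_permission(tools))  # True
print(reports_evaluated_permission(tools[:1]))  # False
```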

### Handle calls that wait

When a call needs approval, the session waits with no time limit until your client [responds to the confirmation request](https://platform.claude.com/docs/en/managed-agents/permission-policies#respond-to-confirmation-requests) or interrupts the session. Send each confirmation in its own request.

On AgentCore Runtime, a long wait can outlast the session’s container and the files in it.

On the Claude API, the agent toolset’s calls don’t wait by default, so a client written for the Claude API might not handle confirmation requests.
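
The following sketch answers several waiting calls with one request per confirmation. The event shape (`user.tool_confirmation`, `tool_use_id`, and `result`) is an assumption, so check it against the permission policies guide. The `answer_waiting_calls` helper is hypothetical, and its `send` argument stands in for the call that sends events to the session.

```python
from collections.abc import Callable, Iterable


def answer_waiting_calls(
    call_ids: Iterable[str],
    approve: Callable[[str], bool],
    send: Callable[[list[dict]], None],
) -> None:
    """Hypothetical helper: send one request for each waiting call."""
    for call_id in call_ids:
        # Assumption: the field names and values of a confirmation event.
        event = {
            "type": "user.tool_confirmation",
            "tool_use_id": call_id,
            "result": "allow" if approve(call_id) else "deny",
        }
        # One event per request, never a batch of confirmations.
        send([event])


# Record the requests instead of sending them.
requests = []
answer_waiting_calls(["call-1", "call-2"], lambda c: c == "call-1", requests.append)
print([batch[0]["result"] for batch in requests])  # ['allow', 'deny']
```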

### Require approval

If a person must approve a toolset’s calls, set `{"type": "always_ask"}` in two places: the toolset’s `default_config.permission_policy` (java, php: `defaultConfig.permissionPolicy`; csharp, go: `DefaultConfig.PermissionPolicy`) and each [`configs` (csharp, go: `Configs`) entry](https://platform.claude.com/docs/en/managed-agents/permission-policies#override-an-individual-tool-policy) that names another policy. For a new agent, do this in the request that creates it. If a session overrides the agent’s tools, do this in the override too, because it replaces them.
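
As a minimal sketch, this function sets the policy in both places on a toolset held as a dictionary, and keeps every other field. The `require_approval` helper is hypothetical, and the `name` and `enabled` fields and the tool names are assumptions.

```python
import copy


def require_approval(toolset: dict) -> dict:
    """Hypothetical helper: return a copy in which every call waits for approval."""
    updated = copy.deepcopy(toolset)
    # First place: the toolset's default policy.
    updated["default_config"] = {
        **(updated.get("default_config") or {}),
        "permission_policy": {"type": "always_ask"},
    }
    # Second place: each entry that names a policy of its own.
    for entry in updated.get("configs", []):
        if entry.get("permission_policy") is not None:
            entry["permission_policy"] = {"type": "always_ask"}
    return updated


# Assumption: illustrative entries with `name` and `enabled` fields.
toolset = {
    "default_config": {"permission_policy": {"type": "auto"}},
    "configs": [
        {"name": "read", "permission_policy": {"type": "always_allow"}},
        {"name": "bash", "enabled": False},
    ],
}
strict = require_approval(toolset)
print(strict["configs"][0]["permission_policy"])  # {'type': 'always_ask'}
print(strict["configs"][1])  # {'name': 'bash', 'enabled': False}
```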

<Warning>
  An update replaces the agent’s `tools` (csharp, go: `Tools`). In steps 1 and 2 of the following procedure, also send every existing tool and entry that you want to keep. If you leave out an entry that disables a tool, the tool can become enabled.
</Warning>

To change an existing agent, follow these steps:

1. Read the agent, then update it with `{"type": "always_ask"}` on the toolset and on each entry that shows another policy.

2. Read the agent back. If an entry shows another policy, update the agent with `{"type": "always_ask"}` on that entry.

3. If a coordinator lists this agent, update the coordinator to name the new version. Until then, the change doesn’t reach the coordinator’s new sessions. In that update, do the following:

   * Send its whole list of agents, because an update [replaces the agent list](https://platform.claude.com/docs/en/managed-agents/agent-setup#update-semantics).
   * Keep the `version` (csharp, go: `Version`) of each other entry, because an entry with no version moves to that agent’s latest version.

4. Check how you start new sessions. The update doesn’t reach those that name an older agent version or override the agent’s tools.

5. [Archive each existing session](https://platform.claude.com/docs/en/managed-agents/session-operations#archiving-a-session) of this agent or of a coordinator that lists it, and start a new one. The update doesn’t reach existing sessions.
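
The list that step 3 sends can be sketched as follows. The sketch assumes that each entry in the coordinator’s list names its agent in an `id` field and that versions are integers. The `pin_new_version` helper and the agent IDs are hypothetical.

```python
def pin_new_version(agents: list[dict], agent_id: str, version: int) -> list[dict]:
    """Hypothetical helper: return the whole list with one entry's version changed."""
    # Assumption: each entry names its agent in an `id` field.
    if all(entry["id"] != agent_id for entry in agents):
        raise ValueError(f"The coordinator doesn't list {agent_id!r}")
    # Copy the other entries unchanged so that each keeps its `version`.
    return [
        {**entry, "version": version} if entry["id"] == agent_id else dict(entry)
        for entry in agents
    ]


current = [{"id": "researcher", "version": 3}, {"id": "writer", "version": 7}]
print(pin_new_version(current, "researcher", 4))
# [{'id': 'researcher', 'version': 4}, {'id': 'writer', 'version': 7}]
```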

An entry’s policy overrides its toolset’s. When you send a toolset, what you send determines each entry’s policy:

* **An entry with no policy** is saved with the toolset’s policy from that request.
* **An entry that you read and send back** keeps its policy, even if you change the toolset’s.
* **An entry that you leave out** is dropped, so its tool follows the toolset’s settings, including whether it’s enabled.
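
The following sketch models these three rules to show why changing only the toolset’s policy isn’t enough. It is a simplified model, not the service’s implementation. The `save_toolset` and `policy_for` helpers, the `name` field, and the tool names are hypothetical.

```python
def save_toolset(sent: dict) -> dict:
    """Hypothetical model of how a sent toolset is saved."""
    default = sent["default_config"]["permission_policy"]
    # Only the sent entries are saved. One with no policy gets this request's default.
    configs = [
        {**entry, "permission_policy": entry.get("permission_policy") or default}
        for entry in sent.get("configs", [])
    ]
    return {**sent, "configs": configs}


def policy_for(saved: dict, tool: str) -> str:
    """Hypothetical helper: an entry's policy overrides the toolset's."""
    for entry in saved["configs"]:
        if entry["name"] == tool:  # Assumption: entries have a `name` field.
            return entry["permission_policy"]["type"]
    return saved["default_config"]["permission_policy"]["type"]


# The entry is sent with no policy, so it is saved with always_allow.
first = save_toolset(
    {
        "default_config": {"permission_policy": {"type": "always_allow"}},
        "configs": [{"name": "write"}],
    }
)
# Send the saved entries back, and change only the toolset's policy.
second = save_toolset(
    {**first, "default_config": {"permission_policy": {"type": "always_ask"}}}
)
print(policy_for(second, "write"))  # always_allow
print(policy_for(second, "read"))  # always_ask
```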

An entry for an MCP tool applies only if it has the [tool’s exact name](https://platform.claude.com/docs/en/managed-agents/amazon-bedrock#use-the-gateways-tool-names).

## Use the gateway’s tool names

A target is what you put behind the gateway, such as an AWS Lambda function or your own MCP server. The gateway names a target’s tools `<target>___<tool>`, with three underscores. For example, the `search_tickets` tool on a target named `tickets` is `tickets___search_tickets`.
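
As a minimal sketch, these hypothetical helpers build a name in that format and split it again. The split assumes that the target’s name doesn’t contain three underscores in a row or end with an underscore.

```python
SEPARATOR = "___"  # Three underscores.


def gateway_tool_name(target: str, tool: str) -> str:
    """Hypothetical helper: build the name that the gateway gives a tool."""
    return f"{target}{SEPARATOR}{tool}"


def split_tool_name(name: str) -> tuple[str, str]:
    """Hypothetical helper: return the target and the tool."""
    # Assumption: the first separator in the name ends the target's name.
    target, found, tool = name.partition(SEPARATOR)
    if not found:
        raise ValueError(f"{name!r} has no target prefix")
    return target, tool


print(gateway_tool_name("tickets", "search_tickets"))  # tickets___search_tickets
print(split_tool_name("tickets___search_tickets"))  # ('tickets', 'search_tickets')
```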

<Warning>
  In an MCP toolset’s `configs` (csharp, go: `Configs`), a name that matches no tool raises no error. A tool that you meant to disable can stay enabled. Under `auto` or `always_allow`, a call that you meant to hold for approval can run without it.
</Warning>

In each entry, use the tool’s exact name from the [gateway’s tool list](https://docs.aws.amazon.com/bedrock-agentcore/latest/devguide/gateway-using-mcp-list.html). Otherwise, the tool follows the toolset’s `default_config` (java, php: `defaultConfig`; csharp, go: `DefaultConfig`), even though the entry still appears when you read the agent back. Check the names again whenever the gateway’s targets or tools change.
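
Because a wrong name raises no error, you can compare the entries with the gateway’s tool list yourself. This sketch assumes that you already have the list as strings and that entries have a `name` field. The `unmatched_entries` helper and the `close_ticket` tool are hypothetical.

```python
from collections.abc import Iterable


def unmatched_entries(
    toolset: dict, gateway_tools: Iterable[str]
) -> dict[str, list[str]]:
    """Hypothetical helper: map each unmatched entry name to likely full names."""
    known = set(gateway_tools)
    unmatched = {}
    for entry in toolset.get("configs", []):
        name = entry["name"]  # Assumption: entries have a `name` field.
        if name not in known:
            # Suggest gateway tools that add only a target prefix to this name.
            unmatched[name] = sorted(t for t in known if t.endswith(f"___{name}"))
    return unmatched


toolset = {"configs": [{"name": "tickets___search_tickets"}, {"name": "close_ticket"}]}
gateway_tools = ["tickets___search_tickets", "tickets___close_ticket"]
print(unmatched_entries(toolset, gateway_tools))
# {'close_ticket': ['tickets___close_ticket']}
```

An empty result means that every entry names a tool that the gateway currently lists.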
